# How the agent loop works
Source: https://code.claude.com/docs/en/agent-sdk/agent-loop

Understand the message lifecycle, tool execution, context window, and architecture that power your SDK agents.

The Agent SDK lets you embed Claude Code's autonomous agent loop in your own applications. The SDK is a standalone package that gives you programmatic control over tools, permissions, cost limits, and output.

Both the TypeScript and Python SDKs bundle a native Claude Code binary, so most installs need no separate Claude Code install. See the [quickstart's install note](/docs/en/agent-sdk/quickstart) for the installs that do.

When you start an agent, the SDK runs the same [execution loop that powers Claude Code](/docs/en/how-claude-code-works#the-agentic-loop): Claude evaluates your prompt, calls tools to take action, receives the results, and repeats until the task is complete. This page explains what happens inside that loop so you can build, debug, and optimize your agents effectively.

## The loop at a glance

Every agent session follows the same cycle:

![Diagram of the agent loop: your prompt enters the agentic loop, where Claude evaluates and either requests tool calls, whose results feed back into another evaluation, or returns the final answer](https://mintcdn.com/claude-code/gL7ZNMqlDOLl_1GR/images/agent-loop-diagram.svg?fit=max\&auto=format\&n=gL7ZNMqlDOLl_1GR\&q=85\&s=53e12bb15123b266228eaf3f034231b0)

1. **Receive prompt.** Claude receives your prompt, along with the system prompt, tool definitions, and conversation history. The SDK yields a [`SystemMessage`](#message-types) with subtype `"init"` containing session metadata.
2. **Evaluate and respond.** Claude evaluates the current state and determines how to proceed. It may respond with text, request one or more tool calls, or both. The SDK yields one or more [`AssistantMessage`](#message-types) objects, one for each content block, such as a text block or a tool call request.
3. **Execute tools.** The SDK runs each requested tool and collects the results. Each set of tool results feeds back to Claude for the next decision. You can use [hooks](/docs/en/agent-sdk/hooks) to intercept, modify, or block tool calls before they run.
4. **Repeat.** Steps 2 and 3 repeat: Claude keeps calling tools and processing results until it produces a response with no tool calls.
5. **Return result.** The SDK yields a final [`AssistantMessage`](#message-types) with the text response (no tool calls), followed by a [`ResultMessage`](#message-types) with the final text, token usage, cost, and session ID.
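
The five steps above can be sketched as a small generator. This is a minimal model of the control flow, not the SDK's implementation: `Response`, `agent_loop`, `fake_model`, and the tuple-shaped events are hypothetical stand-ins for the model call and the real message classes.

```python
from dataclasses import dataclass, field


@dataclass
class Response:
    """Hypothetical stand-in for one model response."""

    text: str = ""
    tool_calls: list = field(default_factory=list)  # (tool name, argument) pairs


def agent_loop(prompt, model, tools):
    """Yield (kind, payload) events in the order the steps above describe."""
    history = [("user", prompt)]
    yield ("system", "init")  # Step 1: session metadata
    while True:
        response = model(history)  # Step 2: evaluate and respond
        blocks = [response.text] if response.text else []
        blocks += [f"{name}({arg})" for name, arg in response.tool_calls]
        for block in blocks:  # One assistant event per content block
            history.append(("assistant", block))
            yield ("assistant", block)
        if not response.tool_calls:  # Step 5: no tool calls ends the loop
            yield ("result", response.text)
            return
        for name, arg in response.tool_calls:  # Step 3: execute tools
            output = tools[name](arg)
            history.append(("tool_result", output))
            yield ("user", output)
        # Step 4: loop again with the tool results now in history


def fake_model(history):
    """Hypothetical model: call Glob once, then answer from its output."""
    outputs = [payload for kind, payload in history if kind == "tool_result"]
    if not outputs:
        return Response(tool_calls=[("Glob", "*.py")])
    return Response(text=f"Found: {outputs[-1]}")


events = list(agent_loop("What files are here?", fake_model, {"Glob": lambda pattern: "app.py"}))
print([kind for kind, _ in events])
# ['system', 'assistant', 'user', 'assistant', 'result']
```

The only exit from the loop in this sketch is a response with no tool calls; turn and budget limits would add more exits.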

A quick question such as "what files are here?" might take two or three [turns](#turns-and-messages): one or two calling `Glob`, then one responding with the results. A complex task such as "refactor the auth module and update the tests" can chain dozens of tool calls across many turns as Claude adjusts after each result.

## Turns and messages

A turn is one pass through the loop: Claude produces output, and if it includes tool calls, the SDK executes them and the results feed back to Claude automatically. This happens without yielding control back to your code. Turns continue until Claude produces output with no tool calls, at which point the loop ends and the final result is delivered.

Consider what a full session might look like for the prompt "Fix the failing tests in auth.ts".

First, the SDK sends your prompt to Claude and yields a [`SystemMessage`](#message-types) with the session metadata. Then the loop begins:

1. **Turn 1:** Claude calls `Bash` to run `npm test`. The SDK yields an [`AssistantMessage`](#message-types) with the tool call, executes the command, then yields a [`UserMessage`](#message-types) with the output (three failures).
2. **Turn 2:** Claude calls `Read` on `auth.ts` and `auth.test.ts`. The SDK yields an `AssistantMessage` for each call and returns the file contents.
3. **Turn 3:** Claude calls `Edit` to fix `auth.ts`, then calls `Bash` to re-run `npm test`. All three tests pass. The SDK yields an `AssistantMessage` for each call.
4. **Final turn:** Claude produces a text-only response with no tool calls: "Fixed the auth bug, all three tests pass now." The SDK yields a final `AssistantMessage` with this text, then a [`ResultMessage`](#message-types) with the same text plus cost and usage.

That was four turns: three with tool calls, one final text-only response.

You can cap the loop with `max_turns` / `maxTurns`. To size the cap, count each turn with tool calls, plus one for the final text-only response. Without that extra turn, the run ends with a `ResultMessage` of subtype `error_max_turns` and no final response. For example, `max_turns=2` in the loop above would have stopped before the edit step. You can also use `max_budget_usd` / `maxBudgetUsd` to stop the loop once estimated spend reaches a threshold.
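
The counting rule is easy to get wrong by one, so this sketch replays the four-turn session under different caps. `run_with_cap` and the turn labels are hypothetical helpers for illustration, not SDK APIs.

```python
def run_with_cap(turns, max_turns):
    """Hypothetical replay: return the result subtype and the turns that ran."""
    completed = []
    for label, has_tool_calls in turns:
        if len(completed) == max_turns:
            return "error_max_turns", completed  # No room for another turn
        completed.append(label)
        if not has_tool_calls:
            return "success", completed  # A text-only turn ends the loop
    raise ValueError("session has no final text-only turn")


# (label, has tool calls) for the auth.ts example
session = [("Bash", True), ("Read", True), ("Edit+Bash", True), ("final text", False)]

print(run_with_cap(session, 2))  # ('error_max_turns', ['Bash', 'Read'])
print(run_with_cap(session, 3)[0])  # error_max_turns
print(run_with_cap(session, 4)[0])  # success
```

With a cap of 3, the fix is applied and the tests pass, but no turn is left for the final response.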

Without limits, the loop runs until Claude finishes on its own, which is fine for well-scoped tasks but can run long on open-ended prompts ("improve this codebase"). Setting a budget is a good default for production agents. See [Turns and budget](#turns-and-budget) below for the option reference.

## Message types

As the loop runs, the SDK yields a stream of messages. Each message carries a type that tells you what stage of the loop it came from. The five core types are:

* **`SystemMessage`:** session lifecycle events. The `subtype` field distinguishes them:

  * `"init"`: session metadata for the run. When a `SessionStart` or `Setup` hook runs during session startup, its [hook lifecycle messages](/docs/en/agent-sdk/typescript#sdkhookstartedmessage) arrive before the `init` message
  * `"compact_boundary"`: fires after [compaction](#automatic-compaction)
  * `"informational"`: plain-text status banners from the loop
  * `"worker_shutting_down"`: the host is exiting or Remote Control disconnected

  In TypeScript, each subtype other than `"init"` is its own type in the [`SDKMessage` union](/docs/en/agent-sdk/typescript#sdkmessage) rather than a subtype of `SDKSystemMessage`.
* **`AssistantMessage`:** emitted for each content block in Claude's responses, including the final text-only one. Each carries a single content block, such as text or a tool call, and the messages from one response share a message ID.
* **`UserMessage`:** emitted after each tool execution with the tool result content sent back to Claude. Also emitted for any user inputs you stream mid-loop.
* **`StreamEvent`:** only emitted when partial messages are enabled. Contains raw API streaming events (text deltas, tool input chunks). See [Stream responses](/docs/en/agent-sdk/streaming-output).
* **`ResultMessage`:** marks the end of the agent loop. Contains the final text result, token usage, cost, and session ID. Check the `subtype` and `is_error` fields to determine whether the task succeeded, failed, or hit a limit. A small number of trailing system events, such as `prompt_suggestion`, can arrive after it, so iterate the stream to completion. See [Handle the result](#handle-the-result).

These five types cover the full agent loop lifecycle. Both SDKs also yield observability events such as rate-limit status and task notifications that are not required to drive the loop. See the [Python message types reference](/docs/en/agent-sdk/python#message-types) and [TypeScript message types reference](/docs/en/agent-sdk/typescript#message-types) for the complete lists.
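
Because events can trail the `ResultMessage`, a consumer should record the result and keep iterating instead of breaking out. A minimal sketch of that pattern, assuming a hypothetical `fake_stream` of plain dictionaries in place of the SDK's typed messages:

```python
import asyncio


async def fake_stream():
    """Hypothetical stream; these dict shapes are assumptions, not SDK types."""
    yield {"type": "system", "subtype": "init"}
    yield {"type": "assistant"}
    yield {"type": "result", "subtype": "success", "is_error": False}
    yield {"type": "prompt_suggestion"}  # Arrives after the result


async def drain(stream):
    """Consume the whole stream, separating the result from trailing events."""
    result, trailing = None, []
    async for message in stream:
        if result is not None:
            trailing.append(message["type"])
        elif message["type"] == "result":
            result = message  # Store it and keep going; do not break here
    return result, trailing


result, trailing = asyncio.run(drain(fake_stream()))
print(result["subtype"], trailing)  # success ['prompt_suggestion']
```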

### Handle messages

Which messages you handle depends on what you're building:

* **Final results only:** handle `ResultMessage` to get the output, cost, and whether the task succeeded, failed, or hit a limit.
* **Progress updates:** handle `AssistantMessage` to see what Claude is doing each turn, including which tools it called.
* **Live streaming:** enable partial messages (`include_partial_messages` in Python, `includePartialMessages` in TypeScript) to get `StreamEvent` messages in real time. See [Stream responses in real-time](/docs/en/agent-sdk/streaming-output).

How you check message types depends on the SDK:

* **Python:** check message types with `isinstance()` against classes imported from `claude_agent_sdk` (for example, `isinstance(message, ResultMessage)`).
* **TypeScript:** check the `type` string field (for example, `message.type === "result"`). `AssistantMessage` and `UserMessage` wrap the raw API message in a `.message` field, so content blocks are at `message.message.content`, not `message.content`.

> **Example: Check message types and handle results**
>
> ```python Python theme={null}
> import asyncio
> from claude_agent_sdk import query, AssistantMessage, ResultMessage, TextBlock, ToolUseBlock
>
>
> async def main():
>     try:
>         async for message in query(prompt="Summarize this project"):
>             if isinstance(message, AssistantMessage):
>                 # Each AssistantMessage carries one content block
>                 for block in message.content:
>                     if isinstance(block, TextBlock):
>                         print(f"Claude: {block.text}")
>                     elif isinstance(block, ToolUseBlock):
>                         print(f"Tool call: {block.name}")
>             if isinstance(message, ResultMessage):
>                 if message.subtype == "success" and message.is_error:
>                     print(f"Error: {message.result}")
>                 elif message.subtype == "success":
>                     print(message.result)
>                 else:
>                     print(f"Stopped: {message.subtype}")
>     except Exception as error:
>         # A single-shot query() raises after yielding an error result. If the
>         # failure was an error result, the branches above have
>         # already run; connection or process failures yield no result message.
>         print(f"Session ended with an error: {error}")
>
>
> asyncio.run(main())
> ```
>
> ```typescript TypeScript theme={null}
> import { query } from "@anthropic-ai/claude-agent-sdk";
>
> try {
>   for await (const message of query({ prompt: "Summarize this project" })) {
>     if (message.type === "assistant") {
>       // Each assistant message carries one content block
>       for (const block of message.message.content) {
>         if (block.type === "text") {
>           console.log(`Claude: ${block.text}`);
>         } else if (block.type === "tool_use") {
>           console.log(`Tool call: ${block.name}`);
>         }
>       }
>     }
>     if (message.type === "result") {
>       if (message.subtype === "success" && message.is_error) {
>         console.log(`Error: ${message.result}`);
>       } else if (message.subtype === "success") {
>         console.log(message.result);
>       } else {
>         console.log(`Stopped: ${message.subtype}`);
>       }
>     }
>   }
> } catch (error) {
>   // A single-shot query() throws after yielding an error result. If the
>   // failure was an error result, the branches above have
>   // already run; connection or process failures yield no result message.
>   console.log(`Session ended with an error: ${error}`);
> }
> ```

## Tool execution

Tools give your agent the ability to take action. Without tools, Claude can only respond with text. With tools, Claude can read files, run commands, search code, and interact with external services.

### Built-in tools

The SDK includes the same tools that power Claude Code:

| Category | Tools | What they do |
| :- | :- | :- |
| **File operations** | `Read`, `Edit`, `Write` | Read, modify, and create files |
| **Search** | `Glob`, `Grep` | Find files by pattern, search content with regex |
| **Execution** | `Bash` | Run shell commands, scripts, git operations |
| **Web** | `WebSearch`, `WebFetch` | Search the web, fetch and parse pages |
| **Discovery** | `ToolSearch` | Find and load tools on demand instead of preloading all of them |
| **Orchestration** | `Agent`, `Skill`, `AskUserQuestion`, `TaskCreate`, `TaskUpdate` | Spawn subagents, invoke skills, ask the user, track tasks |

On the [models that don't get the task-tracking tools](/docs/en/agent-sdk/todo-tracking#model-availability), Claude Code provides `TaskCreate` and `TaskUpdate` only when you opt in.

Beyond built-in tools, you can:

* **Connect external services** with [MCP servers](/docs/en/agent-sdk/mcp) (databases, browsers, APIs)
* **Define custom tools** with [custom tool handlers](/docs/en/agent-sdk/custom-tools)
* **Load project skills** via [setting sources](/docs/en/agent-sdk/claude-code-features) for reusable workflows

### Tool permissions

Claude determines which tools to call based on the task, but you control whether those calls are allowed to execute. Use these options to auto-approve tools, block tools, and set the permission mode:

* **`allowed_tools` / `allowedTools`** auto-approves listed tools. An agent with `["Read", "Glob", "Grep"]` in its allowed tools list runs those tools without prompting, with exceptions such as reads from [network paths](/docs/en/permissions#network-paths). Tools not listed are still available, and calls to them that need approval fall through to the permission mode and `canUseTool`.
* **`disallowed_tools` / `disallowedTools`** blocks listed tools, regardless of other settings. See [Permissions](/docs/en/agent-sdk/permissions) for the order that rules are checked before a tool runs.
* **`permission_mode` / `permissionMode`** controls how much human oversight you want. The SDK evaluates the active mode together with your allow and deny rules in a fixed order, described in [How permissions are evaluated](/docs/en/agent-sdk/permissions#how-permissions-are-evaluated). See [Permission mode](#permission-mode) for available modes.

You can also scope individual tools with rules like `"Bash(npm test)"` to auto-approve specific commands. For other rule patterns, see [Permission rule syntax](/docs/en/permissions#permission-rule-syntax).

When a tool is denied, Claude receives a rejection message and typically attempts a different approach or reports that it couldn't proceed.
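
To show how the allow list, the deny list, and the approval callback relate, here is a deliberately simplified sketch for a call that needs approval in `"default"` mode. The `decide` helper and its exact-match rule handling are hypothetical; the real evaluation order also involves hooks, modes, and pattern rules, as the permissions pages describe.

```python
def decide(tool, arg, allowed, disallowed, can_use_tool=None):
    """Hypothetical decision for a call that needs approval in "default" mode."""
    # Assumption: a rule matches by bare tool name or by exact "Tool(arg)" text
    names = {tool, f"{tool}({arg})"}
    if names & set(disallowed):
        return "deny"  # Blocked regardless of the allow list
    if names & set(allowed):
        return "allow"  # Auto-approved, no prompt
    if can_use_tool is None:
        return "deny"  # No callback means deny
    return "allow" if can_use_tool(tool, arg) else "deny"


allowed = ["Read", "Glob", "Grep", "Bash(npm test)"]
disallowed = ["WebFetch"]

print(decide("Bash", "npm test", allowed, disallowed))  # allow
print(decide("Bash", "npm publish", allowed, disallowed))  # deny
print(decide("Edit", "auth.ts", allowed, disallowed, lambda tool, arg: True))  # allow
```

`Edit` is absent from the allow list but still runs once the callback approves it, because leaving a tool off the list does not block it.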

### Parallel tool execution

When Claude requests multiple tool calls in a single turn, both SDKs can run them concurrently or sequentially depending on the tool. Read-only tools (like `Read`, `Glob`, `Grep`, and MCP tools marked as read-only) can run concurrently. Tools that modify state (like `Edit`, `Write`, and `Bash`) run sequentially to avoid conflicts.

Custom tools default to sequential execution. To enable parallel execution for a custom tool, set `readOnlyHint` in its annotations. Both the [TypeScript](/docs/en/agent-sdk/typescript#tool) and [Python](/docs/en/agent-sdk/python#tool) SDKs use this field name from the MCP SDK.
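
One way to picture this scheduling is to batch neighboring read-only calls and give every state-changing call a batch of its own. The sketch below assumes that batching strategy for illustration; `plan_batches`, `run_tool`, and `run_turn` are hypothetical, and the SDK's actual scheduler may group calls differently.

```python
import asyncio
from itertools import groupby

READ_ONLY = {"Read", "Glob", "Grep"}


def plan_batches(calls):
    """Assumed strategy: consecutive read-only calls share one batch."""
    batches = []
    for read_only, group in groupby(calls, key=lambda name: name in READ_ONLY):
        names = list(group)
        if read_only:
            batches.append(names)
        else:
            batches.extend([name] for name in names)  # One call per batch
    return batches


async def run_tool(name):
    """Hypothetical tool execution."""
    await asyncio.sleep(0)
    return f"{name} done"


async def run_turn(calls):
    results = []
    for batch in plan_batches(calls):  # Batches run in order
        # Calls within a batch run concurrently; gather keeps their order
        results.extend(await asyncio.gather(*(run_tool(name) for name in batch)))
    return results


calls = ["Read", "Grep", "Edit", "Bash", "Glob"]
print(plan_batches(calls))  # [['Read', 'Grep'], ['Edit'], ['Bash'], ['Glob']]
results = asyncio.run(run_turn(calls))
```

In this model, a custom tool annotated with `readOnlyHint` corresponds to adding its name to `READ_ONLY`.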

## Control how the loop runs

You can limit how many turns the loop takes, how much it costs, how deeply Claude reasons, and whether tools require approval before running. All of these are fields on [`ClaudeAgentOptions`](/docs/en/agent-sdk/python#claudeagentoptions) (Python) / [`Options`](/docs/en/agent-sdk/typescript#options) (TypeScript).

### Turns and budget

| Option | What it controls | Default |
| :- | :- | :- |
| Max turns (`max_turns` / `maxTurns`) | Maximum number of [turns](#turns-and-messages) | No limit |
| Max budget (`max_budget_usd` / `maxBudgetUsd`) | Estimated spend at which the loop stops | No limit |

When the loop reaches either limit, the SDK returns a `ResultMessage` with the corresponding error subtype (`error_max_turns` or `error_max_budget_usd`). See [Handle the result](#handle-the-result) for how to check these subtypes and [`ClaudeAgentOptions`](/docs/en/agent-sdk/python#claudeagentoptions) / [`Options`](/docs/en/agent-sdk/typescript#options) for syntax.

The budget cap covers [subagents](/docs/en/agent-sdk/subagents): their spend counts toward the total. Once spend reaches the cap, spawning another subagent fails with `Budget limit reached`, and Claude Code stops any background subagents still running. The cap-enforcement behaviors require Claude Code v2.1.217 or later.

With [streaming input](/docs/en/agent-sdk/streaming-vs-single-mode), a message that is still queued when the current run of the loop ends at the max-turns limit stays queued. Claude Code doesn't add it to that run's last model call. It starts a new run for the message, and the max-turns count starts over for that run. The budget total keeps accumulating across messages, and once spend reaches `maxBudgetUsd`, later messages in the same conversation end with the `error_max_budget_usd` result. A [`/clear`](/docs/en/agent-sdk/cost-tracking) starts the budget over.
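
The two limits therefore have different scopes: the turn count is per message, while spend is per conversation. A minimal sketch of that difference, assuming made-up per-turn costs in cents and a hypothetical `run_conversation` helper that checks both limits before starting each turn:

```python
def run_conversation(messages, max_turns, budget_cents):
    """Hypothetical model: each message is a list of per-turn costs in cents."""
    spent = 0  # Accumulates across every message
    outcomes = []
    for turn_costs in messages:
        subtype = "success"
        for turn, cost in enumerate(turn_costs, start=1):  # Restarts per message
            if spent >= budget_cents:
                subtype = "error_max_budget_usd"
                break
            if turn > max_turns:
                subtype = "error_max_turns"
                break
            spent += cost
        outcomes.append(subtype)
    return outcomes, spent


# Illustrative costs only
messages = [[10, 10, 10, 10], [10, 10], [30, 30, 10], [5]]
outcomes, spent = run_conversation(messages, max_turns=3, budget_cents=100)
print(outcomes)
# ['error_max_turns', 'success', 'error_max_budget_usd', 'error_max_budget_usd']
```

The second message succeeds even though the first hit the turn limit, but nothing succeeds after the budget is spent.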

#### Budget headroom

Claude Code compares spend with the `max_budget_usd` / `maxBudgetUsd` cap after model responses arrive, because each response's cost comes from the token usage the API returns with it. The response that reaches the cap still completes and counts toward [`total_cost_usd`](/docs/en/agent-sdk/cost-tracking#get-the-total-cost-of-a-query). Spend can therefore pass the cap by up to the cost of that one response, plus anything that subagents still running at that moment spend before they stop. Leave headroom for this when you set the cap.
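
If you have a hard spending limit, one approach is to subtract your worst-case estimates for those two overshoot terms from it. The sketch below assumes you can estimate both from past runs; the dollar figures and both helper functions are hypothetical.

```python
from decimal import Decimal


def cap_with_headroom(hard_limit, max_response_cost, max_subagent_tail):
    """Hypothetical helper: leave room for one response plus subagent spend."""
    cap = hard_limit - max_response_cost - max_subagent_tail
    if cap <= 0:
        raise ValueError("headroom estimates exceed the hard limit")
    return cap


def spend_until_cap(response_costs, cap):
    """Compare spend with the cap only after each response has been charged."""
    total = Decimal("0")
    for cost in response_costs:
        total += cost
        if total >= cap:
            break
    return total


# Assumed estimates: $5.00 hard limit, $0.60 per response, $0.40 subagent tail
cap = cap_with_headroom(Decimal("5.00"), Decimal("0.60"), Decimal("0.40"))
total = spend_until_cap([Decimal("0.60")] * 10, cap)
print(cap, total)  # 4.00 4.20
```

Spend passes the $4.00 cap by $0.20 here, but stays under the $5.00 limit even after adding the $0.40 subagent estimate.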

### Effort level

The `effort` option controls how much reasoning Claude applies. Lower effort levels use fewer tokens per turn and reduce cost. Not all models support the effort parameter. See [Effort](https://platform.claude.com/docs/en/build-with-claude/effort) for which models support it.

| Level | Behavior | Good for |
| :- | :- | :- |
| `"low"` | Minimal reasoning, fast responses | File lookups, listing directories |
| `"medium"` | Balanced reasoning | Routine edits, standard tasks |
| `"high"` | Thorough analysis | Refactors, debugging |
| `"xhigh"` | Extended reasoning depth | Coding and agentic tasks on the [models that support it](/docs/en/model-config#adjust-effort-level) |
| `"max"` | Maximum reasoning depth | Multi-step problems requiring deep analysis |

If you don't set `effort`, Claude Code resolves the effort level itself, in the order [Adjust effort level](/docs/en/model-config#adjust-effort-level) describes.

> [!NOTE]
>
> `effort` trades latency and token cost for reasoning depth within each response. [Extended thinking](https://platform.claude.com/docs/en/build-with-claude/extended-thinking) produces `thinking` blocks in the output, and the `display` field on `ThinkingConfig` for [Python](/docs/en/agent-sdk/python#thinkingconfig) or [TypeScript](/docs/en/agent-sdk/typescript#thinkingconfig) controls whether you receive their text.

Use lower effort for agents doing simple, well-scoped tasks, such as listing files or running a single grep, to reduce cost and latency. Set `effort` in the top-level `query()` options for the [session](/docs/en/sub-agents#choose-an-effort-level), or per subagent with the `effort` field on [`AgentDefinition`](/docs/en/agent-sdk/subagents#agentdefinition-configuration) to override the session level.
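
The override can be sketched as a simple fallback: a subagent's own value wins, then the session value, and otherwise Claude Code resolves the level itself. The task categories, `EFFORT_BY_TASK`, and `effective_effort` are hypothetical names that restate the table above.

```python
# Hypothetical task categories mapped to levels from the table
EFFORT_BY_TASK = {
    "file_lookup": "low",
    "routine_edit": "medium",
    "refactor": "high",
    "deep_analysis": "max",
}


def effective_effort(session_effort=None, subagent_effort=None):
    """Return the explicit level, or None when Claude Code would resolve it."""
    return subagent_effort or session_effort


session_level = EFFORT_BY_TASK["refactor"]
print(effective_effort(session_level))  # high
print(effective_effort(session_level, EFFORT_BY_TASK["file_lookup"]))  # low
print(effective_effort())  # None
```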

### Permission mode

The permission mode option (`permission_mode` in Python, `permissionMode` in TypeScript) controls whether the agent asks for approval before using tools:

| Mode | Behavior | Use case |
| :- | :- | :- |
| `"default"` | Tool calls that need approval and aren't covered by allow rules trigger your `canUseTool` callback; no callback means deny | Interactive applications with a custom approval callback |
| `"acceptEdits"` | Auto-approves file edits and common filesystem commands (`mkdir`, `touch`, `mv`, `cp`, etc.) inside your [working directories](/docs/en/permissions#working-directories); other Bash commands follow default rules | You trust Claude's edits and want faster iteration, such as during prototyping or when working in an isolated directory |
| `"plan"` | Claude explores and plans. Edits made with Claude's file tools go to your `canUseTool` callback even when an allow rule matches them | You want Claude to produce a plan first, such as during code review or before a large change |
| `"dontAsk"` | Denies calls that would show a permission prompt, though a [mod](/docs/en/plugins/mods/overview) you installed can still approve [some of those calls](/docs/en/permissions#precedence-among-rules-hooks-and-mods). [Most calls that match an allow rule](/docs/en/agent-sdk/permissions#calls-an-allow-rule-never-approves) still run | Headless agents with nobody to approve calls |
| `"auto"` | Uses a model classifier to review actions such as shell commands and network requests, allowing or blocking each one it reviews. See [Auto mode](/docs/en/permission-modes#eliminate-prompts-with-auto-mode) for availability and the decision order | Autonomous agents that still want safety guardrails on tool use |
| `"bypassPermissions"` | Runs tool calls without asking for approval, including calls to tools you didn't list in `allowedTools`. A few calls still go to your `canUseTool` callback, listed under [Bypass permissions mode](/docs/en/agent-sdk/permissions#bypass-permissions-mode-bypasspermissions). To avoid a startup failure on Linux and macOS, run the agent as a non-root user. Use only in isolated environments where the agent's actions can't affect systems you care about | CI, containers, or other isolated environments |

For interactive applications, use `"default"` with a tool approval callback to surface approval prompts. For agents that edit files on a dev machine, use `"acceptEdits"`. Reserve `"bypassPermissions"` for CI, containers, or other isolated environments. See [Permissions](/docs/en/agent-sdk/permissions) for full details.
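
If one codebase runs in several environments, you might encode this guidance in a helper. The sketch below is one possible reading of the table: `choose_permission_mode`, its flags, and the order of its checks are assumptions, and it omits `"auto"` because availability varies.

```python
def choose_permission_mode(*, has_approver, isolated=False, trust_edits=False, plan_first=False):
    """Hypothetical helper; the order of these checks is an assumption."""
    if plan_first:
        return "plan"
    if not has_approver:
        # Skip approvals only when the environment is isolated
        return "bypassPermissions" if isolated else "dontAsk"
    if trust_edits:
        return "acceptEdits"
    return "default"


print(choose_permission_mode(has_approver=True))  # default
print(choose_permission_mode(has_approver=True, trust_edits=True))  # acceptEdits
print(choose_permission_mode(has_approver=False))  # dontAsk
print(choose_permission_mode(has_approver=False, isolated=True))  # bypassPermissions
```

Making `isolated` an explicit opt-in means a forgotten flag yields a stricter mode, not a looser one.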

### Model

Set the `model` option to choose which model runs the session. For more information, see [Choose a model](/docs/en/agent-sdk/configuration#choose-a-model).

## The context window

The context window is the total amount of information available to Claude during a session. It does not reset between turns within a session. Everything accumulates: the system prompt, tool definitions, conversation history, tool inputs, and tool outputs. Content that stays the same across turns (system prompt, tool definitions, CLAUDE.md) is automatically [prompt cached](https://platform.claude.com/docs/en/build-with-claude/prompt-caching), which reduces cost and latency for repeated prefixes. For how a custom system prompt or `append` text affects cache reuse across sessions, see [Modifying system prompts](/docs/en/agent-sdk/modifying-system-prompts#improve-prompt-caching-across-users-and-machines).

### What consumes context

Here's how each component affects context in the SDK:

| Source | When it loads | Impact |
| :- | :- | :- |
| **System prompt** | Every request | Small fixed cost, always present |
| **CLAUDE.md files** | Session start, via [`settingSources`](/docs/en/agent-sdk/claude-code-features) | Content in every request (but prompt-cached) |
| **Tool definitions** | Every request for core built-in tools such as Bash, Read, and Edit; on demand for MCP tools and other built-in tools, which [tool search](/docs/en/agent-sdk/mcp#mcp-tool-search) defers by default | Every schema loads upfront in the cases under [Configure tool search](/docs/en/agent-sdk/tool-search#configure-tool-search) |
| **Conversation history** | Accumulates over turns | Grows with each turn: prompts, responses, tool inputs, tool outputs |
| **Skill descriptions** | Session start, via setting sources | Short summaries; full content loads only when invoked |

Large tool outputs fill context quickly: reading a big file or running a command with verbose output can use thousands of tokens in a single turn. Because context accumulates across turns, those tokens stay in the window for later turns, so long sessions with many tool calls use far more context than short ones.
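
A rough way to see the effect is to add a fixed prefix to a running total of per-turn history. All token counts below are made-up assumptions for illustration, and the sketch ignores compaction.

```python
from itertools import accumulate

# Assumed sizes in tokens for content present in every request
fixed_prefix = {"system_prompt": 3_000, "claude_md": 1_500, "tool_definitions": 4_000}

# Assumed tokens added per turn; turn 2 reads a large file
added_per_turn = [400, 12_000, 900, 300]

base = sum(fixed_prefix.values())
context_after_turn = [base + history for history in accumulate(added_per_turn)]
print(context_after_turn)  # [8900, 20900, 21800, 22100]
```

The large read in turn 2 raises the size of every later request, not only its own.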

### Automatic compaction

When the conversation approaches the [auto-compact window](/docs/en/model-config#default-auto-compact-thresholds), the SDK automatically compacts it, summarizing older history to free space and keeping your most recent exchanges and key decisions intact. The SDK emits a message with `type: "system"` and `subtype: "compact_boundary"` in the stream when this happens. In Python this is a `SystemMessage`, and in TypeScript it is a separate `SDKCompactBoundaryMessage` type.

Compaction replaces older messages with a summary, so specific instructions from early in the conversation may not be preserved. Persistent rules belong in CLAUDE.md (loaded via [`settingSources`](/docs/en/agent-sdk/claude-code-features)) rather than in the initial prompt, because CLAUDE.md content is re-injected on every request.
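
The sketch below shows why placement matters. It assumes a naive compactor that keeps a fixed number of recent messages; `compact`, `build_request`, and the placeholder summarizer are hypothetical and do not reflect how the SDK chooses what to keep.

```python
def compact(history, keep_recent, summarize):
    """Hypothetical compactor: summarize all but the last keep_recent (> 0) items."""
    if len(history) <= keep_recent:
        return list(history)
    older, recent = history[:-keep_recent], history[-keep_recent:]
    return [summarize(older), *recent]


def build_request(claude_md, history):
    """CLAUDE.md content is added to every request, outside the history."""
    return [claude_md, *history]


rule = "Never edit vendor/"
history = [f"Fix the tests. {rule}", "read auth.ts", "edit auth.ts", "run tests"]

# Placeholder summarizer that loses all detail
compacted = compact(history, 2, lambda older: f"summary of {len(older)} messages")

print(any(rule in item for item in compacted))  # False
print(any(rule in item for item in build_request(rule, compacted)))  # True
```

The copy of the rule in the initial prompt depends on the summary to survive, while the CLAUDE.md copy does not.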

You can customize compaction behavior in several ways:

* **Summarization instructions in CLAUDE.md:** The compactor reads your CLAUDE.md like any other context, so you can include a section telling it what to preserve when summarizing. The compactor matches on intent, so the section header is free-form.
* **`PreCompact` hook:** Run custom logic before compaction occurs, for example to archive the full transcript. The hook receives a `trigger` field (`manual` or `auto`). See [hooks](/docs/en/agent-sdk/hooks).
* **Manual compaction:** Send `/compact` as a prompt string to trigger compaction on demand. Commands sent this way are ordinary SDK inputs. See [dispatch commands by name](/docs/en/agent-sdk/skills#dispatch-commands-by-name).

> **Example: Summarization instructions in CLAUDE.md**
>
> Add a section to your project's CLAUDE.md telling the compactor what to preserve. The header name isn't special; use any clear label.
>
> ```markdown CLAUDE.md theme={null}
> # Summary instructions
>
> When summarizing this conversation, always preserve:
> - The current task objective and acceptance criteria
> - File paths that have been read or modified
> - Test results and error messages
> - Decisions made and the reasoning behind them
> ```

### Keep context efficient

A few strategies for long-running agents:

* **Use subagents for subtasks.** A subagent returns only its final response, so your main agent's context grows by a summary, not by the subtask's transcript.
* **Be selective with tools.** Every tool definition takes context space. Use the `tools` field on [`AgentDefinition`](/docs/en/agent-sdk/subagents#agentdefinition-configuration) to scope subagents to the minimum set they need.
* **Watch MCP server costs.** [MCP tool search](/docs/en/agent-sdk/mcp#mcp-tool-search) defers MCP tool schemas by default and loads them on demand. When tool search is off or has fallen back to upfront loading, each MCP server adds all its tool schemas to every request, so a few servers with many tools can consume significant context before the agent does any work. See [Configure tool search](/docs/en/agent-sdk/tool-search#configure-tool-search) for the configurations where the fallback applies.
* **Use lower effort for routine tasks.** Set [effort](#effort-level) to `"low"` for agents that only need to read files or list directories. This reduces token usage and cost.
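
To gauge the MCP cost, compare loading every schema upfront with loading only the tools a task uses. The server names, tool counts, and per-schema size below are hypothetical, and the sketch ignores any overhead from tool search itself.

```python
TOKENS_PER_SCHEMA = 250  # Assumed average size of one tool schema

# Hypothetical servers and how many tools each exposes
tools_per_server = {"database": 20, "browser": 25, "tickets": 15}
tools_used = 3  # Assumed number of tools the task actually loads

upfront = sum(tools_per_server.values()) * TOKENS_PER_SCHEMA
deferred = tools_used * TOKENS_PER_SCHEMA
print(upfront, deferred)  # 15000 750
```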

For a detailed breakdown of per-feature context costs, see [Understand context costs](/docs/en/features-overview#understand-context-costs).

## Sessions and continuity

Each interaction with the SDK creates or continues a session. Capture the session ID from `ResultMessage.session_id` (available in both SDKs) to resume later. The TypeScript SDK also exposes it as a direct field on the init `SystemMessage`; in Python it's nested in `SystemMessage.data`.

When you resume, the full context from previous turns is restored: files that were read, analysis that was performed, and actions that were taken. You can also fork a session to branch into a different approach without modifying the original.
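
A minimal sketch of capturing the ID in Python and preparing to resume or fork. The `session_id` key inside `SystemMessage.data` and the option names `resume` and `fork_session` are assumptions to confirm against the SDK reference; both helper functions and the `SimpleNamespace` messages are hypothetical stand-ins.

```python
from types import SimpleNamespace


def session_id_from(message):
    """Read the ID from an init message's data or from a result message."""
    if getattr(message, "subtype", None) == "init":
        return message.data.get("session_id")  # Assumed key name
    return getattr(message, "session_id", None)


def resume_kwargs(session_id, fork=False):
    """Build keyword arguments intended for ClaudeAgentOptions."""
    # Assumption: the options are named resume and fork_session
    return {"resume": session_id, "fork_session": fork}


# Hypothetical messages standing in for SystemMessage and ResultMessage
init = SimpleNamespace(subtype="init", data={"session_id": "abc"})
final = SimpleNamespace(subtype="success", session_id="abc")

print(resume_kwargs(session_id_from(final)))  # {'resume': 'abc', 'fork_session': False}
print(resume_kwargs(session_id_from(init), fork=True))  # {'resume': 'abc', 'fork_session': True}
```

Reading the ID from the init message also gives you a value to resume from if the run ends without a result.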

See [Session management](/docs/en/agent-sdk/sessions) for the full guide on resume, continue, and fork patterns. To resume sessions across stateless containers or serverless hosts, pass a [`session_store` / `sessionStore` adapter](/docs/en/agent-sdk/session-storage) so the SDK mirrors transcripts to your own backend and another host can resume them. The Claude Code subprocess still writes to local disk first. See [Dual-write architecture](/docs/en/agent-sdk/session-storage#dual-write-architecture) for which copy outlives a fresh session versus a run resumed from the store, and how to keep the local copy ephemeral.

> [!NOTE]
>
> In Python, `ClaudeSDKClient` handles session IDs automatically across multiple calls. See the [Python SDK reference](/docs/en/agent-sdk/python#choosing-between-query-and-claudesdkclient) for details.

## Handle the result

When the loop ends, the `ResultMessage` tells you what happened and gives you the output. The `subtype` field (available in both SDKs) is the primary way to check termination state.

| Result subtype | What happened | `result` field available? |
| :- | :- | :-: |
| `success` | The loop ended. Check `is_error` and `stop_reason` to see whether Claude finished the task | Yes |
| `error_max_turns` | Hit the `maxTurns` limit before finishing | No |
| `error_max_budget_usd` | Hit the `maxBudgetUsd` limit before finishing | No |
| `error_during_execution` | An error interrupted the loop (for example, a cancelled request) | No |
| `error_max_structured_output_retries` | No valid structured output was produced within the configured retry limit: every attempt failed validation, or a model fallback retracted the completed output with no successful retry | No |

The `result` field contains the final text output and is present only on the `success` variant. Check the `subtype` and `is_error` fields before you read it. When the loop ends on a failed API request, such as a failed sign-in or a rate limit, `is_error` is `true` but the subtype is still `success`. The `result` field then contains the error text, which can be empty.

All result subtypes carry `total_cost_usd`, `usage`, `num_turns`, and `session_id` so you can track cost and resume even after errors. Guard for these cases:

* A session crash can end with no result, or with an `error_during_execution` result whose cost fields may be zeroed and whose `stop_reason` is `null`. See [Recover totals after a session crash](/docs/en/agent-sdk/cost-tracking#recover-totals-after-a-session-crash).
* In Python, `total_cost_usd`, `usage`, and `model_usage` are typed as optional, so check that they aren't `None` before you read them.

The `usage` field covers only the main agent loop. Use `modelUsage`, or `model_usage` in Python, for whole-tree token and cost accounting. See [Tracking costs and usage](/docs/en/agent-sdk/cost-tracking) for details on interpreting the `usage` fields.
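
The guards above might look like this in a cost logger. `Result` is a hypothetical stand-in with only the fields used here, and treating `error_during_execution` with no `stop_reason` as a possible crash is a heuristic, not a documented test.

```python
from dataclasses import dataclass
from typing import Optional


@dataclass
class Result:
    """Hypothetical stand-in for ResultMessage."""

    subtype: str
    num_turns: int
    total_cost_usd: Optional[float] = None
    stop_reason: Optional[str] = None


def cost_line(result):
    if result is None:
        return "no result: cost unknown"  # A crash can end with no result
    if result.subtype == "error_during_execution" and result.stop_reason is None:
        return "possible crash: cost may be zeroed"  # Heuristic, see lead-in
    if result.total_cost_usd is None:
        return f"{result.subtype}: cost unavailable"  # Optional field in Python
    return f"{result.subtype}: ${result.total_cost_usd:.4f} over {result.num_turns} turns"


print(cost_line(Result("error_max_turns", 30, 0.5, "tool_use")))
# error_max_turns: $0.5000 over 30 turns
```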

> [!NOTE]
>
> When a query ends on an error result:
>
> * A single-shot `query()` call yields the final result message, then raises an error that includes the failure text, such as `Reached maximum number of turns`. The raise is intentional. Wrap the loop in a try block if your code needs to continue past it. The underlying Claude Code process also exits with a nonzero code.
> * A streaming input session stays alive, and you can keep sending messages, except after a session crash.
> * In TypeScript, the loop over `query()` in a streaming input session throws when the last response ends in an error result. Wrap the loop in a try block if your code needs to continue past it.

The result also includes a `stop_reason` field (`string | null` in TypeScript, `str | None` in Python) indicating why the model stopped generating on its final turn. Common values are `end_turn` (model finished normally), `max_tokens` (hit the output token limit), and `refusal` (the model declined the request). On error results that the loop produced, `stop_reason` carries the value from the last assistant response before the loop ended; the result Claude Code synthesizes after a session crash carries `null`.

To detect refusals, check `stop_reason === "refusal"` (TypeScript) or `stop_reason == "refusal"` (Python). See [`SDKResultMessage`](/docs/en/agent-sdk/typescript#sdkresultmessage) (TypeScript) or [`ResultMessage`](/docs/en/agent-sdk/python#resultmessage) (Python) for the full type.
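
Combining `subtype`, `is_error`, and `stop_reason` gives one possible classifier. The `classify` function, its outcome labels, and the `SimpleNamespace` results are hypothetical; only the field names and values come from this page.

```python
from types import SimpleNamespace


def classify(message):
    """Hypothetical helper: return an (outcome label, detail) pair."""
    if message.stop_reason == "refusal":
        return "refused", (message.result if message.subtype == "success" else message.subtype)
    if message.subtype != "success":
        return "stopped", message.subtype  # No result field to read
    if message.is_error:
        return "api_error", message.result or "(no error text)"  # Can be empty
    if message.stop_reason == "max_tokens":
        return "truncated", message.result
    return "done", message.result


# Stand-ins for ResultMessage objects
ok = SimpleNamespace(subtype="success", is_error=False, stop_reason="end_turn", result="Fixed")
failed = SimpleNamespace(subtype="success", is_error=True, stop_reason=None, result="")

print(classify(ok))  # ('done', 'Fixed')
print(classify(failed))  # ('api_error', '(no error text)')
```

Checking `subtype` before reading `result` means the code never touches `result` on a variant that lacks it.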

## Hooks

[Hooks](/docs/en/agent-sdk/hooks) are callbacks that fire at specific points in the loop: before a tool runs, after it returns, when the agent finishes, and so on. Some commonly used hooks are:

| Hook | When it fires | Common uses |
| :- | :- | :- |
| `PreToolUse` | Before a tool executes | Validate inputs, block dangerous commands |
| `PostToolUse` | After a tool returns | Audit outputs, trigger side effects |
| `UserPromptSubmit` | When a prompt is sent | Inject additional context into prompts |
| `Stop` | When the agent finishes | Validate the result, save session state |
| `SubagentStart` / `SubagentStop` | When a subagent spawns or completes | Track and aggregate parallel task results |
| `PreCompact` | Before context compaction | Archive full transcript before summarizing |

Hooks run in your application process, not inside the agent's context window, so the callbacks themselves don't consume context; only text a hook sends back to Claude, such as injected context, does. Hooks can also short-circuit the loop: when a `PreToolUse` hook rejects a tool call, the tool doesn't execute and Claude receives the rejection message instead of a tool result.
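
A minimal sketch of a `PreToolUse` callback that rejects one kind of `Bash` command. The function name `block_recursive_delete` is hypothetical, and the callback signature, input keys, and return shape are assumptions to confirm against the hooks reference. The snippet calls the hook directly with sample inputs, so it runs without the SDK.

```python
import asyncio
from typing import Any, Optional


async def block_recursive_delete(
    input_data: dict[str, Any], tool_use_id: Optional[str], context: Any
) -> dict[str, Any]:
    """Hypothetical PreToolUse hook; signature and dict keys are assumptions."""
    if input_data.get("tool_name") != "Bash":
        return {}  # Assumption: an empty dict leaves the call unchanged

    command = input_data.get("tool_input", {}).get("command", "")
    if "rm -rf" not in command:
        return {}

    # Reject the call and give Claude a reason in place of a tool result
    return {
        "hookSpecificOutput": {
            "hookEventName": "PreToolUse",
            "permissionDecision": "deny",
            "permissionDecisionReason": "Recursive deletes are not allowed.",
        }
    }


def run_hook(command: str) -> dict[str, Any]:
    """Hypothetical helper: invoke the hook with a sample Bash input."""
    sample = {"tool_name": "Bash", "tool_input": {"command": command}}
    return asyncio.run(block_recursive_delete(sample, None, None))


print(run_hook("pytest -q"))  # {}
print(run_hook("rm -rf build")["hookSpecificOutput"]["permissionDecision"])  # deny
```

A substring match is easy to bypass (for example, with `rm -fr`), so treat it as an illustration of the control flow rather than a security boundary.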

Both SDKs support all the events above. The TypeScript SDK includes additional events that Python does not yet support. See [Control execution with hooks](/docs/en/agent-sdk/hooks) for the complete event list, per-SDK availability, and the full callback API.

## Put it all together

This example combines the key concepts from this page into a single agent that fixes failing tests. It configures the agent with allowed tools (auto-approved so the agent runs autonomously), project settings, a turn limit, and a reasoning effort level. As the loop runs, it captures the session ID so you can resume later, handles the final result, and prints the total cost. The Python version reads the session ID from the result message, and the TypeScript version reads it from the `init` system message.

Because a single-shot `query()` call raises after yielding an error result, the loop is wrapped in a try block so the script exits cleanly when a limit is hit.

```python Python theme={null}
import asyncio
from claude_agent_sdk import query, ClaudeAgentOptions, ResultMessage


async def run_agent():
    session_id = None

    try:
        async for message in query(
            prompt="Find and fix the bug causing test failures in the auth module",
            options=ClaudeAgentOptions(
                allowed_tools=[
                    "Read",
                    "Edit",
                    "Bash",
                    "Glob",
                    "Grep",
                ],  # Listing tools here auto-approves them (no prompting)
                setting_sources=[
                    "project"
                ],  # Load CLAUDE.md, skills, hooks from current directory
                max_turns=30,  # Prevent runaway sessions
                effort="high",  # Thorough reasoning for complex debugging
            ),
        ):
            # Handle the final result
            if isinstance(message, ResultMessage):
                session_id = message.session_id  # Save for potential resumption

                if message.subtype == "success" and message.is_error:
                    print(f"Error: {message.result}")
                elif message.subtype == "success":
                    print(f"Done: {message.result}")
                elif message.subtype == "error_max_turns":
                    # Agent ran out of turns. Resume with a higher limit.
                    print(f"Hit turn limit. Resume session {session_id} to continue.")
                elif message.subtype == "error_max_budget_usd":
                    print("Hit budget limit.")
                else:
                    print(f"Stopped: {message.subtype}")
                if message.total_cost_usd is not None:
                    print(f"Cost: ${message.total_cost_usd:.4f}")
    except Exception as error:
        # A single-shot query() raises after yielding an error result. If the
        # failure was an error result, the branches above have
        # already run; connection or process failures yield no result message.
        print(f"Session ended with an error: {error}")


asyncio.run(run_agent())
```

```typescript TypeScript theme={null}
import { query } from "@anthropic-ai/claude-agent-sdk";

let sessionId: string | undefined;

try {
  for await (const message of query({
    prompt: "Find and fix the bug causing test failures in the auth module",
    options: {
      allowedTools: ["Read", "Edit", "Bash", "Glob", "Grep"], // Listing tools here auto-approves them (no prompting)
      settingSources: ["project"], // Load CLAUDE.md, skills, hooks from current directory
      maxTurns: 30, // Prevent runaway sessions
      effort: "high" // Thorough reasoning for complex debugging
    }
  })) {
    // Save the session ID to resume later if needed
    if (message.type === "system" && message.subtype === "init") {
      sessionId = message.session_id;
    }

    // Handle the final result
    if (message.type === "result") {
      if (message.subtype === "success" && message.is_error) {
        console.log(`Error: ${message.result}`);
      } else if (message.subtype === "success") {
        console.log(`Done: ${message.result}`);
      } else if (message.subtype === "error_max_turns") {
        // Agent ran out of turns. Resume with a higher limit.
        console.log(`Hit turn limit. Resume session ${sessionId} to continue.`);
      } else if (message.subtype === "error_max_budget_usd") {
        console.log("Hit budget limit.");
      } else {
        console.log(`Stopped: ${message.subtype}`);
      }
      console.log(`Cost: $${message.total_cost_usd.toFixed(4)}`);
    }
  }
} catch (error) {
  // A single-shot query() throws after yielding an error result. If the
  // failure was an error result, the branches above have
  // already run; connection or process failures yield no result message.
  console.log(`Session ended with an error: ${error}`);
}
```

When the agent finishes successfully, the example prints a `Done:` line with the agent's summary of the fix, then a line like `Cost: $0.0312`.
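
The example stops at `error_max_turns` and only prints the session ID. One way to act on it is to resume with a higher limit, as in this sketch. `run_once`, `run_until_done`, `fake_run`, and the doubling policy are hypothetical; in a real agent, `run_once` would wrap the `query()` loop, pass the session ID through the SDK's resume option, and return the result's subtype and session ID.

```python
import asyncio
from collections.abc import Awaitable, Callable
from typing import Optional

# Hypothetical callable: (max_turns, session ID to resume) -> (subtype, session ID)
RunOnce = Callable[[int, Optional[str]], Awaitable[tuple[str, str]]]


async def run_until_done(
    run_once: RunOnce, max_turns: int = 30, attempts: int = 3
) -> str:
    """Hypothetical helper: resume on error_max_turns, doubling the limit."""
    subtype, session_id = await run_once(max_turns, None)  # Start a new session
    for _ in range(attempts - 1):
        if subtype != "error_max_turns":
            break  # Success or a different error, so more turns won't help
        max_turns *= 2
        subtype, session_id = await run_once(max_turns, session_id)
    return subtype


calls: list[tuple[int, Optional[str]]] = []


async def fake_run(max_turns: int, resume: Optional[str]) -> tuple[str, str]:
    """Hypothetical stand-in that succeeds only once the limit reaches 100."""
    calls.append((max_turns, resume))
    return ("success" if max_turns >= 100 else "error_max_turns", "session-1")


outcome = asyncio.run(run_until_done(fake_run))
print(outcome)  # success
print(calls)  # [(30, None), (60, 'session-1'), (120, 'session-1')]
```

Capping `attempts` keeps the retries bounded, so resuming doesn't undo the protection that the turn limit provides.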

## Next steps

Now that you understand the loop, here's where to go depending on what you're building:

* **Haven't run an agent yet?** Start with the [quickstart](/docs/en/agent-sdk/quickstart) to get the SDK installed and see a full example running end to end.
* **Ready to hook into your project?** [Load CLAUDE.md, skills, and filesystem hooks](/docs/en/agent-sdk/claude-code-features) so the agent follows your project conventions automatically.
* **Building an interactive UI?** Enable [streaming](/docs/en/agent-sdk/streaming-output) to show live text and tool calls as the loop runs.
* **Need tighter control over what the agent can do?** Lock down tool access with [permissions](/docs/en/agent-sdk/permissions), and use [hooks](/docs/en/agent-sdk/hooks) to audit, block, or transform tool calls before they execute.
* **Running long or expensive tasks?** Offload isolated work to [subagents](/docs/en/agent-sdk/subagents) to keep your main context lean.
* **Deploying as a service?** See [Hosting the Agent SDK](/docs/en/agent-sdk/hosting) for container and serverless guidance, and [Session storage](/docs/en/agent-sdk/session-storage) to persist sessions to your own backend.

For the broader conceptual picture of the agentic loop (not SDK-specific), see [How Claude Code works](/docs/en/how-claude-code-works). For a practical guide to designing loops in Claude Code, from turn-based to goal-based and proactive loops, see [Loop engineering: getting started with loops](https://claude.com/blog/getting-started-with-loops) on the blog.