# Use Claude Code features in the SDK
Source: https://code.claude.com/docs/en/agent-sdk/claude-code-features

Load project instructions, skills, hooks, and other Claude Code features into your SDK agents.

The Agent SDK is built on the same foundation as Claude Code, so your SDK agents can use the same filesystem-based features: project instructions (`CLAUDE.md` and rules), skills, hooks, commands, and subagents.

When you omit `settingSources`, `query()` reads the same filesystem settings as the Claude Code CLI: user, project, and local settings, CLAUDE.md files, and `.claude/` skills, agents, and commands. To run without these, pass `settingSources: []`. Inputs such as managed policy settings and the global `~/.claude.json` config are still read. For more information, see [What settingSources does not control](#what-settingsources-does-not-control).

## Control filesystem settings with settingSources

The setting sources option ([`setting_sources`](/docs/en/agent-sdk/python#claudeagentoptions) in Python, [`settingSources`](/docs/en/agent-sdk/typescript#settingsource) in TypeScript) controls which filesystem-based settings the SDK loads. Pass an explicit list to opt in to specific sources, or pass an empty array to disable user, project, and local settings.

This example loads both user-level and project-level settings by setting `settingSources` to `["user", "project"]`:

```python Python theme={null}
from claude_agent_sdk import query, ClaudeAgentOptions, AssistantMessage, ResultMessage
import asyncio


async def main():
    async for message in query(
        prompt="Help me refactor the auth module",
        options=ClaudeAgentOptions(
            # "user" loads from ~/.claude/, "project" loads from ./.claude/ in cwd.
            # Together they give the agent access to CLAUDE.md, skills, hooks, and
            # permissions from both locations.
            setting_sources=["user", "project"],
            allowed_tools=["Read", "Edit", "Bash"],
        ),
    ):
        if isinstance(message, AssistantMessage):
            for block in message.content:
                if hasattr(block, "text"):
                    print(block.text)
        if isinstance(message, ResultMessage) and message.subtype == "success":
            print(f"\nResult: {message.result}")


asyncio.run(main())
```

```typescript TypeScript theme={null}
import { query } from "@anthropic-ai/claude-agent-sdk";

for await (const message of query({
  prompt: "Help me refactor the auth module",
  options: {
    // "user" loads from ~/.claude/, "project" loads from ./.claude/ in cwd.
    // Together they give the agent access to CLAUDE.md, skills, hooks, and
    // permissions from both locations.
    settingSources: ["user", "project"],
    allowedTools: ["Read", "Edit", "Bash"]
  }
})) {
  if (message.type === "assistant") {
    for (const block of message.message.content) {
      if (block.type === "text") console.log(block.text);
    }
  }
  if (message.type === "result" && message.subtype === "success") {
    console.log(`\nResult: ${message.result}`);
  }
}
```

When you run either version, the assistant's response prints to stdout, followed by a final result line if the run completes successfully.

Each source loads settings from a specific location, where `<cwd>` is the working directory you pass via the `cwd` option, or the process's current directory if unset. For the full type definition, see [`SettingSource`](/docs/en/agent-sdk/typescript#settingsource) (TypeScript) or [`SettingSource`](/docs/en/agent-sdk/python#settingsource) (Python).

| Source | What it loads | Location |
| :- | :- | :- |
| `"project"` | Project `settings.json` and hooks; project CLAUDE.md and `.claude/rules/*.md`; project skills, commands, and subagents | `<cwd>/.claude/` for `settings.json` and hooks. `<cwd>` and its [parent directories](/docs/en/memory#how-claude-md-files-load) for CLAUDE.md and rules. `<cwd>` and every parent directory up to the repository root for skills, commands, and subagents. Also the `.claude/skills/`, `.claude/commands/`, and `.claude/agents/` folders of each directory you pass through the `additionalDirectories` or `add_dirs` option, which the SDK passes to Claude Code as [`--add-dir`](/docs/en/permissions#additional-directories-grant-file-access-not-configuration) |
| `"user"` | User `settings.json`; user CLAUDE.md and `~/.claude/rules/*.md`; user skills, commands, and subagents | `~/.claude/` for `settings.json`, CLAUDE.md, and rules; `~/.claude/skills/`, `~/.claude/commands/`, and `~/.claude/agents/` for skills, commands, and subagents |
| `"local"` | CLAUDE.local.md, `.claude/settings.local.json` | `<cwd>/.claude/` for `settings.local.json`, which [can also load from the repository's root](/docs/en/settings#where-claude-code-keeps-the-local-file-in-a-git-repository) when `<cwd>` is inside a git repository; `<cwd>` and its parent directories for CLAUDE.local.md |

Omitting `settingSources` is equivalent to `["user", "project", "local"]`.
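
Omitting the option and passing an empty list have opposite effects. The sketch below models which settings file each source points to. `settings_files` and the example paths are hypothetical and not part of the SDK, and the sketch ignores the case where `settings.local.json` loads from the repository root.

```python
from pathlib import PurePosixPath


def settings_files(cwd, home, sources=None):
    """Hypothetical helper (not an SDK API): settings file for each source."""
    if sources is None:
        # Omitting the option behaves like passing all three sources.
        sources = ["user", "project", "local"]
    locations = {
        "user": home / ".claude" / "settings.json",
        "project": cwd / ".claude" / "settings.json",
        # Simplification: ignores the repository-root location for this file.
        "local": cwd / ".claude" / "settings.local.json",
    }
    return [str(locations[source]) for source in sources]


# Hypothetical example paths
cwd = PurePosixPath("/work/app")
home = PurePosixPath("/home/dev")

omitted = settings_files(cwd, home)  # all three files
empty = settings_files(cwd, home, [])  # no files
print(omitted)
print(empty)
```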

The `cwd` option determines where the SDK looks for project-level inputs. Project `settings.json` loads from `<cwd>/.claude/` with no parent-directory fallback.
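
The three kinds of project input search different ranges of directories, which matters when `cwd` is a subfolder of a repository. This is a rough model of those ranges, not the SDK's loader. The helper names and paths are hypothetical. CLAUDE.md and rules load from `cwd` and its parent directories, and skills live in a `.claude/skills/` folder at each level up to the repository root.

```python
from pathlib import PurePosixPath


def ancestors(path, stop=None):
    """Yield path and each parent, ending at stop (inclusive) if given."""
    for directory in (path, *path.parents):
        yield directory
        if directory == stop:
            return


def project_search_dirs(cwd, repo_root):
    """Hypothetical model (not an SDK API) of where project inputs are found."""
    return {
        # No parent-directory fallback for project settings.json.
        "settings": [cwd / ".claude"],
        # cwd and its parent directories for CLAUDE.md and rules.
        "claude_md": list(ancestors(cwd)),
        # Skills stop at the repository root.
        "skills": [d / ".claude" / "skills" for d in ancestors(cwd, repo_root)],
    }


# Hypothetical monorepo layout
dirs = project_search_dirs(
    cwd=PurePosixPath("/work/repo/services/api"),
    repo_root=PurePosixPath("/work/repo"),
)
for kind, paths in dirs.items():
    print(kind, [str(p) for p in paths])
```

In this layout, a `settings.json` at `/work/repo/.claude/` would not load, while skills at `/work/repo/.claude/skills/` would.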

### What settingSources does not control

`settingSources` covers user, project, and local settings. A few inputs are read regardless of its value:

| Input | Behavior | To disable |
| :- | :- | :- |
| Managed policy settings | Endpoint-managed policy, such as an MDM plist, registry policy, or managed settings file, loads from the host. [Server-managed settings](/docs/en/server-managed-settings) are fetched on an [eligible configuration](/docs/en/server-managed-settings#platform-availability) when the session authenticates with a qualifying credential, such as an organization OAuth login, a directly configured API key, or a `user_oauth` [Anthropic profile](/docs/en/authentication#anthropic-profiles-and-federation-credentials) | Endpoint policy: remove the managed settings file, plist, or registry policy from the host. Server-managed settings: an [Owner](/docs/en/server-managed-settings#access-control) in your Claude organization controls them; you can't disable them from the SDK |
| `~/.claude.json` global config | Read with any `settingSources` value. To load the file's MCP servers, include the `"user"` source for user-scope servers and the `"local"` source for local-scope servers | Relocate with `CLAUDE_CONFIG_DIR` in `env` |
| Auto memory at `~/.claude/projects/<project>/memory/` | Loaded into the system prompt at session start. The agent writes new memories there with the standard `Write` and `Edit` tools rather than a dedicated memory tool, so those tools must be enabled for the agent to save memories | Set `autoMemoryEnabled: false` in settings, or `CLAUDE_CODE_DISABLE_AUTO_MEMORY=1` in `env` |
| [claude.ai MCP connectors](/docs/en/mcp#use-mcp-servers-from-claude-ai) | Loaded when the session authenticates with your claude.ai login. Not loaded when `CLAUDE_CODE_OAUTH_TOKEN` holds a token from [`claude setup-token`](/docs/en/authentication#generate-a-long-lived-token). Passing `mcpServers: {}` does not suppress the connectors | Pass the `strictMcpConfig: true` option, set [`disableClaudeAiConnectors: true`](/docs/en/mcp#disable-claude-ai-connectors) in settings, or set `ENABLE_CLAUDEAI_MCP_SERVERS=false` in `env` |
| [`sandbox.credentials`](/docs/en/settings-reference#sandbox-credentials) `deny` entries and file `mask` entries in `~/.claude/settings.json` | When the [command sandbox](/docs/en/sandboxing) runs, Claude Code applies the `deny` entries and keeps the `credentials.files` `mask` entries as restrictions even when `settingSources` excludes user settings. Claude Code uses these entries only to narrow what sandboxed commands can access | Remove the entries from `~/.claude/settings.json` |

> [!WARNING]
>
> Do not rely on default `query()` options for multi-tenant isolation. Because the inputs above are read regardless of `settingSources`, an SDK process can pick up host-level configuration and per-directory memory. For multi-tenant deployments, run each tenant in its own filesystem and set `settingSources: []` plus `CLAUDE_CODE_DISABLE_AUTO_MEMORY=1` in `env`. [Server-managed settings](/docs/en/server-managed-settings) are fetched when the process authenticates with an organization credential; filesystem isolation does not remove them. See [Secure deployment](/docs/en/agent-sdk/secure-deployment).
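
The settings from the warning and the table can be collected into one set of per-tenant options. This is a minimal sketch: `tenant_options` and the `workspace`/`config` folder layout are assumptions, and the function only builds keyword arguments. It does not isolate the filesystem or turn off managed settings.

```python
from pathlib import PurePosixPath


def tenant_options(tenant_root):
    """Hypothetical helper: keyword arguments for ClaudeAgentOptions."""
    return {
        "cwd": str(tenant_root / "workspace"),  # assumed folder name
        "setting_sources": [],  # skip user, project, and local settings
        "env": {
            # Relocate the global config (assumed folder name).
            "CLAUDE_CONFIG_DIR": str(tenant_root / "config"),
            # Turn off auto memory.
            "CLAUDE_CODE_DISABLE_AUTO_MEMORY": "1",
            # Turn off claude.ai MCP connectors.
            "ENABLE_CLAUDEAI_MCP_SERVERS": "false",
        },
    }


# Hypothetical tenant directory
options = tenant_options(PurePosixPath("/srv/tenants/acme"))
print(options)
```

You would then pass the result as `ClaudeAgentOptions(**options)` from a process that already runs in the tenant's own filesystem.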

## Project instructions (CLAUDE.md and rules)

`CLAUDE.md` files and `.claude/rules/*.md` files give your agent persistent context about your project: coding conventions, build commands, architecture decisions, and instructions. When `settingSources` includes `"project"`, as in the [`settingSources` example](#control-filesystem-settings-with-settingsources), the SDK loads these files into context at session start. The agent then follows your project conventions without you repeating them in every prompt.
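
Because these are plain files, you can also generate them before calling `query()`. The sketch below writes a small set of instructions into a temporary project. The helper name, the `testing.md` filename, and the instruction text are all placeholders.

```python
import tempfile
from pathlib import Path


def scaffold_instructions(project):
    """Hypothetical helper: write CLAUDE.md and one rules file."""
    rules = project / ".claude" / "rules"
    rules.mkdir(parents=True, exist_ok=True)
    # Placeholder instruction text
    (project / "CLAUDE.md").write_text(
        "# Project notes\n\nBuild with `make build`.\n", encoding="utf-8"
    )
    (rules / "testing.md").write_text(
        "Run the test suite before finishing a task.\n", encoding="utf-8"
    )
    return sorted(p.relative_to(project).as_posix() for p in project.rglob("*.md"))


with tempfile.TemporaryDirectory() as tmp:
    created = scaffold_instructions(Path(tmp))
print(created)  # ['.claude/rules/testing.md', 'CLAUDE.md']
```

Pointing `cwd` at such a directory with `setting_sources=["project"]` should load both files.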

### CLAUDE.md load locations

| Level | Location | When loaded |
| :- | :- | :- |
| Project (root) | `<cwd>/CLAUDE.md` or `<cwd>/.claude/CLAUDE.md` | `settingSources` includes `"project"` |
| Project rules | `<cwd>/.claude/rules/*.md` and `.claude/rules/*.md` in parent directories | `settingSources` includes `"project"` |
| Project (parent dirs) | `CLAUDE.md` files in directories above `cwd` | `settingSources` includes `"project"`, loaded at session start |
| Project (child dirs) | `CLAUDE.md` files in subdirectories of `cwd` | `settingSources` includes `"project"`, loaded [on demand](/docs/en/memory#how-claude-md-files-load) |
| Local | `<cwd>/CLAUDE.local.md` and `CLAUDE.local.md` in parent directories | `settingSources` includes `"local"` |
| User | `~/.claude/CLAUDE.md` | `settingSources` includes `"user"` |
| User rules | `~/.claude/rules/*.md` | `settingSources` includes `"user"` |

All levels are additive: if both project and user CLAUDE.md files exist, the agent sees both. There is no hard precedence rule between levels; if instructions conflict, the outcome depends on how Claude interprets them. Write non-conflicting rules, or state precedence explicitly in the more specific file ("These project instructions override any conflicting user-level defaults").
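
To see which instructions might conflict, it can help to list the files that exist at each level. This sketch follows the table above for files loaded at session start and leaves out child directories, which load on demand. `startup_instruction_files` is a hypothetical helper, and the order it returns is not meant to reflect load order or precedence.

```python
import tempfile
from pathlib import Path


def startup_instruction_files(cwd, home, sources):
    """Hypothetical helper (not an SDK API): existing instruction files."""
    candidates = []
    if "user" in sources:
        candidates.append(home / ".claude" / "CLAUDE.md")
        candidates += sorted((home / ".claude" / "rules").glob("*.md"))
    if "project" in sources:
        candidates.append(cwd / ".claude" / "CLAUDE.md")
    for directory in (cwd, *cwd.parents):
        if "project" in sources:
            candidates.append(directory / "CLAUDE.md")
            candidates += sorted((directory / ".claude" / "rules").glob("*.md"))
        if "local" in sources:
            candidates.append(directory / "CLAUDE.local.md")
    # Drop duplicates and files that do not exist.
    return [p for p in dict.fromkeys(candidates) if p.is_file()]


with tempfile.TemporaryDirectory() as tmp:
    root = Path(tmp)
    # Hypothetical layout: a home directory and a repo with an app subfolder
    for name in ["home/.claude/CLAUDE.md", "repo/CLAUDE.md", "repo/app/CLAUDE.local.md"]:
        path = root / name
        path.parent.mkdir(parents=True, exist_ok=True)
        path.write_text("placeholder\n", encoding="utf-8")

    files = startup_instruction_files(
        root / "repo" / "app", root / "home", ["user", "project"]
    )
    # Ignore anything found above the temporary directory.
    loaded = {p.relative_to(root).as_posix() for p in files if root in p.parents}
print(sorted(loaded))  # ['home/.claude/CLAUDE.md', 'repo/CLAUDE.md']
```

Both the user file and the parent-directory file appear, while `CLAUDE.local.md` is left out because `"local"` is not in the list.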

> [!TIP]
>
> You can also inject context directly via `systemPrompt` without using CLAUDE.md files. See [Modify system prompts](/docs/en/agent-sdk/modifying-system-prompts). Use CLAUDE.md when you want the same context shared between interactive Claude Code sessions and your SDK agents.

For how to structure and organize CLAUDE.md content, see [Manage Claude's memory](/docs/en/memory).

## Skills

Skills are Markdown files that give your agent specialized knowledge and invocable workflows. Unlike `CLAUDE.md`, which loads every session, skills load on demand: the agent receives skill descriptions at startup and loads a skill's full content when it becomes relevant.

The SDK discovers skills on the filesystem through `settingSources`. When you omit the `skills` option on `query()`, discovered user and project skills are enabled and the Skill tool is available, matching CLI behavior. To control which skills the main agent can invoke, set `skills` to `"all"`, a list of skill names, or `[]` to disable all skills. If you also pass a `tools` list, include `"Skill"` so Claude can invoke skills.

```python Python theme={null}
from claude_agent_sdk import query, ClaudeAgentOptions, ResultMessage
import asyncio


# Skills in .claude/skills/ are discovered automatically
# when settingSources includes "project"
async def main():
    async for message in query(
        prompt="Review this PR using our code review checklist",
        options=ClaudeAgentOptions(
            setting_sources=["user", "project"],
            skills="all",
            allowed_tools=["Read", "Grep", "Glob"],
        ),
    ):
        if isinstance(message, ResultMessage) and message.subtype == "success":
            print(message.result)


asyncio.run(main())
```

```typescript TypeScript theme={null}
import { query } from "@anthropic-ai/claude-agent-sdk";

// Skills in .claude/skills/ are discovered automatically
// when settingSources includes "project"
for await (const message of query({
  prompt: "Review this PR using our code review checklist",
  options: {
    settingSources: ["user", "project"],
    skills: "all",
    allowedTools: ["Read", "Grep", "Glob"]
  }
})) {
  if (message.type === "result" && message.subtype === "success") {
    console.log(message.result);
  }
}
```
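
The way `skills` and `tools` combine can be summarized as a small function. This is a simplified model of the rules described above, not SDK code, and `invocable_skills` and the skill names are hypothetical.

```python
def invocable_skills(discovered, skills=None, tools=None):
    """Hypothetical model: skills the main agent can invoke."""
    # An explicit tools list without "Skill" leaves no way to invoke skills.
    if tools is not None and "Skill" not in tools:
        return []
    # Omitting skills or passing "all" keeps every discovered skill.
    if skills is None or skills == "all":
        return list(discovered)
    # A list (possibly empty) keeps only the named skills.
    return [name for name in discovered if name in skills]


found = ["code-review", "deploy"]  # hypothetical skill names

print(invocable_skills(found))  # ['code-review', 'deploy']
print(invocable_skills(found, skills=["deploy"]))  # ['deploy']
print(invocable_skills(found, skills=[]))  # []
print(invocable_skills(found, skills="all", tools=["Read"]))  # []
```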

> [!NOTE]
>
> Skills must be created as filesystem artifacts (`.claude/skills/<name>/SKILL.md`). The SDK does not have a programmatic API for registering skills. See [Agent Skills in the SDK](/docs/en/agent-sdk/skills) for full details.
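
If your application needs to produce a skill at runtime, one option is to write the file before calling `query()`. This minimal sketch assumes a `SKILL.md` with YAML frontmatter holding `name` and `description`; check the skills guide for the full format. The `write_skill` helper and the skill content are hypothetical.

```python
import tempfile
from pathlib import Path


def write_skill(project, name, description, body):
    """Hypothetical helper: create .claude/skills/<name>/SKILL.md."""
    skill_dir = project / ".claude" / "skills" / name
    skill_dir.mkdir(parents=True, exist_ok=True)
    path = skill_dir / "SKILL.md"
    # Assumption: description is one plain line that needs no YAML quoting.
    path.write_text(
        f"---\nname: {name}\ndescription: {description}\n---\n\n{body}\n",
        encoding="utf-8",
    )
    return path


with tempfile.TemporaryDirectory() as tmp:
    project = Path(tmp)
    skill = write_skill(
        project,
        name="code-review",  # placeholder skill
        description="Checklist to follow when reviewing a pull request",
        body="1. Check test coverage.\n2. Check error handling.",
    )
    location = skill.relative_to(project).as_posix()
    content = skill.read_text(encoding="utf-8")
print(location)  # .claude/skills/code-review/SKILL.md
```

The description is what the agent sees at startup, so it should say when the skill applies.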

## Hooks

The SDK supports two ways to define hooks, and they run side by side:

* **Filesystem hooks:** shell commands defined in `settings.json`, loaded when `settingSources` includes the relevant source. These are the same hooks you'd configure for [interactive Claude Code sessions](/docs/en/hooks-guide).
* **Programmatic hooks:** callback functions passed directly to `query()`. These run in your application process and can return structured decisions. See [Control execution with hooks](/docs/en/agent-sdk/hooks).
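
A filesystem hook is an entry under the `hooks` key in `settings.json`. The sketch below appends a `"command"` hook to a project's settings without overwriting other keys. The `add_command_hook` helper and the script path are hypothetical, and the JSON shape should be checked against the [hooks reference](/docs/en/hooks).

```python
import json
import tempfile
from pathlib import Path


def add_command_hook(project, event, matcher, command):
    """Hypothetical helper: append a command hook to .claude/settings.json."""
    path = project / ".claude" / "settings.json"
    path.parent.mkdir(parents=True, exist_ok=True)
    # Start from the existing settings so unrelated keys are preserved.
    settings = json.loads(path.read_text(encoding="utf-8")) if path.exists() else {}
    entry = {"matcher": matcher, "hooks": [{"type": "command", "command": command}]}
    settings.setdefault("hooks", {}).setdefault(event, []).append(entry)
    path.write_text(json.dumps(settings, indent=2), encoding="utf-8")
    return path


with tempfile.TemporaryDirectory() as tmp:
    # "./scripts/audit-bash.sh" is a placeholder for your own script.
    written = add_command_hook(Path(tmp), "PreToolUse", "Bash", "./scripts/audit-bash.sh")
    saved = json.loads(written.read_text(encoding="utf-8"))
print(json.dumps(saved, indent=2))
```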

This example adds a programmatic `PreToolUse` hook that checks each Bash command before it runs. The hook denies commands that contain `rm -rf` and gives Claude the reason. Other commands go through the normal [permission flow](/docs/en/agent-sdk/permissions#how-permissions-are-evaluated):

```python Python theme={null}
from claude_agent_sdk import query, ClaudeAgentOptions, HookMatcher, ResultMessage
import asyncio


# PreToolUse hook callback. Positional args:
#   input_data: HookInput dict with tool_name, tool_input, hook_event_name
#   tool_use_id: str | None, the ID of the tool call being intercepted
#   context: HookContext, reserved for future abort-signal support
async def audit_bash(input_data, tool_use_id, context):
    command = input_data.get("tool_input", {}).get("command", "")
    if "rm -rf" in command:
        return {
            "hookSpecificOutput": {
                "hookEventName": "PreToolUse",
                "permissionDecision": "deny",
                "permissionDecisionReason": "Destructive command blocked",
            }
        }
    return {}  # Empty dict: no decision, normal permissions apply


# Filesystem hooks from .claude/settings.json run automatically
# when settingSources loads them. You can also add programmatic hooks:
async def main():
    async for message in query(
        prompt="Refactor the auth module",
        options=ClaudeAgentOptions(
            setting_sources=["project"],  # Loads hooks from .claude/settings.json
            hooks={
                "PreToolUse": [
                    HookMatcher(matcher="Bash", hooks=[audit_bash]),
                ]
            },
        ),
    ):
        if isinstance(message, ResultMessage) and message.subtype == "success":
            print(message.result)


asyncio.run(main())
```

```typescript TypeScript theme={null}
import { query, type HookInput, type HookJSONOutput } from "@anthropic-ai/claude-agent-sdk";

// PreToolUse hook callback. HookInput is a discriminated union on
// hook_event_name, so narrowing on it gives TypeScript the right
// tool_input shape for this event.
const auditBash = async (input: HookInput): Promise<HookJSONOutput> => {
  if (input.hook_event_name !== "PreToolUse") return {};
  const toolInput = input.tool_input as { command?: string };
  if (toolInput.command?.includes("rm -rf")) {
    return {
      hookSpecificOutput: {
        hookEventName: "PreToolUse",
        permissionDecision: "deny",
        permissionDecisionReason: "Destructive command blocked",
      },
    };
  }
  return {}; // Empty object: no decision, normal permissions apply
};

// Filesystem hooks from .claude/settings.json run automatically
// when settingSources loads them. You can also add programmatic hooks:
for await (const message of query({
  prompt: "Refactor the auth module",
  options: {
    settingSources: ["project"], // Loads hooks from .claude/settings.json
    hooks: {
      PreToolUse: [{ matcher: "Bash", hooks: [auditBash] }]
    }
  }
})) {
  if (message.type === "result" && message.subtype === "success") {
    console.log(message.result);
  }
}
```
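
A substring match on `rm -rf` misses equivalent spellings such as `rm -fr` or `rm -r -f`. Because a hook callback is an ordinary async function, you can tighten the check and test it without starting an agent. This sketch tokenizes the command with `shlex`; the function names are hypothetical, and it is still a heuristic rather than a security boundary.

```python
import asyncio
import shlex


def is_recursive_force_rm(command):
    """Hypothetical heuristic: spot rm with recursive and force flags."""
    lexer = shlex.shlex(command, posix=True, punctuation_chars=True)
    lexer.whitespace_split = True  # split on spaces and on ; & | ( ) < >
    try:
        tokens = list(lexer)
    except ValueError:
        return True  # unbalanced quotes: block rather than guess
    for i, token in enumerate(tokens):
        if token.rsplit("/", 1)[-1] != "rm":
            continue
        # Scans all later tokens, so it can over-block chained commands.
        args = tokens[i + 1 :]
        short = "".join(a[1:] for a in args if a.startswith("-") and not a.startswith("--"))
        recursive = "r" in short.lower() or "--recursive" in args
        force = "f" in short or "--force" in args
        if recursive and force:
            return True
    return False


async def audit_bash_strict(input_data, tool_use_id, context):
    command = input_data.get("tool_input", {}).get("command", "")
    if is_recursive_force_rm(command):
        return {
            "hookSpecificOutput": {
                "hookEventName": "PreToolUse",
                "permissionDecision": "deny",
                "permissionDecisionReason": "Destructive command blocked",
            }
        }
    return {}  # no decision, normal permissions apply


def is_denied(command):
    """Call the hook directly with a hand-built input."""
    result = asyncio.run(audit_bash_strict({"tool_input": {"command": command}}, None, None))
    return bool(result)


print(is_denied("cd build;rm -r -f out"))  # True
print(is_denied("rm notes.txt"))  # False
```

Commands built through variables, subshell strings, or other programs can still slip past a check like this, so pair it with [permissions](/docs/en/agent-sdk/permissions) and [sandboxing](/docs/en/sandboxing).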

### When to use which hook type

| Hook type | Best for |
| :- | :- |
| **Filesystem** (`settings.json`) | Sharing hooks between CLI and SDK sessions. Supports `"command"` (shell scripts), `"http"` (POST to an endpoint), `"mcp_tool"` (call a connected MCP server's tool), `"prompt"` (LLM evaluates a prompt), and `"agent"` (spawns a verifier agent). These fire in the main agent and any subagents it spawns. |
| **Programmatic** (callbacks in `query()`) | Application-specific logic, structured decisions, and in-process integration. These also fire inside subagents. The hook input (the callback's first argument) carries `agent_id` and `agent_type` fields that identify which agent fired the hook. |
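
The `agent_type` field lets one callback apply different rules to different agents. As a sketch, this hook denies file edits from a hypothetical subagent named `researcher`. It reads the field with `.get()` on the assumption that it may be missing for the main agent.

```python
import asyncio

READ_ONLY_AGENTS = {"researcher"}  # hypothetical subagent name


async def keep_researcher_read_only(input_data, tool_use_id, context):
    # Assumption: agent_type may be absent, so .get() returns None.
    agent_type = input_data.get("agent_type")
    if agent_type in READ_ONLY_AGENTS and input_data.get("tool_name") in {"Write", "Edit"}:
        return {
            "hookSpecificOutput": {
                "hookEventName": "PreToolUse",
                "permissionDecision": "deny",
                "permissionDecisionReason": f"{agent_type} may not edit files",
            }
        }
    return {}  # no decision, normal permissions apply


# Hand-built inputs that stand in for real hook events
from_subagent = asyncio.run(
    keep_researcher_read_only({"tool_name": "Edit", "agent_type": "researcher"}, None, None)
)
from_main = asyncio.run(keep_researcher_read_only({"tool_name": "Edit"}, None, None))
print(from_subagent["hookSpecificOutput"]["permissionDecision"])  # deny
print(from_main)  # {}
```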

> [!NOTE]
>
> The TypeScript SDK supports hook events that the Python SDK does not, including `SessionStart`, `SessionEnd`, `TeammateIdle`, and `TaskCompleted`. See the [hooks guide](/docs/en/agent-sdk/hooks) for the full event compatibility table.

For full details on programmatic hooks, see [Control execution with hooks](/docs/en/agent-sdk/hooks). For filesystem hook syntax, see [Hooks](/docs/en/hooks).

## Choose the right feature

The Agent SDK offers several ways to extend your agent's behavior. If you're unsure which to use, this table maps common goals to the matching feature.

| What you want to do | Use | SDK surface |
| :- | :- | :- |
| Set project conventions your agent always follows | [CLAUDE.md](/docs/en/memory) | `settingSources: ["project"]` loads it automatically |
| Give the agent reference material it loads when relevant | [Skills](/docs/en/agent-sdk/skills) | `settingSources` + `skills` option |
| Run a reusable workflow (deploy, review, release) | [User-invocable skills](/docs/en/agent-sdk/skills) | `settingSources` + `skills` option |
| Delegate an isolated subtask to a fresh context (research, review) | [Subagents](/docs/en/agent-sdk/subagents) | `agents` parameter + `allowedTools: ["Agent"]` |
| Coordinate multiple Claude Code instances with shared task lists and direct inter-agent messaging | [Agent teams](/docs/en/agent-teams) | Not directly configured via SDK options. Agent teams are a CLI feature where one session acts as the team lead, coordinating work across independent teammates |
| Run deterministic logic on tool calls (audit, block, transform) | [Hooks](/docs/en/agent-sdk/hooks) | `hooks` parameter with callbacks, or shell scripts loaded via `settingSources` |
| Give Claude structured tool access to an external service | [MCP](/docs/en/agent-sdk/mcp) | `mcpServers` parameter |
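
These features are not exclusive, and several can share one configuration. The sketch below builds keyword arguments that combine most rows of the table, relying on subagents and hooks from the project's `.claude/` folder instead of inline definitions. The skill name, the `tracker` MCP server, its launch command, and its tool name are all hypothetical.

```python
# Hypothetical MCP server and tool names
server, tool = "tracker", "search_issues"

options = {
    # Loads CLAUDE.md, rules, filesystem hooks, skills, and .claude/agents/
    "setting_sources": ["project"],
    # Limit the main agent to one (hypothetical) skill
    "skills": ["code-review"],
    # Local MCP server started with a placeholder command
    "mcp_servers": {server: {"command": "node", "args": ["./tracker-mcp.js"]}},
    "allowed_tools": [
        "Read",
        "Grep",
        "Agent",  # delegate to subagents
        f"mcp__{server}__{tool}",  # MCP tools are named mcp__<server>__<tool>
    ],
}
print(options["allowed_tools"])
```

You would pass the result as `ClaudeAgentOptions(**options)`.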

Every feature you enable adds to your agent's context window. For per-feature costs and how these features layer together, see [Extend Claude Code](/docs/en/features-overview#understand-context-costs).

## Related resources

* [Extend Claude Code](/docs/en/features-overview): Conceptual overview of all extension features, with comparison tables and context cost analysis
* [Skills in the SDK](/docs/en/agent-sdk/skills): Full guide to using skills programmatically
* [Subagents](/docs/en/agent-sdk/subagents): Define and invoke subagents for isolated subtasks
* [Hooks](/docs/en/agent-sdk/hooks): Intercept and control agent behavior at key execution points
* [Permissions](/docs/en/agent-sdk/permissions): Control tool access with modes, rules, and callbacks
* [System prompts](/docs/en/agent-sdk/modifying-system-prompts): Inject context without CLAUDE.md files