# Configure your agent
Source: https://code.claude.com/docs/en/agent-sdk/configuration

Configure Agent SDK sessions: compose the options object, set the model, environment, and limits, and find each feature option's page.

An Agent SDK session reads configuration from settings files, environment variables, and the `options` object you pass when you start it. This page shows how to compose the `options` object and which behavior you control through settings files and environment variables.

For every option's type and default, see the [`Options`](/docs/en/agent-sdk/typescript#options) (TypeScript) and [`ClaudeAgentOptions`](/docs/en/agent-sdk/python#claudeagentoptions) (Python) references.

## Pass options to a session

To configure a session, pass `query()` an options object: `Options` in TypeScript or `ClaudeAgentOptions` in Python. Each field is optional.

This example summarizes a project's open TODOs. It sets these options, shown as TypeScript / Python:

* **`model`**: picks the model
* **`allowedTools` / `allowed_tools`**: pre-approves the listed tools. Tools outside the list stay available. See [Allow and deny rules](/docs/en/agent-sdk/permissions#allow-and-deny-rules).
* **`maxTurns` / `max_turns`**: caps the turn count
* **`cwd`**: sets the working directory

```typescript TypeScript theme={null}
import { query } from "@anthropic-ai/claude-agent-sdk";

for await (const message of query({
  prompt: "Summarize the open TODOs in this repo",
  options: {
    model: "claude-sonnet-5",
    allowedTools: ["Read", "Glob", "Grep"],
    maxTurns: 8,
    cwd: "/path/to/repo",
  },
})) {
  // Print only the final result, and only when the run succeeded.
  if (message.type === "result" && message.subtype === "success" && !message.is_error) {
    console.log(message.result);
  }
}
```

```python Python theme={null}
import asyncio

from claude_agent_sdk import ClaudeAgentOptions, ResultMessage, query

async def main():
    options = ClaudeAgentOptions(
        model="claude-sonnet-5",
        allowed_tools=["Read", "Glob", "Grep"],
        max_turns=8,
        cwd="/path/to/repo",
    )

    async for message in query(
        prompt="Summarize the open TODOs in this repo",
        options=options,
    ):
        # Print only the final result, and only when the run succeeded.
        if isinstance(message, ResultMessage) and not message.is_error:
            print(message.result)

asyncio.run(main())
```

Point `cwd` at one of your own projects and run the example. The summary of that project's open TODOs prints when the result message arrives.

## Load settings files

[Settings files](/docs/en/settings#settings-files-and-who-they-affect) such as `.claude/settings.json` hold permission rules, hooks, and other Claude Code configuration. With default options, your agent loads the same user, project, and local settings files as the Claude Code CLI.

To keep personal or project settings out of your agent, list the sources you want in `settingSources` (TypeScript) or `setting_sources` (Python). The same list controls which CLAUDE.md files load. Pass `[]` to skip all three sources.

This example loads the project's shared settings and skips user and local settings:

```typescript TypeScript theme={null}
const options = {
  settingSources: ["project" as const],
};
```

```python Python theme={null}
from claude_agent_sdk import ClaudeAgentOptions

options = ClaudeAgentOptions(
    setting_sources=["project"],
)
```
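
An unset list and an empty list have opposite effects, which is easy to miss in code that wraps the SDK. This minimal sketch models that rule with a hypothetical `sources_that_load` helper. It assumes `None` stands for "option left unset" and that the three sources are named `user`, `project`, and `local`.

```python Python theme={null}
from typing import Optional, Sequence

# Assumed names for the three filesystem sources.
ALL_SOURCES = ("user", "project", "local")


def sources_that_load(setting_sources: Optional[Sequence[str]]) -> list[str]:
    """Hypothetical helper, not part of the SDK: report which sources load."""
    # Test for None explicitly. `if not setting_sources` would also match [].
    if setting_sources is None:
        return list(ALL_SOURCES)
    return [source for source in ALL_SOURCES if source in setting_sources]


print(sources_that_load(None))         # ['user', 'project', 'local']
print(sources_that_load([]))           # []
print(sources_that_load(["project"]))  # ['project']
```

The sketch covers only the three listed sources, so inputs that load independently of the list don't appear in its output.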

For what each source covers and which inputs load independently of the list, such as managed policy, see [Use Claude Code features in the SDK](/docs/en/agent-sdk/claude-code-features).

To add settings for one session, pass a settings file path or an inline JSON string in the `settings` option. TypeScript also accepts a settings object. For how your values combine with settings files, see the precedence order for [TypeScript](/docs/en/agent-sdk/typescript#settings-precedence) and [Python](/docs/en/agent-sdk/python#settings-precedence).
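
Python takes a path or a string here, so one way to keep inline settings readable is to write a dict and serialize it. In this sketch, the `permissions.deny` rule is an assumed example of a settings file key, and `option_fields` is a hypothetical name for the keyword arguments.

```python Python theme={null}
import json

# Settings file keys, not options fields. The deny rule is an illustrative assumption.
session_settings = {
    "outputStyle": "Explanatory",
    "permissions": {"deny": ["Read(./.env)"]},
}

# The Python `settings` option expects a string, so serialize the dict first.
option_fields = {
    "setting_sources": ["project"],
    "settings": json.dumps(session_settings),
}

print(option_fields["settings"])
```

Pass the fields along with `ClaudeAgentOptions(**option_fields)`. Serializing with `json.dumps` avoids the quoting mistakes that come with hand-written JSON strings.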

## Choose a model

Unless the `model` option, your settings, or your environment selects a model, a new session starts on [Claude Code's default model](/docs/en/model-config#default-model-setting). For which of those sources takes precedence, see [Setting your model](/docs/en/model-config#setting-your-model). Set `model` to pin a specific model, or to pick a smaller one for faster, cheaper agents. The option accepts a model alias or a full model name. [Model aliases](/docs/en/model-config#model-aliases) lists the aliases and the versions they resolve to.

Set `fallbackModel` (TypeScript) or `fallback_model` (Python) to name a backup model. When the primary model is overloaded or unavailable, the session switches to the backup. The session retries the primary at the start of each user turn, so it returns to the primary once the outage passes.

In either language, the option accepts a single model or a comma-separated list of backups. For the order and the chain cap, see [Fallback model chains](/docs/en/model-config#fallback-model-chains). In TypeScript, a fallback equal to `model` throws an error at startup.

The examples below show a fallback list in TypeScript and a single fallback in Python:

```typescript TypeScript theme={null}
const options = {
  model: "claude-fable-5",
  fallbackModel: "claude-opus-5,claude-sonnet-5",
};
```

```python Python theme={null}
from claude_agent_sdk import ClaudeAgentOptions

options = ClaudeAgentOptions(
    model="claude-fable-5",
    fallback_model="claude-opus-5",
)
```
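
If the primary model and the backups come from your own configuration, they can overlap. The hypothetical `fallback_chain` helper below is a sketch of one way to build the comma-separated value while leaving out the primary and any repeats. It doesn't enforce the chain cap.

```python Python theme={null}
def fallback_chain(model: str, backups: list[str]) -> str:
    """Hypothetical helper, not part of the SDK: build the fallback string."""
    # dict.fromkeys drops duplicates while keeping the original order.
    unique = list(dict.fromkeys(name for name in backups if name != model))
    if not unique:
        raise ValueError("no backup model differs from the primary")
    return ",".join(unique)


chain = fallback_chain(
    "claude-fable-5",
    ["claude-fable-5", "claude-opus-5", "claude-sonnet-5", "claude-opus-5"],
)
print(chain)  # claude-opus-5,claude-sonnet-5
```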

> [!NOTE]
>
> The [Messages API](https://platform.claude.com/docs/en/api/messages) request parameters `temperature`, `top_p`, and `max_tokens` have no fields on the options object in either language. Set the [effort level](/docs/en/agent-sdk/agent-loop#effort-level) or a [spend cap](#limit-turns-and-spend) instead, or call the Messages API when you need those parameters directly.

## Set environment variables

The `env` option sets environment variables for the Claude Code process that runs your session. Whether your values replace the inherited environment or merge over it differs by language:

* **TypeScript**: `env` replaces the subprocess environment
* **Python**: the SDK merges your values over the inherited environment, and your values override the inherited ones

When you leave `env` unset, the subprocess inherits your environment in both languages. When you set it in TypeScript, spread `process.env` into `env` to keep inherited variables such as `PATH`, `HOME`, and `ANTHROPIC_API_KEY`.

This example routes API traffic through a gateway by setting `ANTHROPIC_BASE_URL`:

```typescript TypeScript theme={null}
const options = {
  env: { ...process.env, ANTHROPIC_BASE_URL: "https://gateway.example.com" },
};
```

```python Python theme={null}
from claude_agent_sdk import ClaudeAgentOptions

options = ClaudeAgentOptions(
    env={"ANTHROPIC_BASE_URL": "https://gateway.example.com"},
)
```
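
The difference between replacing and merging can be modeled with plain dicts. Both functions in this sketch are hypothetical, the inherited values are placeholders, and any variables the SDK adds on its own are left out.

```python Python theme={null}
from typing import Optional

Env = dict[str, str]


def merged_env(inherited: Env, env: Optional[Env]) -> Env:
    """Hypothetical model of the Python behavior: your values win on conflict."""
    return {**inherited, **(env or {})}


def replaced_env(inherited: Env, env: Optional[Env]) -> Env:
    """Hypothetical model of the TypeScript behavior: a set env replaces everything."""
    return dict(inherited) if env is None else dict(env)


inherited = {"PATH": "/usr/bin", "ANTHROPIC_API_KEY": "placeholder"}
gateway = {"ANTHROPIC_BASE_URL": "https://gateway.example.com"}

print("PATH" in merged_env(inherited, gateway))    # True
print("PATH" in replaced_env(inherited, gateway))  # False

# Spreading the inherited variables first mirrors `...process.env` in TypeScript.
print("PATH" in replaced_env(inherited, {**inherited, **gateway}))  # True
```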

The variables you pass can also configure Claude Code itself. For the variables the Claude Code process reads, see [Environment variables](/docs/en/env-vars). To tune API timeouts and stall detection through `env`, see "Handle slow or stalled API responses" in the [TypeScript reference](/docs/en/agent-sdk/typescript#handle-slow-or-stalled-api-responses) or the [Python reference](/docs/en/agent-sdk/python#handle-slow-or-stalled-api-responses).
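
Environment variable values are strings, so numeric settings need converting before they go into `env`. This sketch assumes a variable named `API_TIMEOUT_MS` that takes milliseconds, so confirm the name and unit in the environment variables reference. The `timeout_env` helper is hypothetical.

```python Python theme={null}
def timeout_env(seconds: int) -> dict[str, str]:
    """Hypothetical helper: express a timeout in seconds as an env entry."""
    # Assumption: API_TIMEOUT_MS is the variable name and its unit is milliseconds.
    return {"API_TIMEOUT_MS": str(seconds * 1000)}


env = {"ANTHROPIC_BASE_URL": "https://gateway.example.com", **timeout_env(120)}
print(env["API_TIMEOUT_MS"])  # 120000
```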

## Set the working directory

Set `cwd` to choose where the session runs. The default is your process's working directory. You set `cwd` when the session starts, so to run in a different directory, start another session with that `cwd`.

Claude Code reads the working directory to determine:

* **Project settings and hooks**: which project's [settings and hooks load](/docs/en/agent-sdk/claude-code-features#control-filesystem-settings-with-settingsources)
* **Skills**: where [session skills are discovered](/docs/en/agent-sdk/skills)
* **Session storage**: which project a [stored session belongs to](/docs/en/agent-sdk/session-storage#the-sessionstore-interface)

To let tools reach files outside the working directory, add paths with `additionalDirectories` (TypeScript) or `add_dirs` (Python). For the scope of that grant, see [Additional directories grant file access, not configuration](/docs/en/permissions#additional-directories-grant-file-access-not-configuration).
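
Only paths outside `cwd` need the extra grant. This sketch uses a hypothetical `directory_fields` helper to resolve each path against the project root and keep the ones that fall outside it. The directory names are placeholders.

```python Python theme={null}
from pathlib import Path


def directory_fields(project: str, extra: list[str]) -> dict:
    """Hypothetical helper, not part of the SDK: build cwd and add_dirs values."""
    root = Path(project).resolve()
    outside = []
    for entry in extra:
        # Relative entries resolve against the root; absolute entries replace it.
        path = (root / entry).resolve()
        # Skip the root itself and anything already inside it.
        if path != root and root not in path.parents:
            outside.append(str(path))
    return {"cwd": str(root), "add_dirs": outside}


fields = directory_fields("/path/to/repo", ["src", "../shared-docs"])
print(fields)
```

Here `src` is dropped because it sits inside the working directory, and `../shared-docs` is kept as an absolute path. Pass the result along with `ClaudeAgentOptions(**fields)`.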

## Limit turns and spend

Cap turns and spend with `maxTurns` / `max_turns` and `maxBudgetUsd` / `max_budget_usd`. Both caps are off when unset. When the agent reaches a cap, the run ends with a result message whose subtype is `error_max_turns` for the turn cap or `error_max_budget_usd` for the spend cap. Single-shot and streaming input handle a cap result differently:

* **Single-shot `query()`**: the SDK yields the cap result and then raises an error. Wrap the loop in a `try` block to continue past it.
* **Streaming input**: the session stays alive past a cap result, and the turn count starts over. Spend accumulates across messages, so once it reaches the cap, later messages in the same conversation end with the same budget result. A [`/clear`](/docs/en/agent-sdk/cost-tracking) resets the budget.
* **Streaming input in TypeScript**: the loop throws when the last response ends in an error result, such as `error_max_turns`. Wrap the loop in a `try` block to continue past it.
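
The single-shot pattern can be sketched without calling the API. `FakeResult` and `fake_query` are hypothetical stand-ins for `ResultMessage` and `query()`, and `RuntimeError` is a placeholder for whichever exception the SDK raises after a cap result.

```python Python theme={null}
import asyncio
from dataclasses import dataclass
from typing import AsyncIterator, Optional

CAP_SUBTYPES = {"error_max_turns", "error_max_budget_usd"}


@dataclass
class FakeResult:
    """Hypothetical stand-in for ResultMessage."""
    subtype: str


async def fake_query() -> AsyncIterator[FakeResult]:
    """Hypothetical stand-in for query(): yields the cap result, then raises."""
    yield FakeResult("error_max_turns")
    raise RuntimeError("placeholder for the SDK's error")


async def run_until_cap(messages: AsyncIterator[FakeResult]) -> Optional[str]:
    """Return the cap subtype if the run hit a cap, otherwise None."""
    cap_hit = None
    try:
        async for message in messages:
            if isinstance(message, FakeResult) and message.subtype in CAP_SUBTYPES:
                cap_hit = message.subtype
    except Exception:
        # Suppress the error only when a cap result came first.
        if cap_hit is None:
            raise
    return cap_hit


outcome = asyncio.run(run_until_cap(fake_query()))
print(outcome)  # error_max_turns
```

Recording the subtype before the exception arrives lets the handler tell an expected cap apart from an unrelated failure, which still propagates.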

The two caps treat `0` differently:

* **`maxTurns` / `max_turns`**: `0` runs the session without a turn limit, the same as leaving the option unset
* **`maxBudgetUsd` / `max_budget_usd`**: the CLI rejects `0` as an invalid amount at startup, and the session never runs
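
If the limits come from user input, checking them before the session starts surfaces the budget error earlier. The `limit_fields` helper in this sketch is hypothetical, and rejecting negative budgets along with `0` is the helper's own assumption.

```python Python theme={null}
from typing import Optional


def limit_fields(
    max_turns: Optional[int] = None,
    max_budget_usd: Optional[float] = None,
) -> dict:
    """Hypothetical helper, not part of the SDK: validate the two caps."""
    fields = {}
    # 0 and None both mean "no turn limit", so omit the field for either.
    if max_turns:
        fields["max_turns"] = max_turns
    if max_budget_usd is not None:
        # The CLI rejects 0. Rejecting negatives too is an assumption of this sketch.
        if max_budget_usd <= 0:
            raise ValueError("max_budget_usd must be greater than 0")
        fields["max_budget_usd"] = max_budget_usd
    return fields


print(limit_fields(max_turns=0, max_budget_usd=2.5))  # {'max_budget_usd': 2.5}
```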

For more information about both caps, including subagent spend, see [Turns and budget](/docs/en/agent-sdk/agent-loop#turns-and-budget).
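
To see how spend carries across a streaming conversation, consider this simplified model. `BudgetLedger` and the per-message costs are hypothetical.

```python Python theme={null}
class BudgetLedger:
    """Hypothetical model of the spend cap in a streaming session."""

    def __init__(self, cap_usd: float) -> None:
        self.cap_usd = cap_usd
        self.spent_usd = 0.0

    def send(self, cost_usd: float) -> str:
        """Record one message and return its result subtype."""
        self.spent_usd += cost_usd
        if self.spent_usd >= self.cap_usd:
            return "error_max_budget_usd"
        return "success"

    def clear(self) -> None:
        """Model /clear, which starts the budget over."""
        self.spent_usd = 0.0


ledger = BudgetLedger(cap_usd=1.00)
results = [ledger.send(0.40) for _ in range(4)]
ledger.clear()
results.append(ledger.send(0.40))
print(results)
```

The first two messages succeed, the third pushes spend past the cap, the fourth repeats the budget result, and the message after `clear()` succeeds again.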

## Change configuration mid-session

When you start a session with [streaming input](/docs/en/agent-sdk/streaming-vs-single-mode), you can switch its model and permission mode while it runs. Where you call the setters differs by language:

* **TypeScript**: methods on the object `query()` returns
* **Python**: methods on [`ClaudeSDKClient`](/docs/en/agent-sdk/python#claudesdkclient), since `query()` returns a plain iterator without control methods

Both languages have the same setters:

* **`setModel()` / `set_model()`**: switches the model. Omitting the argument switches to [Claude Code's default model](/docs/en/model-config#default-model-setting), not to the model you passed in options. If auto mode doesn't support the new model, a session in auto mode [changes to `default` mode](/docs/en/agent-sdk/permissions#auto-mode-auto).
* **`setPermissionMode()` / `set_permission_mode()`**: switches the permission mode

TypeScript also has `applyFlagSettings()` and `updateSettings()`:

* **`applyFlagSettings()`**: applies settings at runtime, as in `await session.applyFlagSettings({ effortLevel: "high" })`. The method takes settings file keys rather than options fields, so check the [`applyFlagSettings()` reference](/docs/en/agent-sdk/typescript#applyflagsettings) for the schema and for which keys take effect mid-session.
* **`updateSettings()`**: writes one allowlisted key to a settings file, as in `await session.updateSettings("localSettings", { outputStyle: "Explanatory" })`. That output style persists for the project's later sessions that load `local` settings. The [`updateSettings()` reference](/docs/en/agent-sdk/typescript#updatesettings) names the key each settings source accepts, when it takes effect, and version requirements.

The example below runs a two-turn session, changes the model and permission mode between the turns, and prints the model that answered each turn. In TypeScript, the prompt stream holds the second message until the setters have run, so the second turn runs on the new model.

```typescript TypeScript theme={null}
import { query, type SDKUserMessage } from "@anthropic-ai/claude-agent-sdk";

function userMessage(text: string): SDKUserMessage {
  return { type: "user", message: { role: "user", content: text }, parent_tool_use_id: null };
}

// Hold the second prompt until the setters have run.
let startSecondTurn!: () => void;
const secondTurnReady = new Promise<void>((resolve) => {
  startSecondTurn = resolve;
});

async function* turnPrompts(): AsyncGenerator<SDKUserMessage, void> {
  yield userMessage("Reply with exactly: ready");
  await secondTurnReady;
  yield userMessage("Reply with exactly: done");
}

const session = query({
  prompt: turnPrompts(),
  options: {
    model: "claude-sonnet-5",
  },
});

let turnModel = "";
let completedTurns = 0;

for await (const message of session) {
  if (message.type === "assistant") {
    turnModel = message.message.model;
  } else if (message.type === "result") {
    completedTurns += 1;
    if (completedTurns === 1) {
      console.log(`First turn model: ${turnModel}`);
      // Change the configuration between turns, then release the second prompt.
      await session.setModel("claude-opus-5");
      await session.setPermissionMode("acceptEdits");
      startSecondTurn();
    } else {
      console.log(`Second turn model: ${turnModel}`);
      break;
    }
  }
}
```

```python Python theme={null}
import asyncio

from claude_agent_sdk import AssistantMessage, ClaudeAgentOptions, ClaudeSDKClient

async def main():
    options = ClaudeAgentOptions(model="claude-sonnet-5")

    async with ClaudeSDKClient(options=options) as client:
        await client.query("Reply with exactly: ready")
        first_model = ""
        async for message in client.receive_response():
            if isinstance(message, AssistantMessage):
                first_model = message.model

        # The first response has finished, so these changes apply to the second turn.
        await client.set_model("claude-opus-5")
        await client.set_permission_mode("acceptEdits")

        await client.query("Reply with exactly: done")
        second_model = ""
        async for message in client.receive_response():
            if isinstance(message, AssistantMessage):
                second_model = message.model

    print(f"First turn model: {first_model}")
    print(f"Second turn model: {second_model}")

asyncio.run(main())
```

On the Claude API, the program prints `First turn model: claude-sonnet-5`, then `Second turn model: claude-opus-5` after the switch.

> [!NOTE]
>
> Each model has its own prompt cache, so after a mid-session switch the next request recomputes the full conversation uncached at the new model's rates. For more information, see [Switching models](/docs/en/prompt-caching#switching-models).
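
The cost of that uncached request grows with the length of the conversation. As a rough sketch, the arithmetic below compares one request with and without a cache hit. The token count and both rates are made-up numbers, not real prices, and cache write pricing is left out.

```python Python theme={null}
def input_cost_usd(tokens: int, usd_per_million: float) -> float:
    """Input cost of one request at a flat per-million-token rate."""
    return tokens / 1_000_000 * usd_per_million


# Hypothetical values for illustration only, not published prices.
conversation_tokens = 50_000
cached_rate = 0.50    # staying on the current model and reading from its cache
uncached_rate = 5.00  # first request on the new model, nothing cached yet

stay = input_cost_usd(conversation_tokens, cached_rate)
switch = input_cost_usd(conversation_tokens, uncached_rate)
print(f"stay: ${stay:.3f}, switch: ${switch:.3f}")  # stay: $0.025, switch: $0.250
```

Because the cost scales with the token count, a switch early in a session recomputes less than a switch late in a long one.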

## Configure specific features

The table below maps each option to the feature it configures. For options this page doesn't cover, see the [TypeScript](/docs/en/agent-sdk/typescript#options) and [Python](/docs/en/agent-sdk/python#claudeagentoptions) references. If you know your goal but not which option serves it, start from [Choose the right feature](/docs/en/agent-sdk/claude-code-features#choose-the-right-feature).

| TypeScript | Python | Controls | Covered in |
| - | - | - | - |
| `permissionMode` | `permission_mode` | What the agent can do without approval | [Configure permissions](/docs/en/agent-sdk/permissions) |
| `allowedTools` | `allowed_tools` | Which tool calls are pre-approved | [Configure permissions](/docs/en/agent-sdk/permissions) |
| `canUseTool` | `can_use_tool` | Your approval callback for tool calls | [Handle tool approval requests](/docs/en/agent-sdk/user-input#handle-tool-approval-requests) |
| `systemPrompt` | `system_prompt` | The agent's instructions | [Modifying system prompts](/docs/en/agent-sdk/modifying-system-prompts) |
| `settingSources` | `setting_sources` | Which filesystem settings load | [Use Claude Code features in the SDK](/docs/en/agent-sdk/claude-code-features) |
| `mcpServers` | `mcp_servers` | External tool servers | [Connect to external tools with MCP](/docs/en/agent-sdk/mcp) |
| `agents` | `agents` | Subagent definitions | [Subagents](/docs/en/agent-sdk/subagents) |
| `hooks` | `hooks` | Callbacks at lifecycle points | [Hooks](/docs/en/agent-sdk/hooks) |
| `skills` | `skills` | Which skills load | [Extend agents with skills](/docs/en/agent-sdk/skills) |
| `plugins` | `plugins` | Which plugins load | [Plugins](/docs/en/agent-sdk/plugins) |
| `outputFormat` | `output_format` | Structured output schemas | [Structured outputs](/docs/en/agent-sdk/structured-outputs) |
| `resume` | `resume` | Continuing a stored session | [Sessions](/docs/en/agent-sdk/sessions) |
| `forkSession` | `fork_session` | Branching a session | [Sessions](/docs/en/agent-sdk/sessions) |
| `sessionStore` | `session_store` | External session persistence | [Session storage](/docs/en/agent-sdk/session-storage) |
| `enableFileCheckpointing` | `enable_file_checkpointing` | Rewindable file edits | [File checkpointing](/docs/en/agent-sdk/file-checkpointing) |
| `effort` | `effort` | How much work Claude puts into responses | [Effort level](/docs/en/agent-sdk/agent-loop#effort-level) |
| `sandbox` | `sandbox` | Sandbox behavior for tool execution | [TypeScript](/docs/en/agent-sdk/typescript#sandbox-configuration) and [Python](/docs/en/agent-sdk/python#sandbox-configuration) references, with deployment context in [Secure deployment](/docs/en/agent-sdk/secure-deployment) |
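
The names in the table follow one pattern: the Python field is the TypeScript field in snake case. Among the options on this page, `additionalDirectories` / `add_dirs` is the exception. The hypothetical `python_name` helper below sketches that mapping for porting an options object. It converts top-level field names only, and options outside this page may have other exceptions.

```python Python theme={null}
import re

# Exceptions seen on this page. Other options may need entries too.
EXCEPTIONS = {"additionalDirectories": "add_dirs"}


def python_name(typescript_name: str) -> str:
    """Hypothetical helper: map a TypeScript option name to its Python name."""
    if typescript_name in EXCEPTIONS:
        return EXCEPTIONS[typescript_name]
    # Insert an underscore before each capital letter, then lowercase the name.
    return re.sub(r"(?<!^)([A-Z])", r"_\1", typescript_name).lower()


print(python_name("enableFileCheckpointing"))  # enable_file_checkpointing
print(python_name("additionalDirectories"))    # add_dirs
```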

## Next steps

To see configuration composed into working agents:

* **[Quickstart](/docs/en/agent-sdk/quickstart)**: build and run a first agent end to end
* **[Examples](/docs/en/agent-sdk/examples)**: find a complete, runnable project or a guided Claude Cookbook recipe that matches what you want to build
* **[Multi-tenant isolation](/docs/en/agent-sdk/hosting#multi-tenant-isolation)**: isolate each tenant's settings and memory with `settingSources` / `setting_sources`, `env`, and `cwd`