# Track cost and usage
Source: https://code.claude.com/docs/en/agent-sdk/cost-tracking

Learn how to track token usage, estimate costs, and configure prompt caching with the Claude Agent SDK.

The Claude Agent SDK reports token usage for each interaction with Claude. This guide explains how to track that usage and read the cost fields correctly, especially when an agent makes parallel tool calls or runs multi-step conversations.

For complete API documentation, see the [TypeScript SDK reference](/docs/en/agent-sdk/typescript) and [Python SDK reference](/docs/en/agent-sdk/python).

> [!WARNING]
>
> The `total_cost_usd` and `costUSD` fields are client-side estimates, not authoritative billing data. The SDK computes them locally from a price table bundled at build time, unless a [`modelPricing`](/docs/en/settings-reference#modelpricing) table is in effect. They can drift from what you are actually billed when:
>
> * pricing changes
> * the installed SDK version does not recognize a model
> * billing rules apply that the client cannot model
>
> One billing rule the SDK does model is [data residency pricing](https://platform.claude.com/docs/en/about-claude/pricing#data-residency-pricing). When a response's `usage` reports `inference_geo: "us"`, the SDK multiplies the list price of that response's tokens by 1.1. Per-request fees such as web search aren't multiplied. This adjustment requires TypeScript Agent SDK v0.3.239 or later, or Python Agent SDK v0.2.144 or later.
>
> Use these fields for development insight and approximate budgeting. For authoritative billing, see [Manage costs for your organization](/docs/en/costs#manage-costs-for-your-organization). Don't bill end users or trigger financial decisions from these fields.
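
The data residency rule in the warning can be sketched as a small calculation. This is an illustration, not the SDK's pricing code: the `estimate_response_cost` helper and its parameters are hypothetical, the token prices are Claude Sonnet 5.6's list prices, and cache tokens are left out for brevity.

```python
US_GEO_MULTIPLIER = 1.1  # Applied to token cost when inference_geo is "us"


def estimate_response_cost(
    usage: dict,
    input_per_mtok: float,
    output_per_mtok: float,
    request_fees: float = 0.0,
) -> float:
    """Hypothetical helper: estimate one response's cost in USD."""
    token_cost = (
        usage["input_tokens"] * input_per_mtok
        + usage["output_tokens"] * output_per_mtok
    ) / 1_000_000
    if usage.get("inference_geo") == "us":
        token_cost *= US_GEO_MULTIPLIER
    # Per-request fees such as web search are added after the multiplier
    return token_cost + request_fees


# Claude Sonnet 5.6 list prices per million tokens; the fee is a sample value
usage = {"input_tokens": 1_000_000, "output_tokens": 100_000, "inference_geo": "us"}
print(f"{estimate_response_cost(usage, 2.0, 10.0, request_fees=0.05):.2f}")  # 3.35
```

The $3.00 token cost becomes $3.30 under the multiplier, while the $0.05 fee stays unchanged.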

## Understand token usage

The TypeScript and Python SDKs expose the same usage data with different field names:

* **TypeScript** provides per-step token breakdowns on each assistant message (`message.message.id`, `message.message.usage`), per-model cost via `modelUsage` on the result message, and the cumulative total on the result message as `total_cost_usd`.
* **Python** provides per-step token breakdowns on each assistant message as `message.usage` and `message.message_id`, per-model cost via `model_usage` on the result message, and the cumulative total on the result message as `total_cost_usd`.

Both SDKs use the same underlying cost model and expose the same granularity. The difference is in field naming and where per-step usage is nested.

Cost tracking depends on understanding how the SDK scopes usage data:

* **`query()` call:** one invocation of the SDK's `query()` function. A single call can involve multiple steps: Claude responds, uses tools, gets results, and responds again. Each call produces one [`result`](/docs/en/agent-sdk/typescript#sdkresultmessage) message at the end, or more than one in these cases:
  * In [streaming input mode](/docs/en/agent-sdk/streaming-vs-single-mode), one `query()` call carries multiple user turns and each turn emits its own `result` message.
  * In single message input mode, background work still running after the final turn, such as a background command or a [subagent](/docs/en/agent-sdk/subagents), can add a further `result` message.
* **Step:** a single request/response cycle within a `query()` call. Each step produces assistant messages with token usage.
* **Session:** a series of `query()` calls linked by a session ID through the `resume` option. A resumed call's results report the session's whole spend, not just that call's own. See [Accumulate costs across multiple calls](#accumulate-costs-across-multiple-calls) for how the totals carry over.

The following diagram shows the message stream from a single `query()` call, with token usage reported at each step and the cumulative estimate at the end:

![Diagram showing a query producing two steps of messages. Step 1 has four assistant messages sharing the same ID and usage (count once), Step 2 has one assistant message with a new ID, and the final result message shows the estimated total_cost_usd.](https://mintcdn.com/claude-code/gL7ZNMqlDOLl_1GR/images/agent-sdk/message-usage-flow.svg?fit=max\&auto=format\&n=gL7ZNMqlDOLl_1GR\&q=85\&s=e2f05de043872c7b2392ccb4992cf090)

**1. Each step produces assistant messages**

When Claude responds, it sends one or more assistant messages. In TypeScript, each assistant message contains a nested `BetaMessage` (accessed via `message.message`) with an `id` and a [`usage`](https://platform.claude.com/docs/en/api/messages) object that holds token counts (`input_tokens`, `output_tokens`). In Python, the `AssistantMessage` dataclass exposes the same data directly via `message.usage` and `message.message_id`. When Claude calls multiple tools in one step, all messages from that step share the same ID and usage, so deduplicate by ID to avoid double-counting.
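
A minimal sketch of that deduplication, using the shape from the diagram: four messages that share one ID, then one message with a new ID. `StepMessage` is a hypothetical stand-in for the two `AssistantMessage` fields involved, and the IDs and token counts are made up.

```python
from dataclasses import dataclass


@dataclass
class StepMessage:
    """Hypothetical stand-in for AssistantMessage."""

    message_id: str
    usage: dict


def usage_by_step(messages: list[StepMessage]) -> dict[str, dict]:
    """Keep one usage entry per message ID."""
    steps: dict[str, dict] = {}
    for message in messages:
        # setdefault ignores later messages that repeat an ID
        steps.setdefault(message.message_id, message.usage)
    return steps


# Assumption: illustrative IDs and token counts
stream = [StepMessage("msg_1", {"input_tokens": 100}) for _ in range(4)]
stream.append(StepMessage("msg_2", {"input_tokens": 150}))

naive = sum(m.usage["input_tokens"] for m in stream)
deduped = sum(u["input_tokens"] for u in usage_by_step(stream).values())
print(naive, deduped)  # 550 250
```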

**2. The result message provides the cumulative estimate**

The agent loop ends with a result message that includes `total_cost_usd`. The message is typed as [`SDKResultMessage`](/docs/en/agent-sdk/typescript#sdkresultmessage) in TypeScript and [`ResultMessage`](/docs/en/agent-sdk/python#resultmessage) in Python. If you only need the estimated total, you can ignore the per-step usage and read the last nonzero `total_cost_usd` value.

If you make multiple independent `query()` calls, each result reflects only the cost of that individual call. A call that resumes a session also counts the session's earlier spend.

In streaming input mode, each turn emits its own result message. See [Track costs in streaming input mode](#track-costs-in-streaming-input-mode) for how to read call totals in that mode.

## Track costs in streaming input mode

In [streaming input mode](/docs/en/agent-sdk/streaming-vs-single-mode), one `query()` call carries multiple user turns and each turn emits its own result message. The result fields differ in scope:

* **`usage`**: covers only that turn, and within it only the main agent loop, not any subagents it ran.
* **`total_cost_usd` and `modelUsage`, or `model_usage` in Python**: carry the running total for the whole call so far, plus any spend restored when the call resumed a session.

In a call where your app never sends `/clear`, `/reset`, or `/new`, read the latest result for call totals rather than summing across results.

The running totals start over each time your app sends one of those three commands, and inside a `query()` call nothing else resets them. Three results matter for your accounting:

* **The `/clear` turn's own result**: covers only what has run since the reset, and carries a new `session_id`.
* **Every later result**: keeps counting from that reset.
* **The last result before each `/clear`**: holds the total for the turns since the previous reset.

To total the whole call, add the last result from before each `/clear` to the call's final result. Every other result, including the `/clear` turn's own, is superseded by a later one.
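
One way to sketch that rule is to watch for the new `session_id` on the `/clear` turn's result. The `streaming_call_total` helper and the sample values are hypothetical. The sketch assumes you collected `(session_id, total_cost_usd)` from each result in order, that the ID changes only at a reset, and that no result was zeroed by a crash.

```python
def streaming_call_total(results: list[tuple[str, float]]) -> float:
    """Hypothetical helper: total a streaming call across resets."""
    banked = 0.0  # Spend from segments that ended at a reset
    latest = 0.0  # Running total of the current segment
    current_session = None
    for session_id, total_cost_usd in results:
        # Assumption: a changed session_id means a reset just happened
        if current_session is not None and session_id != current_session:
            banked += latest
        current_session = session_id
        latest = total_cost_usd  # A later result supersedes an earlier one
    return banked + latest


results = [
    ("session-a", 0.10),
    ("session-a", 0.25),  # Last result before /clear
    ("session-b", 0.00),  # The /clear turn's own result
    ("session-b", 0.05),  # Final result
]
print(f"{streaming_call_total(results):.2f}")  # 0.30
```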

In TypeScript, the SDK also emits an [`SDKConversationResetMessage`](/docs/en/agent-sdk/typescript#sdkconversationresetmessage) at each reset, so you can detect resets from the stream. In Python, the SDK likewise emits a `ConversationResetMessage`. Before Python SDK v0.2.137, the Python iterator dropped that message, so on those versions count the resets yourself from the `/clear` turns your app sends.

`maxBudgetUsd` (TypeScript) or `max_budget_usd` (Python) counts only the call's own spend: totals restored from a resumed session don't count against it, and a `/clear` starts the budget over.
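
If you want to show remaining budget in your own UI, that scoping can be approximated as follows. The `budget_remaining` helper and its parameters are hypothetical, and the sketch assumes your app knows how much spend the call restored, for example from the previous call's last total on the same session.

```python
def budget_remaining(
    max_budget_usd: float,
    latest_total: float,
    restored_spend: float,
    cleared: bool,
) -> float:
    """Hypothetical helper: approximate the budget left in this call."""
    if cleared:
        # After a reset, the running total and the budget both start over
        counted = latest_total
    else:
        # Restored spend is part of total_cost_usd but not of the budget
        counted = latest_total - restored_spend
    return max_budget_usd - counted


# Assumption: illustrative values for a call that restored $2.00 of spend
print(f"{budget_remaining(1.00, 2.40, 2.00, cleared=False):.2f}")  # 0.60
print(f"{budget_remaining(1.00, 0.10, 2.00, cleared=True):.2f}")  # 0.90
```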

## Get the total cost of a query

The result message, typed as [`SDKResultMessage`](/docs/en/agent-sdk/typescript#sdkresultmessage) in TypeScript and [`ResultMessage`](/docs/en/agent-sdk/python#resultmessage) in Python, includes `total_cost_usd`, the estimated cost of all the `query()` call's steps so far. A call that resumes a session also counts the session's earlier spend. These caveats apply when you read the value:

* A call can yield [more than one result](#understand-token-usage), each with the call's running total, so read the last nonzero value.
* In Python the field is typed as optional, so check that it isn't `None` before you read it.
* Success and error results both carry it, though the final result of a [session crash](#recover-totals-after-a-session-crash) may carry it zeroed.
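
All three caveats can be handled with one check. The `last_nonzero_cost` helper and the sample values below are hypothetical, and the sketch assumes you collected `total_cost_usd` from each result of a single message input call in arrival order.

```python
from typing import Iterable, Optional


def last_nonzero_cost(totals: Iterable[Optional[float]]) -> float:
    """Hypothetical helper: return the last usable running total."""
    cost = 0.0
    for total in totals:
        if total:  # Skips both None and a zeroed value
            cost = total
    return cost


# Assumption: two running totals, a missing value, and a zeroed crash result
print(last_nonzero_cost([0.012, None, 0.031, 0.0]))  # 0.031
```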

In streaming input mode, read call totals as described in [Track costs in streaming input mode](#track-costs-in-streaming-input-mode).

The three result-level fields differ in what they count when the agent spawns [subagents](/docs/en/agent-sdk/subagents). Use `modelUsage`, or `model_usage` in Python, for whole-tree token accounting; the `usage` field undercounts as soon as nesting occurs.

| Field | Subagent activity |
| - | - |
| `usage` | Excluded. Counts only the top-level agent loop, so tokens consumed inside subagents are not added |
| `total_cost_usd` | Included. Counts subagent requests alongside the top-level loop |
| `modelUsage` / `model_usage` | Included. Counts subagent requests alongside the top-level loop, broken down by model |
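
The gap between the two token views can be sketched with sample data. The model names, counts, and `whole_tree_tokens` helper are hypothetical. The sketch assumes a call with one result and no resumed spend, and it assumes the `model_usage` entries use the same camelCase keys as the TypeScript `modelUsage` entries.

```python
def whole_tree_tokens(model_usage: dict[str, dict]) -> tuple[int, int]:
    """Hypothetical helper: sum input and output tokens across all models."""
    # Assumption: entries use the inputTokens and outputTokens keys
    input_tokens = sum(entry["inputTokens"] for entry in model_usage.values())
    output_tokens = sum(entry["outputTokens"] for entry in model_usage.values())
    return input_tokens, output_tokens


usage = {"input_tokens": 1200, "output_tokens": 300}  # Top-level loop only
model_usage = {
    "main-model": {"inputTokens": 1200, "outputTokens": 300},
    "subagent-model": {"inputTokens": 4000, "outputTokens": 700},
}

tree_input, tree_output = whole_tree_tokens(model_usage)
print(tree_input, tree_output)  # 5200 1000
print(tree_input - usage["input_tokens"])  # 4000 input tokens missing from usage
```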

In [single message input mode](/docs/en/agent-sdk/streaming-vs-single-mode#choose-single-shot-or-streaming-input), Claude Code waits for background subagents still running at the end of the final turn.

What the last `result` message includes depends on how that wait ends:

* **The subagents finish**: `total_cost_usd`, `duration_api_ms`, and `modelUsage`, or `model_usage` in Python, include their work.
* **Claude Code stops them first, for example at the [wait cap](/docs/en/headless#background-tasks-at-exit)**: the same fields can omit what they spent after the final turn.

The following examples iterate over the message stream from a `query()` call in single message input mode and print the running cost total each time a `result` message arrives:

```typescript TypeScript theme={null}
import { query } from "@anthropic-ai/claude-agent-sdk";

try {
  for await (const message of query({ prompt: "Summarize this project" })) {
    if (message.type === "result") {
      console.log(`Running total: $${message.total_cost_usd}`);
    }
  }
} catch (error) {
  // A single-shot query() throws after yielding an error result. If the
  // failure was an error result, it still carried total_cost_usd and the
  // branch above has already run; connection or process failures yield
  // no result message.
  console.error(`Session ended with an error: ${error}`);
}
```

```python Python theme={null}
from claude_agent_sdk import query, ResultMessage
import asyncio


async def main():
    try:
        async for message in query(prompt="Summarize this project"):
            if isinstance(message, ResultMessage):
                print(f"Running total: ${message.total_cost_usd or 0}")
    except Exception as error:
        # A single-shot query() raises after yielding an error result. If the
        # failure was an error result, the branch above has already run;
        # connection or process failures yield no result message.
        print(f"Session ended with an error: {error}")


asyncio.run(main())
```

To bound how much subagents can add to `total_cost_usd`, set the [depth, concurrency, and spend limits](/docs/en/agent-sdk/subagents#cap-subagent-depth-concurrency-and-spend) on the query.

## Track per-step and per-model usage

The examples in this section use TypeScript field names. In Python, the equivalent fields are [`AssistantMessage.usage`](/docs/en/agent-sdk/python#assistantmessage) and `AssistantMessage.message_id` for per-step usage, and [`ResultMessage.model_usage`](/docs/en/agent-sdk/python#resultmessage) for per-model breakdowns.

### Track per-step usage

Each assistant message contains a nested `BetaMessage` (accessed via `message.message`) with an `id` and a `usage` object that holds token counts. When Claude uses tools in parallel, multiple messages share the same `id` and carry identical usage data. Track which IDs you've already counted and skip duplicates to avoid inflated totals.

> [!WARNING]
>
> The deduplicated per-step values are accurate for input and cache tokens. Per-step `output_tokens` is a placeholder, so [read output tokens from the result message](#read-output-tokens-from-the-result-message).

The following example accumulates input tokens across all steps. It counts each unique main-loop message ID only once and skips subagent messages. It also adds up the output total from each result message, which covers the main loop for that result's turn:

```typescript theme={null}
import { query } from "@anthropic-ai/claude-agent-sdk";

const seenIds = new Set<string>();
let totalInputTokens = 0;
let resultOutputTokens = 0;

try {
  for await (const message of query({ prompt: "Summarize this project" })) {
    if (message.type === "assistant" && !message.parent_tool_use_id) {
      const msgId = message.message.id;

      // Parallel tool calls share the same ID, only count once
      if (!seenIds.has(msgId)) {
        seenIds.add(msgId);
        totalInputTokens += message.message.usage.input_tokens;
      }
    }
    if (message.type === "result") {
      // Per-step output_tokens is a placeholder; each result message
      // carries its turn's output total, and a call can emit several.
      resultOutputTokens += message.usage.output_tokens;
    }
  }
} catch (error) {
  // A single-shot query() throws after yielding an error result, so the
  // input total below still reflects the steps that ran before the failure.
  console.error(`Session ended with an error: ${error}`);
}

console.log(`Steps: ${seenIds.size}`);
console.log(`Input tokens: ${totalInputTokens}`);
console.log(`Output tokens: ${resultOutputTokens}`);
```

### Break down usage per model

The result message includes [`modelUsage`](/docs/en/agent-sdk/typescript#modelusage), a map of model name to per-model token counts and cost. This is useful when you run multiple models (for example, Haiku for subagents and Opus for the main agent) and want to see where tokens are going.

Each entry's `costBasis` says which price table priced that model's latest request: `list` for list price, `managed` for a [`modelPricing`](/docs/en/settings-reference#modelpricing) table, or `unknown` when neither matched the model ID. The field requires Claude Code v2.1.246 or later.
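
You might use `costBasis` to flag models whose estimates deserve less trust. In this sketch, the `models_by_cost_basis` helper, the model names, and the `unreported` label are hypothetical, and the entries are assumed to be plain dicts with a `costBasis` key.

```python
from collections import defaultdict


def models_by_cost_basis(model_usage: dict[str, dict]) -> dict[str, list[str]]:
    """Hypothetical helper: group model names by their price table."""
    groups: dict[str, list[str]] = defaultdict(list)
    for name, entry in model_usage.items():
        # Assumption: versions without the field omit the key, so label those
        groups[entry.get("costBasis", "unreported")].append(name)
    return dict(groups)


model_usage = {
    "model-a": {"costUSD": 0.12, "costBasis": "list"},
    "model-b": {"costUSD": 0.03, "costBasis": "unknown"},
}
for name in models_by_cost_basis(model_usage).get("unknown", []):
    print(f"No price table matched {name}")
```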

The following example runs a query and prints the cost and token breakdown for each model used:

```typescript theme={null}
import { query } from "@anthropic-ai/claude-agent-sdk";

try {
  for await (const message of query({ prompt: "Summarize this project" })) {
    if (message.type !== "result") continue;

    for (const [modelName, usage] of Object.entries(message.modelUsage)) {
      console.log(`${modelName}: $${usage.costUSD.toFixed(4)}`);
      console.log(`  Input tokens: ${usage.inputTokens}`);
      console.log(`  Output tokens: ${usage.outputTokens}`);
      console.log(`  Cache read: ${usage.cacheReadInputTokens}`);
      console.log(`  Cache creation: ${usage.cacheCreationInputTokens}`);
    }
  }
} catch (error) {
  // A single-shot query() throws after yielding an error result. If the
  // failure was an error result, the per-model breakdown above has already
  // printed; connection or process failures yield no result message.
  console.error(`Session ended with an error: ${error}`);
}
```

## Accumulate costs across multiple calls

Each `query()` call returns `total_cost_usd` on its results. How you combine the values depends on whether the calls share a session:

* **Independent calls, with no `resume` or `continue` option**: each call's results cover only that call, so add each call's last total yourself, as the examples below do.
* **Calls that resume the same session**: Claude Code saves the session's totals to its [transcript](/docs/en/sessions#where-transcripts-are-stored) when the process exits normally and restores them when a later call resumes or forks the session. Each result already includes the session's earlier spend. Read the latest result for the session total; summing results double-counts the restored spend. Before v2.1.277, a session that you resumed through the SDK or `claude -p` started its totals at zero, so each call's results covered only that call.

Either way, the combined figure is still a [client-side estimate](#estimates-not-billing).

In streaming input mode, read each call's total as described in [Track costs in streaming input mode](#track-costs-in-streaming-input-mode). For a call that ended in a crash, see [Recover totals after a session crash](#recover-totals-after-a-session-crash).
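
The difference between independent and resumed calls can be sketched side by side. The `combined_total` helper and the values are hypothetical. The sketch assumes single message input mode, no crashes, and v2.1.277 or later, so resumed calls restore earlier spend.

```python
def combined_total(calls: list[list[float]], shared_session: bool) -> float:
    """Hypothetical helper: each inner list holds one call's total_cost_usd values."""
    last_totals = [totals[-1] for totals in calls if totals]
    if not last_totals:
        return 0.0
    if shared_session:
        # The latest result already includes the session's earlier spend
        return last_totals[-1]
    # Independent calls each report only their own spend
    return sum(last_totals)


# Assumption: the same work, run as independent calls and as a resumed session
independent = [[0.02, 0.05], [0.03]]
resumed = [[0.02, 0.05], [0.08]]
print(f"{combined_total(independent, shared_session=False):.2f}")  # 0.08
print(f"{combined_total(resumed, shared_session=True):.2f}")  # 0.08
```

Summing the last totals of the resumed calls would give $0.13, because the first call's $0.05 would be counted twice.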

The following examples run two `query()` calls sequentially, add each call's last `total_cost_usd` to a running total, and print both the per-call and combined cost:

```typescript TypeScript theme={null}
import { query } from "@anthropic-ai/claude-agent-sdk";

// Track cumulative cost across multiple query() calls
let totalSpend = 0;

const prompts = [
  "Read the files in src/ and summarize the architecture",
  "List all exported functions in src/auth.ts"
];

for (const prompt of prompts) {
  // A call can yield more than one result, and total_cost_usd on each is the
  // call's running total. Keep the last one rather than summing them, and
  // skip any zeroed result from a crash.
  let callCost = 0;
  try {
    for await (const message of query({ prompt })) {
      if (message.type === "result" && message.total_cost_usd > 0) {
        callCost = message.total_cost_usd;
      }
    }
  } catch (error) {
    // A single-shot query() throws after yielding an error result. If the
    // failure was an error result, its cost is already in callCost;
    // connection or process failures yield no result message. Continue
    // with the next prompt.
    console.error(`Call failed: ${error}`);
  }
  totalSpend += callCost;
  console.log(`This call: $${callCost}`);
}

console.log(`Total spend: $${totalSpend.toFixed(4)}`);
```

```python Python theme={null}
from claude_agent_sdk import query, ResultMessage
import asyncio


async def main():
    # Track cumulative cost across multiple query() calls
    total_spend = 0.0

    prompts = [
        "Read the files in src/ and summarize the architecture",
        "List all exported functions in src/auth.ts",
    ]

    for prompt in prompts:
        # A call can yield more than one result, and total_cost_usd on each is
        # the call's running total. Keep the last one rather than summing them,
        # and skip any zeroed result from a crash.
        call_cost = 0.0
        try:
            async for message in query(prompt=prompt):
                if isinstance(message, ResultMessage) and message.total_cost_usd:
                    call_cost = message.total_cost_usd
        except Exception as error:
            # A single-shot query() raises after yielding an error result. If
            # the failure was an error result, its cost is already in call_cost;
            # connection or process failures yield no result message.
            # Continue with the next prompt.
            print(f"Call failed: {error}")
        total_spend += call_cost
        print(f"This call: ${call_cost}")

    print(f"Total spend: ${total_spend:.4f}")


asyncio.run(main())
```

## Handle errors, caching, and output token counts

For accurate cost tracking, account for the placeholder output count on assistant messages, the tokens a failed conversation consumed, and cache token pricing.

### Read output tokens from the result message

Claude Code builds each assistant message from the usage the API reported when the response began, so the message's `output_tokens` is only the count the API had reported at `message_start`, before the response was generated. One API response can produce several assistant messages, and every one of them carries that same placeholder.

The API reports the real output count at the end of the response, and Claude Code adds it to the result message. To get a call's main-loop output tokens, add up `usage.output_tokens` across its results, since each covers only its own turn. For a per-model breakdown that includes subagents, read `modelUsage`, or `model_usage` in Python, which is a running total like `total_cost_usd`.
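
The two fields combine differently: one is summed and the other is read from the latest result. The sketch below uses hypothetical dicts in place of result messages, with made-up counts, and assumes an `outputTokens` key on each `model_usage` entry and no reset during the call.

```python
# Assumption: two results from one call, written as plain dicts
results = [
    {"usage": {"output_tokens": 200}, "model_usage": {"model-a": {"outputTokens": 350}}},
    {"usage": {"output_tokens": 50}, "model_usage": {"model-a": {"outputTokens": 400}}},
]

# usage covers one turn of the main loop, so add it up across results
main_loop_output = sum(r["usage"]["output_tokens"] for r in results)

# model_usage is a running total that includes subagents, so read the last one
whole_tree_output = sum(
    entry["outputTokens"] for entry in results[-1]["model_usage"].values()
)

print(main_loop_output, whole_tree_output)  # 250 400
```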

### Track costs on failed conversations

Both success and error result messages include `usage` and `total_cost_usd`; in Python both fields are typed as optional, so check that they aren't `None` before you read them.

If a conversation fails midway, you still consumed tokens up to the point of failure. Read cost data from results with an error `subtype` as well as `success` results. On some error results, `usage` reports less than the call spent:

* **`error_during_execution` after a [session crash](#recover-totals-after-a-session-crash)**: every cost field may be zeroed.
* **`error_max_budget_usd`**: `usage` omits the response that crossed the budget. Read `total_cost_usd` or `modelUsage` instead, since both include it.
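
One way to apply these rules is to read cost from every subtype and separate "unknown" from "zero". The `usable_cost` helper and the sample values are hypothetical, and the sketch treats a zero on `error_during_execution` as unknown, because a crash may zero the cost fields.

```python
from typing import Optional


def usable_cost(subtype: str, total_cost_usd: Optional[float]) -> Optional[float]:
    """Hypothetical helper: return the cost, or None when it needs recovery."""
    if total_cost_usd is None:
        return None
    # A zero here may mean the fields were zeroed by a crash
    if subtype == "error_during_execution" and total_cost_usd == 0:
        return None
    # Success results and other error results carry the estimated cost
    return total_cost_usd


print(usable_cost("error_max_budget_usd", 1.02))  # 1.02
print(usable_cost("error_during_execution", 0.0))  # None
```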

### Recover totals after a session crash

When the Claude Code process crashes, the call ends with no final result, or with an `error_during_execution` result that may carry zeroed `usage`, `total_cost_usd`, and `modelUsage`. Recover what you can from what arrived before the crash.

1. Use the result of the turn before the crash. In streaming input mode, it holds the running total described in [Track costs in streaming input mode](#track-costs-in-streaming-input-mode). Go to step 2 instead when that result can't help you:
   * No result arrived before the crash.
   * The turn before the crash was the `/clear` itself, so its result covers only the reset.
2. Sum the `usage` on the assistant messages instead, counting each API response once, as the [Track per-step usage](#track-per-step-usage) example does. In single message input mode, sum all of them; in streaming input mode, sum the ones that arrived after the last result. This gives you the main loop's input and cache tokens. Subagent usage isn't recoverable this way, and neither are output tokens or USD cost, because [per-step `output_tokens` is a placeholder](#read-output-tokens-from-the-result-message).
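
Step 2 can be sketched as follows. The `recover_main_loop_tokens` helper, the flat dict shape of the messages, and the counts are hypothetical, and the sketch assumes a trailing `error_during_execution` result is the crash result.

```python
TOKEN_FIELDS = (
    "input_tokens",
    "cache_creation_input_tokens",
    "cache_read_input_tokens",
)


def recover_main_loop_tokens(messages: list[dict], streaming: bool) -> dict[str, int]:
    """Hypothetical helper: rebuild input and cache counts after a crash."""
    # Assumption: a trailing error_during_execution result is the crash itself
    if messages and messages[-1].get("subtype") == "error_during_execution":
        messages = messages[:-1]

    seen: set[str] = set()
    totals = dict.fromkeys(TOKEN_FIELDS, 0)
    for message in messages:
        if message["type"] == "result" and streaming:
            # Keep only what arrived after the last result
            totals = dict.fromkeys(TOKEN_FIELDS, 0)
        if message["type"] != "assistant" or message.get("parent_tool_use_id"):
            continue  # Skip non-assistant and subagent messages
        if message["message_id"] in seen:
            continue  # Count each API response once
        seen.add(message["message_id"])
        for field in TOKEN_FIELDS:
            totals[field] += message["usage"].get(field, 0)
    return totals


step_b = {"input_tokens": 40, "cache_read_input_tokens": 900}
messages = [
    {"type": "assistant", "message_id": "a", "usage": {"input_tokens": 100}},
    {"type": "result", "subtype": "success"},
    {"type": "assistant", "message_id": "b", "usage": step_b},
    {"type": "assistant", "message_id": "b", "usage": step_b},
    {"type": "result", "subtype": "error_during_execution"},
]
print(recover_main_loop_tokens(messages, streaming=True)["input_tokens"])  # 40
print(recover_main_loop_tokens(messages, streaming=False)["input_tokens"])  # 140
```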

### Track cache tokens

The Agent SDK automatically uses [prompt caching](https://platform.claude.com/docs/en/build-with-claude/prompt-caching) to reduce costs on repeated content, so you don't need to configure caching yourself. The `usage` object includes two fields for cache tracking:

* `cache_creation_input_tokens`: tokens used to create new cache entries (charged at a higher rate than standard input tokens).
* `cache_read_input_tokens`: tokens read from existing cache entries (charged at a reduced rate).

Track these separately from `input_tokens` to understand caching savings. In TypeScript, these fields are typed on the [`Usage`](/docs/en/agent-sdk/typescript#usage) object. In Python, they appear as keys in the [`ResultMessage.usage`](/docs/en/agent-sdk/python#resultmessage) dict (for example, `message.usage.get("cache_read_input_tokens", 0)`).
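
A simple way to gauge caching is the share of prompt tokens served from the cache. The `cache_read_share` helper and the counts are hypothetical, and the sketch assumes the three input fields don't overlap.

```python
def cache_read_share(usage: dict) -> float:
    """Hypothetical helper: fraction of prompt tokens read from the cache."""
    read = usage.get("cache_read_input_tokens", 0)
    # Assumption: the three fields are disjoint, so their sum is the whole prompt
    prompt_tokens = (
        usage.get("input_tokens", 0)
        + usage.get("cache_creation_input_tokens", 0)
        + read
    )
    return read / prompt_tokens if prompt_tokens else 0.0


usage = {
    "input_tokens": 200,
    "cache_creation_input_tokens": 800,
    "cache_read_input_tokens": 3000,
}
print(f"{cache_read_share(usage):.0%}")  # 75%
```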

### Extend the prompt cache TTL to one hour

Your own turns fall in the [main conversation TTL bucket](/docs/en/prompt-caching#which-ttl-each-request-gets), together with the helpers Claude Code runs inline with them. The requests Claude Code makes outside that conversation, such as [subagents](/docs/en/agent-sdk/subagents), have a [separate TTL control](/docs/en/prompt-caching#choose-the-ttl-yourself).

Cache entries for your own turns use a 5-minute TTL by default when you authenticate with an API key or run on Amazon Bedrock, Google Cloud's Agent Platform, Microsoft Foundry, or [Claude Platform on AWS](/docs/en/claude-platform-on-aws). If your workload runs many short sessions against the same system prompt and context with gaps longer than 5 minutes between them, the cache expires between sessions and each new session pays full input price.

To request a 1-hour TTL on cache writes, set the [`ENABLE_PROMPT_CACHING_1H`](/docs/en/env-vars) environment variable. You can export it in your shell or container environment, or pass it through `options.env`.

The following example enables 1-hour TTL for an agent running on Amazon Bedrock. Because it sets `CLAUDE_CODE_USE_BEDROCK`, it requires working AWS credentials for [Amazon Bedrock](/docs/en/amazon-bedrock); without them the query fails.

```python Python theme={null}
from claude_agent_sdk import ClaudeAgentOptions, query
import asyncio


async def main():
    options = ClaudeAgentOptions(
        env={
            "CLAUDE_CODE_USE_BEDROCK": "1",
            "ENABLE_PROMPT_CACHING_1H": "1",
        },
    )

    async for message in query(prompt="Summarize this project", options=options):
        print(message)


asyncio.run(main())
```

```typescript TypeScript theme={null}
import { query } from "@anthropic-ai/claude-agent-sdk";

const options = {
  env: {
    ...process.env,
    CLAUDE_CODE_USE_BEDROCK: "1",
    ENABLE_PROMPT_CACHING_1H: "1",
  },
};

for await (const message of query({ prompt: "Summarize this project", options })) {
  console.log(message);
}
```

Cache writes with a 1-hour TTL are billed at a higher rate than 5-minute writes, so enabling this trades higher write cost for more cache reads. See [prompt caching pricing](https://platform.claude.com/docs/en/build-with-claude/prompt-caching) for details. On a Claude subscription within your plan's included usage, you get the 1-hour TTL without setting this variable. It applies to your own turns and to some of the helper requests Claude Code makes beside them. Once you're drawing on [usage credits](https://support.claude.com/en/articles/12429409-extra-usage-for-paid-claude-plans), Claude Code drops those turns to the 5-minute TTL.
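
A rough break-even sketch for that trade-off follows. The three multipliers are assumptions, so replace them with current values from the pricing page. The `prefix_cost` helper is hypothetical, and the model assumes every session finds the 5-minute entry expired and, after the first session, finds the 1-hour entry still live.

```python
# Assumption: price multipliers relative to the base input token price
WRITE_5M = 1.25
WRITE_1H = 2.0
READ = 0.1


def prefix_cost(sessions: int, ttl: str) -> float:
    """Hypothetical helper: relative cost of a shared prefix across sessions."""
    if ttl == "5m":
        # The entry has expired each time, so every session writes it again
        return sessions * WRITE_5M
    # The first session writes the entry and the rest read it
    return WRITE_1H + (sessions - 1) * READ


for sessions in (1, 2, 5):
    print(sessions, prefix_cost(sessions, "5m"), round(prefix_cost(sessions, "1h"), 2))
```

Under these assumed multipliers, a single session costs more with the 1-hour TTL (2.0 against 1.25), and the longer TTL comes out ahead from the second session on (2.1 against 2.5).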

`ENABLE_PROMPT_CACHING_1H` asks for the 1-hour TTL on every request in both buckets. To choose a TTL for each bucket separately, use these controls instead. Each takes `5m` or `1h` and takes precedence over `ENABLE_PROMPT_CACHING_1H`:

* Main conversation: the `CLAUDE_CODE_PROMPT_CACHE_TTL` [environment variable](/docs/en/env-vars), or the [`promptCacheTtl`](/docs/en/settings-reference#promptcachettl) setting
* Everything else: the `CLAUDE_CODE_SUBAGENT_PROMPT_CACHE_TTL` environment variable, or the [`subagentPromptCacheTtl`](/docs/en/settings-reference#subagentpromptcachettl) setting

Setting `promptCacheTtl` to `1h` keeps the 1-hour cache on the main conversation while you're drawing on usage credits. For the full precedence order, see [choose the TTL yourself](/docs/en/prompt-caching#choose-the-ttl-yourself).
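
The environment variable part of that precedence can be sketched as follows. The `requested_ttl` helper and the bucket labels are hypothetical. The sketch ignores the settings and subscription defaults, uses the `5m` default that both buckets get with an API key or cloud provider, and treats only `"1"` as enabling the flags.

```python
BUCKET_VARS = {
    "main": "CLAUDE_CODE_PROMPT_CACHE_TTL",
    "other": "CLAUDE_CODE_SUBAGENT_PROMPT_CACHE_TTL",
}


def requested_ttl(env: dict[str, str], bucket: str) -> str:
    """Hypothetical helper: simplified view of env var precedence."""
    if env.get("FORCE_PROMPT_CACHING_5M") == "1":
        return "5m"  # Forces five minutes for both buckets
    override = env.get(BUCKET_VARS[bucket])
    if override in ("5m", "1h"):
        return override  # The per-bucket variable wins over ENABLE_PROMPT_CACHING_1H
    if env.get("ENABLE_PROMPT_CACHING_1H") == "1":
        return "1h"
    return "5m"  # Default with an API key or cloud provider when nothing is set


# Ask for 1 hour everywhere, then opt subagent requests back down to 5 minutes
env = {
    "ENABLE_PROMPT_CACHING_1H": "1",
    "CLAUDE_CODE_SUBAGENT_PROMPT_CACHE_TTL": "5m",
}
print(requested_ttl(env, "main"), requested_ttl(env, "other"))  # 1h 5m
```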

## Related documentation

* [TypeScript SDK Reference](/docs/en/agent-sdk/typescript) - Complete API documentation
* [SDK Overview](/docs/en/agent-sdk/overview) - Getting started with the SDK
* [SDK Permissions](/docs/en/agent-sdk/permissions) - Managing tool permissions