# Give Claude custom tools
Source: https://code.claude.com/docs/en/agent-sdk/custom-tools

Define custom tools with the Claude Agent SDK's in-process MCP server so Claude can call your functions, hit your APIs, and perform domain-specific operations.

Custom tools extend the Agent SDK by letting you define your own functions that Claude can call during a conversation. Using the SDK's in-process MCP server, you can give Claude access to databases, external APIs, domain-specific logic, or any other capability your application needs.

## Quick reference

| What you want to do | Do this |
| :- | :- |
| Define a tool | Use [`@tool`](/docs/en/agent-sdk/python#tool) (Python) or [`tool()`](/docs/en/agent-sdk/typescript#tool) (TypeScript) with a name, description, schema, and handler. See [Create a custom tool](#create-a-custom-tool). |
| Make a parameter optional | Declare it optional in the schema and apply the default in the handler. See [Make a parameter optional](#make-a-parameter-optional). |
| Register a tool with Claude | Wrap it in `create_sdk_mcp_server` (Python) or `createSdkMcpServer` (TypeScript) and pass the server to `query()` through `mcp_servers` / `mcpServers`. See [Call a custom tool](#call-a-custom-tool). |
| Pre-approve a tool | Add its fully qualified name to `allowed_tools` (Python) or `allowedTools` (TypeScript). See [Configure allowed tools](#configure-allowed-tools). |
| Require approval for Claude's calls to a tool, or block them | In the TypeScript SDK, add a `permission_policy` for the tool to the config object that `createSdkMcpServer()` returns. See [Require approval for specific tools](#require-approval-for-specific-tools). |
| Remove a built-in tool from Claude's context | Pass a `tools` array listing only the built-ins you want. See [Configure allowed tools](#configure-allowed-tools). |
| Let Claude call tools in parallel | Set `readOnlyHint: true` on tools with no side effects. See [Add tool annotations](#add-tool-annotations). |
| Control the error message Claude reads | Return `isError: true` (TypeScript) or `"is_error": True` (Python) with a message you compose, instead of surfacing the raw exception. See [Handle errors](#handle-errors). |
| Return images or files | Use `image` or `resource` blocks in the content array. See [Return images and resources](#return-images-and-resources). |
| Return a machine-readable JSON result | Set `structuredContent` on the result. See [Return structured data](#return-structured-data). |
| Scale to many tools | Use [tool search](/docs/en/agent-sdk/tool-search) to load tools on demand. |

## Create a custom tool

A tool is defined by four parts, passed as arguments to the [`tool()`](/docs/en/agent-sdk/typescript#tool) helper in TypeScript or the [`@tool`](/docs/en/agent-sdk/python#tool) decorator in Python:

* **Name:** a unique identifier Claude uses to call the tool.
* **Description:** what the tool does. Claude reads this to decide when to call it.
* **Input schema:** the arguments the tool accepts, declared per language:
  * **TypeScript**: a [Zod schema](https://zod.dev/). The handler's `args` take their types from it. Call `.describe()` on a field to give it a description Claude sees.
  * **Python**: a dict mapping names to types, like `{"latitude": float}`, which the SDK converts to JSON Schema for you. Wrap a type in `Annotated`, like `{"latitude": Annotated[float, "Latitude coordinate"]}`, to give the field a description Claude sees. The decorator also accepts a full [JSON Schema](https://json-schema.org/understanding-json-schema/about) dict directly when you need enums, ranges, optional fields, or nested objects.
* **Handler:** the async function that runs when Claude calls the tool. It receives the validated arguments and must return an object with:
  * `content` (required): an array of result blocks, each with a `type` of `"text"`, `"image"`, `"audio"`, `"resource"`, or `"resource_link"`. See [Return images and resources](#return-images-and-resources) for non-text blocks.
  * `structuredContent` (optional): a JSON object holding the result as machine-readable data, returned alongside `content`. The Python `@tool` decorator doesn't forward this field. See [Return structured data](#return-structured-data).
  * `isError` (optional, `is_error` in Python): set to `true` to signal a tool failure so Claude can react to it. See [Handle errors](#handle-errors).
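
To see how the two Python schema forms relate, this minimal sketch expands the dict shorthand into JSON Schema. It is an illustration, not the SDK's converter: `to_json_schema` and `JSON_TYPES` are hypothetical names, and the type mapping covers only four scalar types.

```python
from typing import Annotated, Any, get_args, get_origin

# A simplified mapping that covers only four scalar types
JSON_TYPES = {str: "string", int: "integer", float: "number", bool: "boolean"}


def to_json_schema(shorthand: dict[str, Any]) -> dict[str, Any]:
    """Hypothetical helper: expand {name: type} into a JSON Schema object."""
    properties = {}
    for name, hint in shorthand.items():
        if get_origin(hint) is Annotated:
            # get_args returns the base type followed by the annotation metadata
            base, description = get_args(hint)[:2]
            properties[name] = {"type": JSON_TYPES[base], "description": description}
        else:
            properties[name] = {"type": JSON_TYPES[hint]}
    # The dict form requires every key
    return {"type": "object", "properties": properties, "required": list(shorthand)}


schema = to_json_schema(
    {"latitude": Annotated[float, "Latitude coordinate"], "longitude": float}
)
print(schema)
```

The shorthand has no place for enums, ranges, or optional keys. Use the full JSON Schema dict for those cases, or a TypedDict class for optional keys.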

After defining a tool, wrap it in a server with [`createSdkMcpServer`](/docs/en/agent-sdk/typescript#createsdkmcpserver) (TypeScript) or [`create_sdk_mcp_server`](/docs/en/agent-sdk/python#create_sdk_mcp_server) (Python). The server runs in-process inside your application, not as a separate process.

Python examples on this page that make HTTP requests use [httpx](https://www.python-httpx.org/). Add it with the package manager your project uses:

> [tab] Python (uv)
>
> ```bash theme={null}
> uv add httpx
> ```

> [tab] Python (pip)
>
> ```bash theme={null}
> pip install httpx
> ```

### Weather tool example

This example defines a `get_temperature` tool and wraps it in an MCP server, without passing the server to `query`. To run the tool, see [Call a custom tool](#call-a-custom-tool).

```python Python theme={null}
from typing import Annotated, Any
import httpx
from claude_agent_sdk import tool, create_sdk_mcp_server


# Define a tool: name, description, input schema, handler
@tool(
    "get_temperature",
    "Get the current temperature at a location",
    {
        "latitude": Annotated[float, "Latitude coordinate"],
        "longitude": Annotated[float, "Longitude coordinate"],
    },
)
async def get_temperature(args: dict[str, Any]) -> dict[str, Any]:
    async with httpx.AsyncClient() as client:
        response = await client.get(
            "https://api.open-meteo.com/v1/forecast",
            params={
                "latitude": args["latitude"],
                "longitude": args["longitude"],
                "current": "temperature_2m",
                "temperature_unit": "fahrenheit",
            },
        )
        data = response.json()

    # Return a content array - Claude sees this as the tool result
    return {
        "content": [
            {
                "type": "text",
                "text": f"Temperature: {data['current']['temperature_2m']}°F",
            }
        ]
    }


# Wrap the tool in an in-process MCP server
weather_server = create_sdk_mcp_server(
    name="weather",
    version="1.0.0",
    tools=[get_temperature],
)
```

```typescript TypeScript theme={null}
import { tool, createSdkMcpServer } from "@anthropic-ai/claude-agent-sdk";
import { z } from "zod";

// Define a tool: name, description, input schema, handler
const getTemperature = tool(
  "get_temperature",
  "Get the current temperature at a location",
  {
    latitude: z.number().describe("Latitude coordinate"), // .describe() adds a field description Claude sees
    longitude: z.number().describe("Longitude coordinate")
  },
  async (args) => {
    // args is typed from the schema: { latitude: number; longitude: number }
    const response = await fetch(
      `https://api.open-meteo.com/v1/forecast?latitude=${args.latitude}&longitude=${args.longitude}&current=temperature_2m&temperature_unit=fahrenheit`
    );
    const data: any = await response.json();

    // Return a content array - Claude sees this as the tool result
    return {
      content: [{ type: "text", text: `Temperature: ${data.current.temperature_2m}°F` }]
    };
  }
);

// Wrap the tool in an in-process MCP server
const weatherServer = createSdkMcpServer({
  name: "weather",
  version: "1.0.0",
  tools: [getTemperature]
});
```

See the [`tool()`](/docs/en/agent-sdk/typescript#tool) TypeScript reference or the [`@tool`](/docs/en/agent-sdk/python#tool) Python reference for full parameter details, including JSON Schema input formats and return value structure.

### Make a parameter optional

To make a parameter optional, declare it optional in the schema and apply the default in the handler:

* **TypeScript**: add `.optional()` to the Zod field.
* **Python**: the dict schema requires every key. Use the JSON Schema form, leave the parameter out of `required`, and read it with `args.get()`. For a typed schema with optional keys, see [TypedDict class](/docs/en/agent-sdk/python#input-schema-options).

The [`get_precipitation_chance` tool](#add-more-tools) shows both patterns.
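
How you apply the default matters when a falsy value such as `0` is valid input. This minimal sketch calls a handler directly, without the `@tool` decorator; the `format_temperature` handler and its `value` and `decimals` parameters are hypothetical.

```python
import asyncio
from typing import Any

# Hypothetical schema: "decimals" is in properties but left out of required
schema = {
    "type": "object",
    "properties": {
        "value": {"type": "number"},
        "decimals": {"type": "integer", "minimum": 0},
    },
    "required": ["value"],
}


async def format_temperature(args: dict[str, Any]) -> dict[str, Any]:
    # .get() applies the default only when the key is missing, so 0 is kept.
    # `args.get("decimals") or 1` would turn an explicit 0 into 1.
    decimals = args.get("decimals", 1)
    text = f"{args['value']:.{decimals}f}°F"
    return {"content": [{"type": "text", "text": text}]}


omitted = asyncio.run(format_temperature({"value": 62.14}))
explicit_zero = asyncio.run(format_temperature({"value": 62.14, "decimals": 0}))
print(omitted["content"][0]["text"])  # 62.1°F
print(explicit_zero["content"][0]["text"])  # 62°F
```

In TypeScript, `??` likewise keeps an explicit `0`, while `||` replaces it with the default.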

### Call a custom tool

To call a custom tool, follow these steps:

1. Pass the MCP server you created to `query` using the `mcpServers` option (`mcp_servers` in Python).
2. List the tool's [fully qualified name](/docs/en/agent-sdk/mcp#tool-naming-convention) in `allowedTools` (`allowed_tools` in Python) to [pre-approve](/docs/en/agent-sdk/permissions#allow-and-deny-rules) its calls. That name follows the convention `mcp__{server_name}__{tool_name}`, where `{server_name}` is the key you give the server in `mcpServers`. If the key contains characters such as `.` or spaces, replace them with `_` when you write `{server_name}`.
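
The naming rule in step 2 can be sketched as a small function. `qualified_tool_name` is a hypothetical helper, not part of the SDK, and it replaces only `.` and spaces, the two characters step 2 gives as examples.

```python
import re


def qualified_tool_name(server_key: str, tool_name: str) -> str:
    """Hypothetical helper: build mcp__{server_name}__{tool_name}."""
    # Dots and spaces in the key become underscores
    server_name = re.sub(r"[. ]", "_", server_key)
    return f"mcp__{server_name}__{tool_name}"


print(qualified_tool_name("weather", "get_temperature"))
# mcp__weather__get_temperature
print(qualified_tool_name("my.weather api", "get_temperature"))
# mcp__my_weather_api__get_temperature
```

Choosing a key made only of letters, digits, and underscores avoids the substitution entirely.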

The following snippets reuse `weather_server` (Python) or `weatherServer` (TypeScript) from the [weather tool example](#weather-tool-example) to ask Claude for the temperature in San Francisco.

```python Python theme={null}
import asyncio
from claude_agent_sdk import query, ClaudeAgentOptions, ResultMessage


async def main():
    options = ClaudeAgentOptions(
        mcp_servers={"weather": weather_server},
        allowed_tools=["mcp__weather__get_temperature"],
    )

    async for message in query(
        prompt="What's the temperature in San Francisco?",
        options=options,
    ):
        if isinstance(message, ResultMessage) and message.subtype == "success":
            print(message.result)


asyncio.run(main())
```

```typescript TypeScript theme={null}
import { query } from "@anthropic-ai/claude-agent-sdk";

for await (const message of query({
  prompt: "What's the temperature in San Francisco?",
  options: {
    mcpServers: { weather: weatherServer },
    allowedTools: ["mcp__weather__get_temperature"]
  }
})) {
  if (message.type === "result" && message.subtype === "success") {
    console.log(message.result);
  }
}
```

Combine the snippet for your language with the tool and server definitions from the [weather tool example](#weather-tool-example) in one file, `weather.py` or `weather.ts`, then run it from your terminal:

> [tab] TypeScript
>
> ```bash theme={null}
> npx tsx weather.ts
> ```

> [tab] Python (uv)
>
> ```bash theme={null}
> uv run weather.py
> ```

> [tab] Python (pip)
>
> Activate the virtual environment where you installed the SDK, then run:
>
> ```bash theme={null}
> python weather.py
> ```

Claude calls `get_temperature` and the script prints a one-line answer with the current temperature in San Francisco.

### Add more tools

A server holds as many tools as you list in its `tools` array. With more than one tool on a server, you can list each one in `allowedTools` individually or use the wildcard `mcp__weather__*` to cover every tool the server exposes.
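
This minimal sketch shows which names the wildcard covers. It uses the standard library's `fnmatch` to filter a list of names, and `mcp__calendar__list_events` is a hypothetical tool on another server.

```python
from fnmatch import fnmatchcase

tool_names = [
    "mcp__weather__get_temperature",
    "mcp__weather__get_precipitation_chance",
    "mcp__calendar__list_events",  # Hypothetical tool on a different server
]

# The wildcard covers every tool the weather server exposes
covered = [name for name in tool_names if fnmatchcase(name, "mcp__weather__*")]
print(covered)
```

The wildcard also pre-approves any tool you add to the server later, so list names individually if new tools should not be approved automatically.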

The example below defines a second tool, `get_precipitation_chance`, and replaces the `weatherServer` definition from the [weather tool example](#weather-tool-example) with one that lists both tools in the array.

```python Python theme={null}
# Define a second tool for the same server
@tool(
    "get_precipitation_chance",
    "Get the hourly precipitation probability for a location",
    {
        "type": "object",
        "properties": {
            "latitude": {"type": "number"},
            "longitude": {"type": "number"},
            "hours": {
                "type": "integer",
                "minimum": 1,
                "maximum": 24,
                "description": "How many hours of forecast to return",
            },
        },
        # 'hours' is left out of required, so Claude can omit it
        "required": ["latitude", "longitude"],
    },
)
async def get_precipitation_chance(args: dict[str, Any]) -> dict[str, Any]:
    # 'hours' isn't in required - read it with .get() to fall back to a default
    hours = args.get("hours", 12)
    async with httpx.AsyncClient() as client:
        response = await client.get(
            "https://api.open-meteo.com/v1/forecast",
            params={
                "latitude": args["latitude"],
                "longitude": args["longitude"],
                "hourly": "precipitation_probability",
                "forecast_days": 1,
            },
        )
        data = response.json()
    chances = data["hourly"]["precipitation_probability"][:hours]

    return {
        "content": [
            {
                "type": "text",
                "text": f"Next {hours} hours: {'%, '.join(map(str, chances))}%",
            }
        ]
    }


# Rebuild the server with both tools in the array
weather_server = create_sdk_mcp_server(
    name="weather",
    version="1.0.0",
    tools=[get_temperature, get_precipitation_chance],
)
```

```typescript TypeScript theme={null}
// Define a second tool for the same server
const getPrecipitationChance = tool(
  "get_precipitation_chance",
  "Get the hourly precipitation probability for a location",
  {
    latitude: z.number(),
    longitude: z.number(),
    hours: z
      .number()
      .int()
      .min(1)
      .max(24)
      .optional() // .optional() lets Claude omit the parameter
      .describe("How many hours of forecast to return")
  },
  async (args) => {
    const hours = args.hours ?? 12; // Apply the default in the handler
    const response = await fetch(
      `https://api.open-meteo.com/v1/forecast?latitude=${args.latitude}&longitude=${args.longitude}&hourly=precipitation_probability&forecast_days=1`
    );
    const data: any = await response.json();
    const chances = data.hourly.precipitation_probability.slice(0, hours);

    return {
      content: [{ type: "text", text: `Next ${hours} hours: ${chances.join("%, ")}%` }]
    };
  }
);

// Rebuild the server with both tools in the array
const weatherServer = createSdkMcpServer({
  name: "weather",
  version: "1.0.0",
  tools: [getTemperature, getPrecipitationChance]
});
```

[Tool search](/docs/en/agent-sdk/tool-search) is on by default and defers SDK MCP tools: Claude sees each tool's name in a compact list and loads its full schema on demand. With tool search disabled, every tool in this array consumes context window space on every turn. In TypeScript, pass `alwaysLoad: true` in the `extras` argument of [`tool()`](/docs/en/agent-sdk/typescript#tool) or in the options of [`createSdkMcpServer()`](/docs/en/agent-sdk/typescript#createsdkmcpserver) to keep a tool's full schema in the initial prompt.

### Add tool annotations

[Tool annotations](https://modelcontextprotocol.io/docs/concepts/tools#tool-annotations) are optional metadata describing how a tool behaves. In TypeScript, pass them in the `annotations` field of the fifth argument to the `tool()` helper. In Python, pass them through the `annotations` keyword argument of the `@tool` decorator. All hint fields are Booleans.

| Field | Default | Meaning |
| :- | :- | :- |
| `readOnlyHint` | `false` | Tool does not modify its environment. Controls whether the tool can be called in parallel with other read-only tools. |
| `destructiveHint` | `true` | Tool may perform destructive updates. Set it to `true` explicitly on any tool you [mark `always_ask`](#require-approval-for-specific-tools). |
| `idempotentHint` | `false` | Repeated calls with the same arguments have no additional effect. |
| `openWorldHint` | `true` | Tool reaches systems outside your process. |

Annotations are metadata, not enforcement. A tool marked `readOnlyHint: true` can still write to disk if that's what the handler does. Keep the annotation accurate to the handler.
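
An inaccurate `readOnlyHint` matters because it allows calls to overlap. This minimal sketch uses `asyncio.gather` as a stand-in for parallel tool calls and shows a lost update in a handler that writes state; `store`, `increment`, and `run` are hypothetical names.

```python
import asyncio

store = {"count": 0}  # Hypothetical shared state


async def increment() -> None:
    # Read-modify-write: not read-only, so it is unsafe to overlap
    current = store["count"]
    await asyncio.sleep(0)  # Stands in for I/O; lets another call run
    store["count"] = current + 1


async def run(parallel: bool) -> int:
    store["count"] = 0
    if parallel:
        # Assumption: gather approximates two calls running in parallel
        await asyncio.gather(increment(), increment())
    else:
        await increment()
        await increment()
    return store["count"]


sequential = asyncio.run(run(parallel=False))
overlapping = asyncio.run(run(parallel=True))
print(sequential)  # 2
print(overlapping)  # 1, because both calls read 0 before either wrote
```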

This example adds `readOnlyHint` to the `get_temperature` tool from the [weather tool example](#weather-tool-example).

```python Python theme={null}
from claude_agent_sdk import tool, ToolAnnotations


@tool(
    "get_temperature",
    "Get the current temperature at a location",
    {"latitude": float, "longitude": float},
    annotations=ToolAnnotations(
        readOnlyHint=True
    ),  # Lets Claude batch this with other read-only calls
)
async def get_temperature(args):
    return {"content": [{"type": "text", "text": "..."}]}
```

```typescript TypeScript theme={null}
import { tool } from "@anthropic-ai/claude-agent-sdk";
import { z } from "zod";

tool(
  "get_temperature",
  "Get the current temperature at a location",
  { latitude: z.number(), longitude: z.number() },
  async (args) => ({ content: [{ type: "text", text: `...` }] }),
  { annotations: { readOnlyHint: true } } // Lets Claude batch this with other read-only calls
);
```

See `ToolAnnotations` in the [TypeScript](/docs/en/agent-sdk/typescript#toolannotations) or [Python](/docs/en/agent-sdk/python#toolannotations) reference.

## Control tool access

The [weather tool example](#weather-tool-example) registered a server and listed tools in `allowedTools`. This section covers how to scope access when you have multiple tools or want to restrict built-ins. For how tool names are constructed, see [Call a custom tool](#call-a-custom-tool).

### Configure allowed tools

You control two layers with the `tools`, `allowedTools`, and `disallowedTools` options:

* **Availability**: whether a tool appears in Claude's context. To change it, use the `tools` option or list a bare built-in name such as `"Bash"` in `disallowedTools`.
* **Permission**: whether Claude Code approves a call when Claude makes it. To change it, use `allowedTools` or a scoped `disallowedTools` rule such as `"Bash(rm *)"`.

| Option | Layer | Effect |
| :- | :- | :- |
| `tools: ["Read", "Grep"]` | Availability | Only the listed built-ins are in Claude's context. Unlisted built-ins are removed. MCP tools are unaffected. |
| `tools: []` | Availability | All built-ins are removed. Claude can only use your MCP tools. |
| `allowedTools` / `allowed_tools` | Permission | Listed tools are pre-approved, apart from the [calls that no allow rule approves](/docs/en/agent-sdk/permissions#calls-an-allow-rule-never-approves). Calls to tools you leave out of the list go through the [permission flow](/docs/en/agent-sdk/permissions). |
| `disallowedTools` / `disallowed_tools` | Both | A bare built-in name such as `"Bash"` removes the tool from Claude's context. A scoped rule such as `"Bash(rm *)"` leaves the tool in context and denies the calls that match it [as written](/docs/en/permissions#bash-rule-limits). |

To remove a built-in from Claude's context, omit it from `tools` or list its bare name in `disallowedTools` (TypeScript) or `disallowed_tools` (Python). For the full evaluation order, see [Configure permissions](/docs/en/agent-sdk/permissions#how-permissions-are-evaluated).
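
The availability rules can be modeled in a few lines. This is a simplified sketch of the behavior in the table, not the SDK's logic: `visible_builtins` is a hypothetical helper, `BUILTINS` is only a sample of the built-in tools, and the helper handles only bare built-in names and scoped rules, not tool-name globs such as `"*"`.

```python
from typing import Optional

BUILTINS = ["Read", "Grep", "Bash"]  # Sample subset, not the full list


def visible_builtins(
    tools: Optional[list[str]] = None,
    disallowed: Optional[list[str]] = None,
) -> list[str]:
    """Hypothetical model of which built-ins stay in Claude's context."""
    # Omitting `tools` keeps every built-in; an empty list removes them all
    available = BUILTINS if tools is None else [n for n in BUILTINS if n in tools]
    # A bare built-in name removes the tool; a scoped rule leaves it in context
    bare_names = {rule for rule in disallowed or [] if "(" not in rule}
    return [name for name in available if name not in bare_names]


print(visible_builtins(tools=["Read", "Grep"]))  # ['Read', 'Grep']
print(visible_builtins(tools=[]))  # []
print(visible_builtins(disallowed=["Bash"]))  # ['Read', 'Grep']
print(visible_builtins(disallowed=["Bash(rm *)"]))  # ['Read', 'Grep', 'Bash']
```

In the last case `Bash` stays in context, and the scoped rule acts only at the permission layer.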

### Require approval for specific tools

When you set a tool's `permission_policy` field to `always_ask`, `allowedTools` stops approving that tool's calls, so they can reach your [`canUseTool`](/docs/en/agent-sdk/user-input) callback. Set `always_deny` instead to [block Claude's calls to the tool](/docs/en/agent-sdk/typescript#permission-policy-values). The field is TypeScript-only and requires Agent SDK v0.3.301 or later.

Put the policy entry in a `tools` array on the config object `createSdkMcpServer()` returns, not in the `tools` option you pass into that function. This example spreads `weatherServer` from the [weather tool example](#weather-tool-example) and adds a `tools` array giving `get_temperature` the `always_ask` policy:

```typescript TypeScript theme={null}
options: {
  mcpServers: {
    weather: {
      ...weatherServer,
      tools: [{ name: "get_temperature", permission_policy: "always_ask" as const }]
    }
  },
  allowedTools: ["mcp__weather__get_temperature"],
  permissionMode: "default",
  canUseTool: async (toolName, input) => {
    console.log(`Approval requested for ${toolName}`);
    return { behavior: "allow", updatedInput: input };
  }
}
```

To try the policy, replace the `options` in the [Call a custom tool](#call-a-custom-tool) script with this example's `options`, then run that script from your terminal. The script prints `Approval requested for mcp__weather__get_temperature`, followed by Claude's answer about the temperature. For a complete script, see the [TypeScript reference](/docs/en/agent-sdk/typescript#mcpsdkserverconfigwithinstance).

If you use `auto` or `plan` [permission mode](/docs/en/agent-sdk/permissions#permission-modes), set `destructiveHint: true` in the tool's [annotations](#add-tool-annotations) to keep the [auto mode classifier](/docs/en/permission-modes#eliminate-prompts-with-auto-mode) from approving calls in place of your callback. Otherwise the classifier can approve some `always_ask` calls, under [conditions listed in the TypeScript reference](/docs/en/agent-sdk/typescript#permission-modes-that-can-approve-an-always_ask-call). Set the hint explicitly, because an unset `destructiveHint` counts as `false` for `always_ask` calls rather than defaulting to `true`.

## Handle errors

A handler error doesn't stop the agent loop. The SDK's in-process MCP server catches uncaught exceptions and returns them as error results, so how you report an error determines what Claude reads, not whether the query fails:

| What happens | Result |
| :- | :- |
| Handler throws an uncaught exception | The MCP server converts it to an error result carrying the raw exception message. Claude sees that message, and the agent loop continues. |
| Handler catches the error and returns `isError: true` (TS) / `"is_error": True` (Python) | Claude sees the message you compose. You can add context the raw exception lacks, such as which request failed or what to try instead. |

In both cases Claude can retry, try a different tool, or explain the failure. Catch errors yourself when the raw exception message isn't enough for Claude to act on.
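
This minimal sketch compares the two outcomes side by side. `call_handler` is a hypothetical stand-in for the server's catch-all, assuming it reports `str(e)`; `CITIES`, `lookup_raw`, and `lookup_composed` are also hypothetical.

```python
import asyncio
from typing import Any

CITIES = {"San Francisco": "37.77, -122.42"}  # Hypothetical lookup table


def text_result(text: str, is_error: bool = False) -> dict[str, Any]:
    return {"content": [{"type": "text", "text": text}], "is_error": is_error}


async def call_handler(handler, args: dict[str, Any]) -> dict[str, Any]:
    # Assumption: approximates the server turning an exception into an error result
    try:
        return await handler(args)
    except Exception as e:
        return text_result(str(e), is_error=True)


async def lookup_raw(args: dict[str, Any]) -> dict[str, Any]:
    return text_result(CITIES[args["city"]])  # Raises KeyError for unknown cities


async def lookup_composed(args: dict[str, Any]) -> dict[str, Any]:
    city = args["city"]
    if city not in CITIES:
        # Say what failed and what to try instead
        known = ", ".join(CITIES)
        return text_result(f"Unknown city {city}. Known cities: {known}", is_error=True)
    return text_result(CITIES[city])


raw = asyncio.run(call_handler(lookup_raw, {"city": "Atlantis"}))
composed = asyncio.run(call_handler(lookup_composed, {"city": "Atlantis"}))
print(raw["content"][0]["text"])  # 'Atlantis'
print(composed["content"][0]["text"])
# Unknown city Atlantis. Known cities: San Francisco
```

Both results are errors, but only the second gives Claude enough information to recover.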

The example below handles two kinds of failures inside the handler and composes the error message Claude reads. An unsuccessful HTTP status (anything other than 200 in Python, anything outside 200-299 in TypeScript) is detected on the response and returned as an error result. A network error or invalid JSON is caught by the surrounding `try/except` (Python) or `try/catch` (TypeScript) and also returned as an error result. In both cases Claude receives a message that describes the failure instead of a bare exception string.

```python Python theme={null}
import json
import httpx
from typing import Any
from claude_agent_sdk import tool


@tool(
    "fetch_data",
    "Fetch data from an API",
    {"endpoint": str},  # Simple schema
)
async def fetch_data(args: dict[str, Any]) -> dict[str, Any]:
    try:
        async with httpx.AsyncClient() as client:
            response = await client.get(args["endpoint"])
            if response.status_code != 200:
                # Return the failure as a tool result so Claude can react to it.
                # is_error marks this as a failed call rather than odd-looking data.
                return {
                    "content": [
                        {
                            "type": "text",
                            "text": f"API error: {response.status_code} {response.reason_phrase}",
                        }
                    ],
                    "is_error": True,
                }

            data = response.json()
            return {"content": [{"type": "text", "text": json.dumps(data, indent=2)}]}
    except Exception as e:
        # Composes the message Claude reads. An uncaught exception would
        # reach Claude as the raw str(e) with no context.
        return {
            "content": [{"type": "text", "text": f"Failed to fetch data: {str(e)}"}],
            "is_error": True,
        }
```

```typescript TypeScript theme={null}
import { tool } from "@anthropic-ai/claude-agent-sdk";
import { z } from "zod";

tool(
  "fetch_data",
  "Fetch data from an API",
  {
    endpoint: z.string().url().describe("API endpoint URL")
  },
  async (args) => {
    try {
      const response = await fetch(args.endpoint);

      if (!response.ok) {
        // Return the failure as a tool result so Claude can react to it.
        // isError marks this as a failed call rather than odd-looking data.
        return {
          content: [
            {
              type: "text",
              text: `API error: ${response.status} ${response.statusText}`
            }
          ],
          isError: true
        };
      }

      const data = await response.json();
      return {
        content: [
          {
            type: "text",
            text: JSON.stringify(data, null, 2)
          }
        ]
      };
    } catch (error) {
      // Composes the message Claude reads. An uncaught throw would
      // reach Claude as the raw error message with no context.
      return {
        content: [
          {
            type: "text",
            text: `Failed to fetch data: ${error instanceof Error ? error.message : String(error)}`
          }
        ],
        isError: true
      };
    }
  }
);
```

## Return images and resources

The `content` array in a tool result accepts `text`, `image`, `audio`, `resource`, and `resource_link` blocks. You can mix them in the same response. In TypeScript, the SDK saves audio blocks to disk and Claude receives a text block with the saved file path; in Python, the SDK drops audio blocks from the tool result and logs a warning.

Claude receives each resource link block as a text block containing the link's name, URI, and description. Your application gets the links from these places:

* **TypeScript**: read the links from the [`resourceLinks`](/docs/en/agent-sdk/typescript#sdkusermessage) array in the user message's `tool_use_result` field.
* **Python**: for an `@tool` handler, read the links from the tool result's text blocks. For a standalone server, see the [`resourceLinks` key](/docs/en/agent-sdk/python#usermessage).
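
As a minimal sketch of a mixed response, this handler returns a text block and a resource link together. The `resource_link` fields follow the MCP specification; the `list_reports` handler and the file it points to are hypothetical, and the handler is called directly rather than through `@tool`.

```python
import asyncio
from typing import Any


async def list_reports(args: dict[str, Any]) -> dict[str, Any]:
    """Hypothetical handler that mixes two block types in one result."""
    return {
        "content": [
            {"type": "text", "text": "Found 1 report."},
            {
                # A link names the resource without embedding its content
                "type": "resource_link",
                "uri": "file:///tmp/report.md",
                "name": "report.md",
                "description": "Generated weather report",
                "mimeType": "text/markdown",
            },
        ]
    }


result = asyncio.run(list_reports({}))
print([block["type"] for block in result["content"]])  # ['text', 'resource_link']
```

Because Claude sees only the link's name, URI, and description, write a description that says what the resource contains.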

### Images

An image block carries the image bytes inline, encoded as base64. There is no URL field. To return an image that lives at a URL, fetch it in the handler, read the response bytes, and base64-encode them before returning. A PNG, JPEG, GIF, or WebP image reaches Claude as visual input; an image of any other type is saved to disk and Claude receives its file path as text instead.

| Field | Type | Notes |
| :- | :- | :- |
| `type` | `"image"` | |
| `data` | `string` | Base64-encoded bytes. Raw base64 only, no `data:image/...;base64,` prefix |
| `mimeType` | `string` | Required. For example `image/png`, `image/jpeg`, `image/webp`, `image/gif` |

```python Python theme={null}
import base64
import httpx
from claude_agent_sdk import tool


# Define a tool that fetches an image from a URL and returns it to Claude
@tool("fetch_image", "Fetch an image from a URL and return it to Claude", {"url": str})
async def fetch_image(args):
    async with httpx.AsyncClient() as client:  # Fetch the image bytes
        response = await client.get(args["url"])
        response.raise_for_status()  # Don't return an error page as an image

    return {
        "content": [
            {
                "type": "image",
                "data": base64.b64encode(response.content).decode(
                    "ascii"
                ),  # Base64-encode the raw bytes
                "mimeType": response.headers.get(
                    "content-type", "image/png"
                ),  # Read MIME type from the response
            }
        ]
    }
```

```typescript TypeScript theme={null}
import { tool } from "@anthropic-ai/claude-agent-sdk";
import { z } from "zod";

tool(
  "fetch_image",
  "Fetch an image from a URL and return it to Claude",
  {
    url: z.string().url()
  },
  async (args) => {
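    const response = await fetch(args.url); // Fetch the image bytes
    if (!response.ok) {
      // Don't return an error page as an image
      throw new Error(`Image request failed: ${response.status} ${response.statusText}`);
    }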
    const buffer = Buffer.from(await response.arrayBuffer()); // Read into a Buffer for base64 encoding
    const mimeType = response.headers.get("content-type") ?? "image/png";

    return {
      content: [
        {
          type: "image",
          data: buffer.toString("base64"), // Base64-encode the raw bytes
          mimeType
        }
      ]
    };
  }
);
```
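
If your image source already produces a data URL, remove the prefix before you return it. This minimal sketch splits a data URL into the `data` and `mimeType` fields; `image_block_from_data_url` is a hypothetical helper that assumes a base64-encoded `data:image/...` URL.

```python
import base64


def image_block_from_data_url(data_url: str) -> dict[str, str]:
    """Hypothetical helper: convert a base64 image data URL to an image block."""
    header, separator, payload = data_url.partition(",")
    if not (
        separator and header.startswith("data:image/") and header.endswith(";base64")
    ):
        raise ValueError("Expected a base64-encoded image data URL")
    # The MIME type sits between "data:" and the first semicolon
    mime_type = header[len("data:") :].split(";")[0]
    base64.b64decode(payload, validate=True)  # Raises if the payload isn't base64
    return {"type": "image", "data": payload, "mimeType": mime_type}


# The 8-byte PNG signature stands in for real image bytes
encoded = base64.b64encode(b"\x89PNG\r\n\x1a\n").decode("ascii")
block = image_block_from_data_url(f"data:image/png;base64,{encoded}")
print(block["mimeType"])  # image/png
```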

### Resources

A resource block embeds a piece of content identified by a URI. The content itself goes inline in `resource.text` or `resource.blob`. Use a resource block when your tool produces a generated file or a record from an external system.

| Field | Type | Notes |
| :- | :- | :- |
| `type` | `"resource"` | |
| `resource.uri` | `string` | Identifier for the content. Any URI scheme |
| `resource.text` | `string` | The content, if it's text. Provide this or `blob`, not both |
| `resource.blob` | `string` | The content base64-encoded, if it's binary. TypeScript only: the Python SDK drops binary resources from the tool result and logs a warning |
| `resource.mimeType` | `string` | Optional |

This example shows a resource block returned from inside a tool handler. The URI, `file:///tmp/report.md`, only identifies the content; the SDK doesn't read from it.

```typescript TypeScript theme={null}
return {
  content: [
    {
      type: "resource",
      resource: {
        uri: "file:///tmp/report.md", // Label for Claude to reference, not a path the SDK reads
        mimeType: "text/markdown",
        text: "# Report\n..." // The actual content, inline
      }
    }
  ]
};
```

```python Python theme={null}
return {
    "content": [
        {
            "type": "resource",
            "resource": {
                "uri": "file:///tmp/report.md",  # Not a path the SDK reads
                "mimeType": "text/markdown",
                "text": "# Report\n...",  # The actual content, inline
            },
        }
    ]
}
```

These block shapes come from the MCP `CallToolResult` type. See the [MCP specification](https://modelcontextprotocol.io/specification/2025-06-18/server/tools#tool-result) for the full definition.
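
Because the Python SDK drops binary resources, a Python handler that may receive either kind of content needs a fallback. One possible approach, sketched here with a hypothetical `resource_or_notice` helper, embeds UTF-8 text as a resource and describes anything else in a text block. Treating valid UTF-8 as text is an assumption.

```python
from typing import Any


def resource_or_notice(uri: str, payload: bytes, mime_type: str) -> dict[str, Any]:
    """Hypothetical helper: embed text, or describe binary content instead."""
    try:
        # Assumption: bytes that decode as UTF-8 are text
        text = payload.decode("utf-8")
    except UnicodeDecodeError:
        # A blob would be dropped, so tell Claude what exists instead
        notice = f"Binary content at {uri} ({mime_type}, {len(payload)} bytes)"
        return {"type": "text", "text": notice}
    return {
        "type": "resource",
        "resource": {"uri": uri, "mimeType": mime_type, "text": text},
    }


text_block = resource_or_notice("file:///tmp/report.md", b"# Report", "text/markdown")
binary_block = resource_or_notice(
    "file:///tmp/data.bin", b"\xff\xfe\x00", "application/octet-stream"
)
print(text_block["type"])  # resource
print(binary_block["type"])  # text
```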

## Return structured data

`structuredContent` is an optional JSON object on the result, separate from the `content` array. Use it to return raw values that Claude can read as exact fields instead of parsing them out of a text string or image. For Python handlers, see [Structured content in Python](#structured-content-in-python).

When a TypeScript `tool()` handler succeeds and sets a non-empty `structuredContent` object, Claude receives that JSON in place of the result's text blocks. The result's image and resource blocks still reach Claude.

This handler returns a chart's data points in `structuredContent` and the chart as an image block from `chartPngBuffer`, a `Buffer` of the rendered PNG bytes:

```typescript TypeScript theme={null}
return {
  content: [
    {
      type: "image",
      data: chartPngBuffer.toString("base64"),
      mimeType: "image/png"
    }
  ],
  structuredContent: {
    series: "temperature_2m",
    unit: "fahrenheit",
    points: [62.1, 63.4, 65.0, 64.2]
  }
};
```

### Structured content in Python

The Python `@tool` decorator forwards only `content` and `is_error` from the handler's return dict. To send JSON to Claude, return a text block that contains the JSON.
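
This minimal sketch serializes the chart data from the TypeScript example into a text block. The `get_series` handler is hypothetical and is called directly rather than through `@tool`.

```python
import asyncio
import json
from typing import Any


async def get_series(args: dict[str, Any]) -> dict[str, Any]:
    """Hypothetical handler that sends JSON to Claude as text."""
    data = {
        "series": "temperature_2m",
        "unit": "fahrenheit",
        "points": [62.1, 63.4, 65.0, 64.2],
    }
    # Serialize into a text block; a structuredContent key would not be forwarded
    return {"content": [{"type": "text", "text": json.dumps(data)}]}


result = asyncio.run(get_series({}))
parsed = json.loads(result["content"][0]["text"])
print(parsed["points"])  # [62.1, 63.4, 65.0, 64.2]
```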

To read structured data from the `tool_use_result` field in your application, return `structuredContent` from one of these servers:

* **Standalone server**: run a separate [MCP server](/docs/en/agent-sdk/mcp) and connect to it.
* **In-process server**: create an `mcp.server.Server` object and pass it in an [`McpSdkServerConfig`](/docs/en/agent-sdk/python#mcpsdkserverconfig). Requires Python Agent SDK 0.2.140 or later.

When a successful call to either server returns a non-empty `structuredContent` object, Claude receives that JSON in place of any text blocks in the `content` array.

## Example: unit converter

This tool converts values between units of length, temperature, and weight. A user can ask "convert 100 kilometers to miles" or "what is 72°F in Celsius," and Claude picks the right unit type and units from the request.

It demonstrates two patterns:

* **Enum schemas:** `unit_type` is constrained to a fixed set of values. In TypeScript, use `z.enum()`. In Python, the dict schema doesn't support enums, so the full JSON Schema dict is required.
* **Unsupported input handling:** when a conversion pair isn't found, the handler returns `isError: true` (TypeScript) or `"is_error": True` (Python) so Claude can tell the user what went wrong rather than treating a failure as a normal result.

```python Python theme={null}
from typing import Any
from claude_agent_sdk import tool, create_sdk_mcp_server


# z.enum() in TypeScript becomes an "enum" constraint in JSON Schema.
# The dict schema has no equivalent, so full JSON Schema is required.
@tool(
    "convert_units",
    "Convert a value from one unit to another",
    {
        "type": "object",
        "properties": {
            "unit_type": {
                "type": "string",
                "enum": ["length", "temperature", "weight"],
                "description": "Category of unit",
            },
            "from_unit": {
                "type": "string",
                "description": "Unit to convert from, e.g. kilometers, fahrenheit, pounds",
            },
            "to_unit": {"type": "string", "description": "Unit to convert to"},
            "value": {"type": "number", "description": "Value to convert"},
        },
        "required": ["unit_type", "from_unit", "to_unit", "value"],
    },
)
async def convert_units(args: dict[str, Any]) -> dict[str, Any]:
    conversions = {
        "length": {
            "kilometers_to_miles": lambda v: v * 0.621371,
            "miles_to_kilometers": lambda v: v * 1.60934,
            "meters_to_feet": lambda v: v * 3.28084,
            "feet_to_meters": lambda v: v * 0.3048,
        },
        "temperature": {
            "celsius_to_fahrenheit": lambda v: (v * 9) / 5 + 32,
            "fahrenheit_to_celsius": lambda v: (v - 32) * 5 / 9,
            "celsius_to_kelvin": lambda v: v + 273.15,
            "kelvin_to_celsius": lambda v: v - 273.15,
        },
        "weight": {
            "kilograms_to_pounds": lambda v: v * 2.20462,
            "pounds_to_kilograms": lambda v: v * 0.453592,
            "grams_to_ounces": lambda v: v * 0.035274,
            "ounces_to_grams": lambda v: v * 28.3495,
        },
    }

    # Build a lookup key such as "kilometers_to_miles"; unit names must match exactly.
    key = f"{args['from_unit']}_to_{args['to_unit']}"
    fn = conversions.get(args["unit_type"], {}).get(key)

    if not fn:
        return {
            "content": [
                {
                    "type": "text",
                    "text": f"Unsupported conversion: {args['from_unit']} to {args['to_unit']}",
                }
            ],
            "is_error": True,
        }

    result = fn(args["value"])
    return {
        "content": [
            {
                "type": "text",
                "text": f"{args['value']} {args['from_unit']} = {result:.4f} {args['to_unit']}",
            }
        ]
    }


converter_server = create_sdk_mcp_server(
    name="converter",
    version="1.0.0",
    tools=[convert_units],
)
```

```typescript TypeScript theme={null}
import { tool, createSdkMcpServer } from "@anthropic-ai/claude-agent-sdk";
import { z } from "zod";

const convert = tool(
  "convert_units",
  "Convert a value from one unit to another",
  {
    unit_type: z.enum(["length", "temperature", "weight"]).describe("Category of unit"),
    from_unit: z
      .string()
      .describe("Unit to convert from, e.g. kilometers, fahrenheit, pounds"),
    to_unit: z.string().describe("Unit to convert to"),
    value: z.number().describe("Value to convert")
  },
  async (args) => {
    type Conversions = Record<string, Record<string, (v: number) => number>>;

    const conversions: Conversions = {
      length: {
        kilometers_to_miles: (v) => v * 0.621371,
        miles_to_kilometers: (v) => v * 1.60934,
        meters_to_feet: (v) => v * 3.28084,
        feet_to_meters: (v) => v * 0.3048
      },
      temperature: {
        celsius_to_fahrenheit: (v) => (v * 9) / 5 + 32,
        fahrenheit_to_celsius: (v) => ((v - 32) * 5) / 9,
        celsius_to_kelvin: (v) => v + 273.15,
        kelvin_to_celsius: (v) => v - 273.15
      },
      weight: {
        kilograms_to_pounds: (v) => v * 2.20462,
        pounds_to_kilograms: (v) => v * 0.453592,
        grams_to_ounces: (v) => v * 0.035274,
        ounces_to_grams: (v) => v * 28.3495
      }
    };

    // Build a lookup key such as "kilometers_to_miles"; unit names must match exactly.
    const key = `${args.from_unit}_to_${args.to_unit}`;
    const fn = conversions[args.unit_type]?.[key];

    if (!fn) {
      return {
        content: [
          {
            type: "text",
            text: `Unsupported conversion: ${args.from_unit} to ${args.to_unit}`
          }
        ],
        isError: true
      };
    }

    const result = fn(args.value);
    return {
      content: [
        {
          type: "text",
          text: `${args.value} ${args.from_unit} = ${result.toFixed(4)} ${args.to_unit}`
        }
      ]
    };
  }
);

const converterServer = createSdkMcpServer({
  name: "converter",
  version: "1.0.0",
  tools: [convert]
});
```
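
To see both return shapes without calling Claude, you can run the lookup logic on its own. This sketch uses a hypothetical `convert` function with a shortened conversion table in place of the decorated handler, so it needs no SDK install:

```python Python theme={null}
from typing import Any, Callable

# A subset of the handler's conversion table.
CONVERSIONS: dict[str, dict[str, Callable[[float], float]]] = {
    "length": {"kilometers_to_miles": lambda v: v * 0.621371},
    "temperature": {"fahrenheit_to_celsius": lambda v: (v - 32) * 5 / 9},
}


# Hypothetical stand-in that mirrors the handler's lookup and return values.
def convert(unit_type: str, from_unit: str, to_unit: str, value: float) -> dict[str, Any]:
    fn = CONVERSIONS.get(unit_type, {}).get(f"{from_unit}_to_{to_unit}")
    if not fn:
        text = f"Unsupported conversion: {from_unit} to {to_unit}"
        return {"content": [{"type": "text", "text": text}], "is_error": True}
    text = f"{value} {from_unit} = {fn(value):.4f} {to_unit}"
    return {"content": [{"type": "text", "text": text}]}


ok = convert("temperature", "fahrenheit", "celsius", 72)
failed = convert("length", "km", "miles", 100)

print(ok["content"][0]["text"])  # 72 fahrenheit = 22.2222 celsius
print(failed["content"][0]["text"])  # Unsupported conversion: km to miles
```

The second call fails because the key lookup is an exact match, so `km` doesn't resolve to `kilometers`. The example unit names in the `from_unit` description steer Claude toward the spellings the table contains.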

Once the server is defined, pass it to `query` the same way as in the weather example. This example sends three prompts in a loop to show the same tool handling different unit types. For each prompt, it inspects the `AssistantMessage` objects, which contain the tool calls Claude made during that turn, prints each `ToolUseBlock`, and then prints the final `ResultMessage` text. The output shows whether Claude used the tool or answered from its own knowledge.

Because [tool search](/docs/en/agent-sdk/tool-search) is on by default, the output may also include a `ToolSearch` call as Claude loads the deferred tool schema.

```python Python theme={null}
import asyncio
from claude_agent_sdk import (
    query,
    ClaudeAgentOptions,
    ResultMessage,
    AssistantMessage,
    ToolUseBlock,
)


async def main():
    options = ClaudeAgentOptions(
        # converter_server comes from the tool definition above
        mcp_servers={"converter": converter_server},
        allowed_tools=["mcp__converter__convert_units"],
    )

    prompts = [
        "Convert 100 kilometers to miles.",
        "What is 72°F in Celsius?",
        "How many pounds is 5 kilograms?",
    ]

    for prompt in prompts:
        try:
            async for message in query(prompt=prompt, options=options):
                if isinstance(message, AssistantMessage):
                    for block in message.content:
                        if isinstance(block, ToolUseBlock):
                            print(f"[tool call] {block.name}({block.input})")
                elif isinstance(message, ResultMessage) and message.subtype == "success":
                    print(f"Q: {prompt}\nA: {message.result}\n")
        except Exception as error:
            # A single-shot query() raises after yielding an error result. Only success
            # results are printed above, so handle the failure here and continue with
            # the next prompt.
            print(f"Call failed: {error}")


asyncio.run(main())
```

```typescript TypeScript theme={null}
import { query } from "@anthropic-ai/claude-agent-sdk";

const prompts = [
  "Convert 100 kilometers to miles.",
  "What is 72°F in Celsius?",
  "How many pounds is 5 kilograms?"
];

for (const prompt of prompts) {
  try {
    for await (const message of query({
      prompt,
      options: {
        // converterServer comes from the tool definition above
        mcpServers: { converter: converterServer },
        allowedTools: ["mcp__converter__convert_units"]
      }
    })) {
      if (message.type === "assistant") {
        for (const block of message.message.content) {
          if (block.type === "tool_use") {
            console.log(`[tool call] ${block.name}`, block.input);
          }
        }
      } else if (message.type === "result" && message.subtype === "success") {
        console.log(`Q: ${prompt}\nA: ${message.result}\n`);
      }
    }
  } catch (error) {
    // A single-shot query() throws after yielding an error result. Only success
    // results are logged above, so handle the failure here and continue with
    // the next prompt.
    console.error(`Call failed: ${error}`);
  }
}
```
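
The loop prints every tool call, including any `ToolSearch` call. To check only whether Claude used the converter, one option is to filter on the `mcp__converter__` name prefix. In this sketch, `ToolCall` is a hypothetical stand-in for `ToolUseBlock` with the same `name` and `input` fields, `converter_calls` is a hypothetical helper, and the sample calls are made up for illustration:

```python Python theme={null}
from dataclasses import dataclass
from typing import Any

SERVER_PREFIX = "mcp__converter__"


# Hypothetical stand-in for ToolUseBlock.
@dataclass
class ToolCall:
    name: str
    input: dict[str, Any]


# Hypothetical helper: keep only calls to tools on the converter server.
def converter_calls(calls: list[ToolCall]) -> list[ToolCall]:
    return [call for call in calls if call.name.startswith(SERVER_PREFIX)]


# Illustrative calls, not real output; the ToolSearch input is omitted.
calls = [
    ToolCall("ToolSearch", {}),
    ToolCall(
        "mcp__converter__convert_units",
        {"unit_type": "length", "from_unit": "kilometers", "to_unit": "miles", "value": 100},
    ),
]

used = converter_calls(calls)
print([call.name for call in used])  # ['mcp__converter__convert_units']
```

An empty list for a prompt suggests Claude answered without calling the converter.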

## Next steps

You can mix the patterns on this page in one server. For example, a database tool, an API gateway tool, and an image renderer can all live on the same server.

From here:

* If your server grows to dozens of tools, see [tool search](/docs/en/agent-sdk/tool-search) to learn how tool loading is deferred until Claude needs a tool.
* To connect to external MCP servers (filesystem, GitHub, Slack) instead of building your own, see [Connect MCP servers](/docs/en/agent-sdk/mcp).
* To control which tools run automatically and which require approval, see [Configure permissions](/docs/en/agent-sdk/permissions).