# Examples
Source: https://code.claude.com/docs/en/agent-sdk/examples

Find a complete, runnable Agent SDK project or a guided recipe in the Claude Cookbook that matches what you want to build.

This page points you to complete, runnable Agent SDK projects and guided Claude Cookbook recipes. The applications live in the [`claude-agent-sdk-demos`](https://github.com/anthropics/claude-agent-sdk-demos) repo, and the Python recipes live in the [Claude Cookbook](https://platform.claude.com/cookbook).

## Run a minimal agent first

If you haven't built anything with the SDK yet, start with one of these before moving on to a full application:

* [Agent SDK quickstart](/docs/en/agent-sdk/quickstart): build your first working agent in TypeScript or Python, with setup steps included. The agent finds and fixes bugs in a sample file.

* [Hello World](https://github.com/anthropics/claude-agent-sdk-demos/tree/main/hello-world): clone this minimal TypeScript project when you want to start from existing repo code.
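
To give a sense of how small a first agent can be, here is a minimal Python sketch of a bug-fixing agent like the one the quickstart describes. It is not the quickstart's own code. It assumes the `claude-agent-sdk` package is installed and your credentials are configured, and the `fix_bugs` and `run` helpers, the prompt wording, and the tool list are illustrative choices.

```python
import asyncio


async def fix_bugs(path: str) -> list[str]:
    """Hypothetical helper: ask an agent to fix bugs in `path`, collecting its text."""
    # Assumption: claude-agent-sdk is installed. Importing here lets the
    # module load even in environments where it isn't.
    from claude_agent_sdk import AssistantMessage, ClaudeAgentOptions, TextBlock, query

    options = ClaudeAgentOptions(
        allowed_tools=["Read", "Edit", "Glob"],  # illustrative tool list
        permission_mode="acceptEdits",  # apply file edits without prompting
    )

    notes: list[str] = []
    # query() streams messages while the agent works.
    async for message in query(prompt=f"Find and fix the bugs in {path}.", options=options):
        if isinstance(message, AssistantMessage):
            for block in message.content:
                # Keep text blocks and skip other content, such as tool calls.
                if isinstance(block, TextBlock):
                    print(block.text)
                    notes.append(block.text)
    return notes


def run(path: str) -> list[str]:
    """Hypothetical helper: synchronous entry point for scripts."""
    return asyncio.run(fix_bugs(path))
```

Call `run("buggy.py")` with a file of your own (the name is a placeholder). Because `acceptEdits` applies changes directly, try it on a file under version control.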

## Explore a demo application

The applications in [`claude-agent-sdk-demos`](https://github.com/anthropics/claude-agent-sdk-demos) are demos for local development, ranging from an email client to a multi-agent research system. Clone the repo and start from the demo whose structure is closest to what you're building.
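
The demos share one repo, so one way to pull down a single demo is a Git sparse checkout. This sketch assumes Git 2.25 or later is on your `PATH` and that each demo sits in its own top-level directory, as `hello-world` does. The `sparse_clone_commands` and `fetch_demo` helpers are hypothetical names.

```python
import subprocess
from pathlib import Path

REPO_URL = "https://github.com/anthropics/claude-agent-sdk-demos"


def sparse_clone_commands(demo: str, dest: str) -> list[list[str]]:
    """Hypothetical helper: build the Git commands that check out one demo."""
    return [
        # Shallow clone that defers file downloads and starts with top-level files only.
        ["git", "clone", "--depth", "1", "--filter=blob:none", "--sparse", REPO_URL, dest],
        # Assumption: the demo is a top-level directory named `demo`.
        ["git", "-C", dest, "sparse-checkout", "set", demo],
    ]


def fetch_demo(demo: str, dest: str = "claude-agent-sdk-demos") -> Path:
    """Hypothetical helper: run the commands and return the demo's directory."""
    for command in sparse_clone_commands(demo, dest):
        # check=True raises CalledProcessError if a Git command fails.
        subprocess.run(command, check=True)
    return Path(dest) / demo
```

For example, `fetch_demo("hello-world")` would check out that demo plus the repo's top-level files. A plain `git clone` of the repo works just as well if you want to browse every demo.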

## Fork a complete project

To build a shopping agent or a merchant agent with the Python SDK, start from the [Claude for commerce reference implementation](https://platform.claude.com/docs/en/about-claude/use-case-guides/commerce-agents).

## Work through a Python recipe

The Claude Cookbook's Agent SDK series is a sequence of Python notebooks that progresses from a simple research agent to sophisticated multi-agent systems. Each notebook builds on the previous one and introduces new concepts and capabilities. Start with [the one-liner research agent](https://platform.claude.com/cookbook/claude-agent-sdk-00-the-one-liner-research-agent) and work through the series in order.
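
As a rough preview of where the series starts, a simple research agent can be one `query()` call with web search allowed. This is a sketch rather than the notebook's code. It assumes `claude-agent-sdk` is installed with credentials configured, and the `research` helper and the choice of `WebSearch` as the only pre-approved tool are illustrative.

```python
from typing import Optional


async def research(question: str) -> Optional[str]:
    """Hypothetical helper: return the agent's final answer to `question`."""
    # Assumption: claude-agent-sdk is installed. Importing here lets the
    # module load even in environments where it isn't.
    from claude_agent_sdk import ClaudeAgentOptions, ResultMessage, query

    # Illustrative choice: pre-approve only the web search tool.
    options = ClaudeAgentOptions(allowed_tools=["WebSearch"])

    answer: Optional[str] = None
    async for message in query(prompt=question, options=options):
        # Ignore intermediate messages and keep the final result text.
        if isinstance(message, ResultMessage):
            answer = message.result
    return answer
```

In a Jupyter notebook, you can call it directly with `await research("your question")`. In a script, wrap the call in `asyncio.run(...)`.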

For recipes across Claude products, see the full [Claude Cookbook](https://platform.claude.com/cookbook).