# Rewind file changes with checkpointing
Source: https://code.claude.com/docs/en/agent-sdk/file-checkpointing

Track file changes during agent sessions and restore files to any previous state

File checkpointing tracks file modifications made through the [Write](/docs/en/tools-reference#write-tool-behavior), [Edit](/docs/en/tools-reference#edit-tool-behavior), and [NotebookEdit](/docs/en/tools-reference#notebookedit-tool-behavior) tools during an agent session, allowing you to rewind files to any previous state. To watch a rewind restore a file, jump to the [interactive example](#try-it-out).

> [!WARNING]
>
> `rewindFiles()` doesn't undo what `sed -i` or another Bash command did to a file, unless a tool such as Write or Edit had modified that file in the main conversation. [Subagent](/docs/en/agent-sdk/subagents) edits aren't tracked, while edits from a [skill with `context: fork`](/docs/en/skills#run-skills-in-a-subagent) running in the foreground are.

## How checkpointing works

When you enable file checkpointing, the SDK creates backups of files before modifying them through the Write, Edit, or NotebookEdit tools. Each prompt that starts a turn is a checkpoint, and its user message's UUID is the restore point.

> [!NOTE]
>
> File rewinding restores files on disk to a previous state. It does not rewind the conversation itself. The conversation history and context remain intact after calling `rewindFiles()` (TypeScript) or `rewind_files()` (Python).

When you rewind to a checkpoint, Claude Code deletes the files it created after that checkpoint and restores the files it modified to their content at that point. Claude Code skips some files, such as symlinks, hard links, files whose parent directory now resolves to another location, and files whose backup it can't read safely. [`RewindFilesResult`](/docs/en/agent-sdk/typescript#rewindfilesresult) reports how many files were skipped for these reasons in its `skippedLinks` field. This skipping behavior requires Claude Code v2.1.216 or later.
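The backup-and-restore behavior described above can be sketched as a small in-memory model. `CheckpointStore` and its methods are hypothetical and aren't part of the SDK, and only the symlink and hard-link skips are modeled.

```python
import tempfile
from pathlib import Path
from typing import Optional


def read_or_none(path: Path) -> Optional[bytes]:
    """Return the file's bytes, or None if the file doesn't exist."""
    return path.read_bytes() if path.exists() else None


class CheckpointStore:
    """Hypothetical model of checkpointing, not the SDK's implementation."""

    def __init__(self) -> None:
        # One (message UUID, {path: backup}) entry per turn, oldest first
        self._turns: list[tuple[str, dict[Path, Optional[bytes]]]] = []

    def begin_turn(self, message_uuid: str) -> None:
        # Each new prompt is a checkpoint: this model records tracked files' content here
        tracked = self._turns[-1][1] if self._turns else {}
        self._turns.append((message_uuid, {p: read_or_none(p) for p in tracked}))

    def write(self, path: Path, data: bytes) -> None:
        # Back up the file before its first tracked modification
        backups = self._turns[-1][1]
        if path not in backups:
            backups[path] = read_or_none(path)
        path.write_bytes(data)

    def rewind(self, message_uuid: str) -> int:
        """Restore files to the checkpoint and return how many were skipped."""
        start = [uuid for uuid, _ in self._turns].index(message_uuid)
        targets: dict[Path, Optional[bytes]] = {}
        for _, backups in self._turns[start:]:
            for path, data in backups.items():
                targets.setdefault(path, data)  # The earliest backup wins

        skipped = 0
        for path, data in targets.items():
            if path.is_symlink() or (path.exists() and path.stat().st_nlink > 1):
                skipped += 1  # Leave symlinks and hard links alone
            elif data is None:
                path.unlink(missing_ok=True)  # Created after the checkpoint
            else:
                path.write_bytes(data)  # Modified after the checkpoint
        return skipped


with tempfile.TemporaryDirectory() as tmp:
    existing, created = Path(tmp, "auth.py"), Path(tmp, "test_auth.py")
    existing.write_bytes(b"v1")
    store = CheckpointStore()
    store.begin_turn("uuid-1")
    store.write(existing, b"v2")
    store.write(created, b"tests")
    store.rewind("uuid-1")
    print(existing.read_bytes(), created.exists())  # b'v1' False
```

In this model, a file that never passes through `write()` has no backup, which mirrors why a file changed only by a Bash command isn't restored.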

## Implement checkpointing

To use file checkpointing, enable it in your options, capture checkpoint UUIDs from the response stream, then call `rewindFiles()` (TypeScript) or `rewind_files()` (Python) when you need to restore.

The examples in this section use the prompt "Refactor the authentication module". Run them in a project that contains an authentication module, or change the prompt to name files that exist in your project, so you can watch files change and see the rewind restore them.

This example enables checkpointing, captures the checkpoint UUID and session ID from the response stream, then resumes the session later to rewind files. The example's numbered comments match the steps that follow.

```python Python theme={null}
import asyncio
from claude_agent_sdk import (
    ClaudeSDKClient,
    ClaudeAgentOptions,
    UserMessage,
    ResultMessage,
)


async def main():
    # Step 1: Enable checkpointing
    options = ClaudeAgentOptions(
        enable_file_checkpointing=True,
        permission_mode="acceptEdits",  # Auto-accept file edits without prompting
        extra_args={
            "replay-user-messages": None
        },  # Required to receive checkpoint UUIDs in the response stream
    )

    checkpoint_id = None
    session_id = None

    # Run the query and capture checkpoint UUID and session ID
    async with ClaudeSDKClient(options) as client:
        await client.query("Refactor the authentication module")

        # Step 2: Capture checkpoint UUID from the first user message
        async for message in client.receive_response():
            if isinstance(message, UserMessage) and message.uuid and not checkpoint_id:
                checkpoint_id = message.uuid
            if isinstance(message, ResultMessage) and not session_id:
                session_id = message.session_id

    # Step 3: Later, rewind by resuming the session with an empty prompt
    if checkpoint_id and session_id:
        async with ClaudeSDKClient(
            ClaudeAgentOptions(enable_file_checkpointing=True, resume=session_id)
        ) as client:
            await client.query("")  # Empty prompt to open the connection
            async for message in client.receive_response():
                await client.rewind_files(checkpoint_id)
                break
        print(f"Rewound to checkpoint: {checkpoint_id}")


asyncio.run(main())
```

```typescript TypeScript theme={null}
import { query } from "@anthropic-ai/claude-agent-sdk";

async function main() {
  // Step 1: Enable checkpointing
  const opts = {
    enableFileCheckpointing: true,
    permissionMode: "acceptEdits" as const, // Auto-accept file edits without prompting
    extraArgs: { "replay-user-messages": null } // Required to receive checkpoint UUIDs in the response stream
  };

  const response = query({
    prompt: "Refactor the authentication module",
    options: opts
  });

  let checkpointId: string | undefined;
  let sessionId: string | undefined;

  // Step 2: Capture checkpoint UUID from the first user message
  try {
    for await (const message of response) {
      if (message.type === "user" && message.uuid && !checkpointId) {
        checkpointId = message.uuid;
      }
      if ("session_id" in message && !sessionId) {
        sessionId = message.session_id;
      }
    }
  } catch (error) {
    // A single-shot query() throws after yielding an error result. If the
    // failure was an error result, sessionId and checkpointId were already
    // captured by the loop above; connection or process failures yield no
    // result message.
    console.error(`Session ended with an error: ${error}`);
  }

  // Step 3: Later, rewind by resuming the session with an empty prompt
  if (checkpointId && sessionId) {
    const rewindQuery = query({
      prompt: "", // Empty prompt to open the connection
      options: { ...opts, resume: sessionId }
    });

    for await (const msg of rewindQuery) {
      await rewindQuery.rewindFiles(checkpointId);
      break;
    }
    console.log(`Rewound to checkpoint: ${checkpointId}`);
  }
}

main();
```

**1. Enable checkpointing**

Configure your SDK options to enable checkpointing and receive checkpoint UUIDs:

| Option | Python | TypeScript | Description |
| - | - | - | - |
| Enable checkpointing | `enable_file_checkpointing=True` | `enableFileCheckpointing: true` | Tracks file changes for rewinding |
| Receive checkpoint UUIDs | `extra_args={"replay-user-messages": None}` | `extraArgs: { 'replay-user-messages': null }` | Required to get user message UUIDs in the stream |

The lead example under [Implement checkpointing](#implement-checkpointing) also sets the permission mode to `acceptEdits`, which approves the agent's file edits without a prompt. For more information, see [Permission modes](/docs/en/agent-sdk/permissions#permission-modes).
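Both the original session and a resumed one need checkpointing enabled, so it can help to build their options in one place. This is a minimal sketch: the `checkpoint_options` helper is hypothetical, while the option names and values come from this page's Python examples.

```python
from typing import Any, Optional


def checkpoint_options(resume: Optional[str] = None) -> dict[str, Any]:
    """Hypothetical helper: keyword arguments for ClaudeAgentOptions."""
    options: dict[str, Any] = {
        "enable_file_checkpointing": True,  # Track file changes for rewinding
        "permission_mode": "acceptEdits",  # Approve file edits without a prompt
        "extra_args": {"replay-user-messages": None},  # Receive checkpoint UUIDs
    }
    if resume is not None:
        options["resume"] = resume  # Session ID to resume
    return options


first_run = checkpoint_options()
resumed_run = checkpoint_options(resume="example-session-id")  # Placeholder ID
```

With the SDK installed, pass the result as `ClaudeAgentOptions(**checkpoint_options())` for the first session and `ClaudeAgentOptions(**checkpoint_options(resume=session_id))` for the resumed one.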

**2. Capture checkpoint UUID and session ID**

With the `replay-user-messages` option set, each [replayed prompt](/docs/en/agent-sdk/typescript#sdkusermessagereplay) that your app sends to start a turn has a UUID that serves as a checkpoint. User messages that carry tool results have a UUID too, but it isn't a checkpoint.

For most use cases, capture the first user message UUID (`message.uuid`); rewinding to it restores the tracked files to their original state. To store multiple checkpoints and rewind to intermediate states, see [Multiple restore points](#multiple-restore-points).
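One way to separate checkpoints from other user messages is the filter that the Python patterns on this page use. In this sketch, `FakeUserMessage` is a hypothetical stand-in that carries only the three fields those patterns read, `is_checkpoint` is a hypothetical helper, and the UUIDs are placeholders.

```python
from dataclasses import dataclass
from typing import Optional


@dataclass
class FakeUserMessage:
    """Hypothetical stand-in for the SDK's UserMessage."""

    uuid: Optional[str] = None
    tool_use_result: Optional[dict] = None
    parent_tool_use_id: Optional[str] = None


def is_checkpoint(message: FakeUserMessage) -> bool:
    """Hypothetical helper: True only for a prompt that starts a turn."""
    return (
        bool(message.uuid)
        and message.tool_use_result is None  # Tool results aren't checkpoints
        and message.parent_tool_use_id is None  # Neither are nested messages
    )


stream = [
    FakeUserMessage(uuid="prompt-1"),
    FakeUserMessage(uuid="result-1", tool_use_result={"ok": True}),
    FakeUserMessage(uuid="nested-1", parent_tool_use_id="tool-1"),
    FakeUserMessage(uuid="prompt-2"),
]
checkpoints = [m.uuid for m in stream if is_checkpoint(m)]
print(checkpoints)  # ['prompt-1', 'prompt-2']
```

Here `checkpoints[0]` is the first user message UUID, the one that restores tracked files to their original state.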

Capturing the session ID (`message.session_id`) is optional; you only need it if you want to rewind later, after the stream completes. If you're calling `rewindFiles()` immediately while still processing messages (as the example in [Checkpoint before risky operations](#checkpoint-before-risky-operations) does), you can skip capturing the session ID.
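If the rewind might happen in a different process, you can save both IDs together, since a checkpoint is tied to the session that created it. This is a minimal sketch: `RewindTarget`, the two helper functions, and the JSON file name are assumptions for illustration, not SDK features.

```python
import json
import tempfile
from dataclasses import asdict, dataclass
from pathlib import Path


@dataclass
class RewindTarget:
    """Hypothetical record pairing a checkpoint with its session."""

    session_id: str
    checkpoint_id: str


def save_target(path: Path, target: RewindTarget) -> None:
    # Write both IDs as one JSON object
    path.write_text(json.dumps(asdict(target)), encoding="utf-8")


def load_target(path: Path) -> RewindTarget:
    # Rebuild the record from the saved JSON object
    return RewindTarget(**json.loads(path.read_text(encoding="utf-8")))


with tempfile.TemporaryDirectory() as tmp:
    state_file = Path(tmp, "rewind_target.json")  # Assumed file name
    save_target(state_file, RewindTarget("example-session", "example-checkpoint"))
    loaded = load_target(state_file)
```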

**3. Rewind files**

To rewind after the stream completes, resume the session with an empty prompt and call `rewind_files()` (Python) or `rewindFiles()` (TypeScript) with your checkpoint UUID. Enable checkpointing on the resumed session's options too, and call rewind from inside the response loop. You can also rewind during the stream. See [Checkpoint before risky operations](#checkpoint-before-risky-operations) for that pattern.
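The resume-and-rewind sequence can be wrapped in a helper that also reports whether the rewind call ran. This sketch assumes the client methods shown on this page (`query`, `receive_response`, `rewind_files`); `resume_and_rewind`, `make_client`, and `FakeClient` are hypothetical, and the fake client exists only so the example runs without the SDK.

```python
import asyncio


async def resume_and_rewind(make_client, session_id: str, checkpoint_id: str) -> bool:
    """Hypothetical helper: return True if rewind_files() was called."""
    async with make_client(session_id) as client:
        await client.query("")  # Empty prompt to open the connection
        async for _ in client.receive_response():
            # Rewind once, from inside the response loop
            await client.rewind_files(checkpoint_id)
            return True
    return False  # The resumed session yielded no messages


class FakeClient:
    """Hypothetical stand-in for ClaudeSDKClient that records calls."""

    def __init__(self, messages):
        self.messages = messages
        self.calls = []

    async def __aenter__(self):
        return self

    async def __aexit__(self, *exc_info):
        return False

    async def query(self, prompt):
        self.calls.append(("query", prompt))

    async def receive_response(self):
        for message in self.messages:
            yield message

    async def rewind_files(self, checkpoint_id):
        self.calls.append(("rewind", checkpoint_id))


fake = FakeClient(["first message", "second message"])
rewound = asyncio.run(resume_and_rewind(lambda _: fake, "session-1", "uuid-1"))
print(rewound, fake.calls)  # True [('query', ''), ('rewind', 'uuid-1')]
```

With the SDK, `make_client` could be `lambda sid: ClaudeSDKClient(ClaudeAgentOptions(enable_file_checkpointing=True, resume=sid))`. Checking the return value avoids reporting success when the loop body never ran.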

If you capture the session ID and checkpoint ID, you can also rewind from the CLI. This command requires the `claude` executable, which comes from [installing Claude Code](/docs/en/setup). The SDK enables checkpointing for you, but when you run `claude -p` directly you must set the `CLAUDE_CODE_ENABLE_SDK_FILE_CHECKPOINTING` environment variable:

```bash theme={null}
CLAUDE_CODE_ENABLE_SDK_FILE_CHECKPOINTING=true claude -p --resume <session-id> --rewind-files <checkpoint-uuid>
```

The `--rewind-files` flag doesn't appear in `claude --help` output, but the CLI accepts it as shown. When the rewind succeeds, the command prints `Files rewound to state at message <checkpoint-uuid>` and exits without sending a prompt.
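To run the same CLI rewind from a script, set the environment variable on the child process and look for the success message. This is a minimal sketch: the flags, variable, and message text come from this section, the function names are hypothetical, and it assumes `claude` is on your `PATH`. It checks both output streams because this page doesn't say which one the message uses.

```python
import os
import subprocess


def build_rewind_command(session_id: str, checkpoint_id: str):
    """Hypothetical helper: argv and environment for a CLI rewind."""
    argv = ["claude", "-p", "--resume", session_id, "--rewind-files", checkpoint_id]
    env = {**os.environ, "CLAUDE_CODE_ENABLE_SDK_FILE_CHECKPOINTING": "true"}
    return argv, env


def rewind_succeeded(output: str, checkpoint_id: str) -> bool:
    # Match the success message the CLI prints after a rewind
    return f"Files rewound to state at message {checkpoint_id}" in output


def rewind_from_cli(session_id: str, checkpoint_id: str) -> bool:
    # Assumption: the claude executable is installed and on PATH
    argv, env = build_rewind_command(session_id, checkpoint_id)
    result = subprocess.run(argv, env=env, capture_output=True, text=True)
    return rewind_succeeded(result.stdout + result.stderr, checkpoint_id)
```

Passing the arguments as a list rather than a shell string means the IDs don't need quoting.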

## Common patterns

These patterns show different ways to capture and use checkpoint UUIDs depending on your use case.

### Checkpoint before risky operations

This pattern keeps only the most recent checkpoint UUID, updating it at each prompt that starts a turn. If something goes wrong during processing, you can immediately rewind the files to their state at the start of the current turn and break out of the loop.

Before running this example, replace `your_revert_condition` (Python) or `yourRevertCondition` (TypeScript) with your own check, such as error detection or a validation failure; the placeholder is not defined in the example.

```python Python theme={null}
import asyncio
from claude_agent_sdk import ClaudeSDKClient, ClaudeAgentOptions, UserMessage


async def main():
    options = ClaudeAgentOptions(
        enable_file_checkpointing=True,
        permission_mode="acceptEdits",
        extra_args={"replay-user-messages": None},
    )

    safe_checkpoint = None

    async with ClaudeSDKClient(options) as client:
        await client.query("Refactor the authentication module")

        async for message in client.receive_response():
            # Update the checkpoint at each prompt you send; tool results aren't checkpoints
            # Overwriting the previous value keeps only the latest checkpoint
            if (
                isinstance(message, UserMessage)
                and message.uuid
                and message.tool_use_result is None
                and message.parent_tool_use_id is None
            ):
                safe_checkpoint = message.uuid

            # Decide when to revert based on your own logic
            # For example: error detection, validation failure, or user input
            if your_revert_condition and safe_checkpoint:
                await client.rewind_files(safe_checkpoint)
                # The files are restored, so exit the loop
                break


asyncio.run(main())
```

```typescript TypeScript theme={null}
import { query } from "@anthropic-ai/claude-agent-sdk";

async function main() {
  const response = query({
    prompt: "Refactor the authentication module",
    options: {
      enableFileCheckpointing: true,
      permissionMode: "acceptEdits" as const,
      extraArgs: { "replay-user-messages": null }
    }
  });

  let safeCheckpoint: string | undefined;

  for await (const message of response) {
    // Update the checkpoint at each prompt you send; tool results aren't checkpoints
    // Overwriting the previous value keeps only the latest checkpoint
    if (message.type === "user" && "isReplay" in message && message.isReplay && message.uuid) {
      safeCheckpoint = message.uuid;
    }

    // Decide when to revert based on your own logic
    // For example: error detection, validation failure, or user input
    if (yourRevertCondition && safeCheckpoint) {
      await response.rewindFiles(safeCheckpoint);
      // The files are restored, so exit the loop
      break;
    }
  }
}

main();
```
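One possible revert condition is a validation check that flags Python files the agent left with invalid syntax. This is a minimal sketch: `broken_files` is a hypothetical helper, and it assumes the module being refactored is Python source in a directory you choose.

```python
import ast
import tempfile
from pathlib import Path


def broken_files(root: Path) -> list[Path]:
    """Hypothetical check: return the .py files under root that don't parse."""
    broken = []
    for path in sorted(root.rglob("*.py")):
        try:
            ast.parse(path.read_bytes(), filename=str(path))
        except (SyntaxError, ValueError):  # Some versions raise ValueError for null bytes
            broken.append(path)
    return broken


with tempfile.TemporaryDirectory() as tmp:
    Path(tmp, "good.py").write_text("def login():\n    return True\n")
    Path(tmp, "bad.py").write_text("def logout(:\n")
    names = [path.name for path in broken_files(Path(tmp))]
    print(names)  # ['bad.py']
```

In the Python example, `broken_files(Path("auth"))` could replace `your_revert_condition`, where `auth` is an assumed directory name. A multi-step refactor can leave a file temporarily invalid between edits, so you may prefer to run the check only when the `ResultMessage` arrives.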

### Multiple restore points

If Claude makes changes across several prompts, you might want to rewind to a specific point rather than all the way back. For example, if your first prompt refactors a file and your second adds tests, rewind to your second prompt's checkpoint to keep the refactor and undo the tests.

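This pattern stores each checkpoint UUID in a list along with a description and timestamp. After the session completes, you can rewind to any stored checkpoint. The example sends a single prompt, so it records one checkpoint; each additional prompt that starts a turn in the same session adds another: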

```python Python theme={null}
import asyncio
from dataclasses import dataclass
from datetime import datetime
from claude_agent_sdk import (
    ClaudeSDKClient,
    ClaudeAgentOptions,
    UserMessage,
    ResultMessage,
)


# Store checkpoint metadata for better tracking
@dataclass
class Checkpoint:
    id: str
    description: str
    timestamp: datetime


async def main():
    options = ClaudeAgentOptions(
        enable_file_checkpointing=True,
        permission_mode="acceptEdits",
        extra_args={"replay-user-messages": None},
    )

    checkpoints = []
    session_id = None

    async with ClaudeSDKClient(options) as client:
        await client.query("Refactor the authentication module")

        async for message in client.receive_response():
            if (
                isinstance(message, UserMessage)
                and message.uuid
                and message.tool_use_result is None
                and message.parent_tool_use_id is None
            ):
                checkpoints.append(
                    Checkpoint(
                        id=message.uuid,
                        description=f"After turn {len(checkpoints) + 1}",
                        timestamp=datetime.now(),
                    )
                )
            if isinstance(message, ResultMessage) and not session_id:
                session_id = message.session_id

    # Later: rewind to any checkpoint by resuming the session
    if checkpoints and session_id:
        target = checkpoints[0]  # Pick any checkpoint
        async with ClaudeSDKClient(
            ClaudeAgentOptions(enable_file_checkpointing=True, resume=session_id)
        ) as client:
            await client.query("")  # Empty prompt to open the connection
            async for message in client.receive_response():
                await client.rewind_files(target.id)
                break
        print(f"Rewound to: {target.description}")


asyncio.run(main())
```

```typescript TypeScript theme={null}
import { query } from "@anthropic-ai/claude-agent-sdk";

// Store checkpoint metadata for better tracking
interface Checkpoint {
  id: string;
  description: string;
  timestamp: Date;
}

async function main() {
  const opts = {
    enableFileCheckpointing: true,
    permissionMode: "acceptEdits" as const,
    extraArgs: { "replay-user-messages": null }
  };

  const response = query({
    prompt: "Refactor the authentication module",
    options: opts
  });

  const checkpoints: Checkpoint[] = [];
  let sessionId: string | undefined;

  try {
    for await (const message of response) {
      if (message.type === "user" && "isReplay" in message && message.isReplay && message.uuid) {
        checkpoints.push({
          id: message.uuid,
          description: `After turn ${checkpoints.length + 1}`,
          timestamp: new Date()
        });
      }
      if ("session_id" in message && !sessionId) {
        sessionId = message.session_id;
      }
    }
  } catch (error) {
    // A single-shot query() throws after yielding an error result. If the
    // failure was an error result, sessionId and the checkpoints array were
    // already populated by the loop above; connection or process failures
    // yield no result message.
    console.error(`Session ended with an error: ${error}`);
  }

  // Later: rewind to any checkpoint by resuming the session
  if (checkpoints.length > 0 && sessionId) {
    const target = checkpoints[0]; // Pick any checkpoint
    const rewindQuery = query({
      prompt: "", // Empty prompt to open the connection
      options: { ...opts, resume: sessionId }
    });

    for await (const msg of rewindQuery) {
      await rewindQuery.rewindFiles(target.id);
      break;
    }
    console.log(`Rewound to: ${target.description}`);
  }
}

main();
```
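To collect several restore points, send several prompts on the same client and record one checkpoint per prompt. In this sketch, `run_prompts` is a hypothetical helper, and `UserMessage` and `FakeClient` are local stand-ins so the code runs without the SDK. It assumes repeated `query()` calls on one client continue the same session.

```python
import asyncio
from dataclasses import dataclass
from typing import Optional


@dataclass
class UserMessage:
    """Local stand-in; import the real class from claude_agent_sdk instead."""

    uuid: Optional[str] = None
    tool_use_result: Optional[dict] = None
    parent_tool_use_id: Optional[str] = None


class FakeClient:
    """Hypothetical stand-in for a connected ClaudeSDKClient."""

    def __init__(self):
        self.turn = 0

    async def query(self, prompt):
        self.turn += 1

    async def receive_response(self):
        yield UserMessage(uuid=f"prompt-{self.turn}")  # Replayed prompt
        yield UserMessage(uuid=f"result-{self.turn}", tool_use_result={})


async def run_prompts(client, prompts):
    """Hypothetical helper: return (prompt, checkpoint UUID) pairs in order."""
    checkpoints = []
    for prompt in prompts:
        await client.query(prompt)
        async for message in client.receive_response():
            if (
                isinstance(message, UserMessage)
                and message.uuid
                and message.tool_use_result is None
                and message.parent_tool_use_id is None
            ):
                checkpoints.append((prompt, message.uuid))
    return checkpoints


prompts = ["Refactor the authentication module", "Add tests for it"]
checkpoints = asyncio.run(run_prompts(FakeClient(), prompts))
print([uuid for _, uuid in checkpoints])  # ['prompt-1', 'prompt-2']
```

Rewinding to the second UUID keeps the refactor and undoes the tests; rewinding to the first undoes both.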

## Try it out

In this example, you create a small utility file, have the agent add documentation comments to it, inspect the changes, and then choose whether to rewind.

Before you begin, make sure you have the [Claude Agent SDK installed](/docs/en/agent-sdk/quickstart).

**1. Create a test file**

Create a new file called `utils.py` (Python) or `utils.ts` (TypeScript) and paste the following code:

```python utils.py theme={null}
def add(a, b):
    return a + b


def subtract(a, b):
    return a - b


def multiply(a, b):
    return a * b


def divide(a, b):
    if b == 0:
        raise ValueError("Cannot divide by zero")
    return a / b
```

```typescript utils.ts theme={null}
export function add(a: number, b: number): number {
  return a + b;
}

export function subtract(a: number, b: number): number {
  return a - b;
}

export function multiply(a: number, b: number): number {
  return a * b;
}

export function divide(a: number, b: number): number {
  if (b === 0) {
    throw new Error("Cannot divide by zero");
  }
  return a / b;
}
```

**2. Create the interactive script**

Create a new file called `try_checkpointing.py` (Python) or `try_checkpointing.ts` (TypeScript) in the same directory as your utility file, and paste the following code.

This script asks Claude to add doc comments to your utility file, then gives you the option to rewind and restore the original.

```python try_checkpointing.py theme={null}
import asyncio
from claude_agent_sdk import (
    ClaudeSDKClient,
    ClaudeAgentOptions,
    UserMessage,
    ResultMessage,
)


async def main():
    # Configure the SDK with checkpointing enabled
    # - enable_file_checkpointing: Track file changes for rewinding
    # - permission_mode: Auto-accept file edits without prompting
    # - extra_args: Required to receive user message UUIDs in the stream
    options = ClaudeAgentOptions(
        enable_file_checkpointing=True,
        permission_mode="acceptEdits",
        extra_args={"replay-user-messages": None},
    )

    checkpoint_id = None  # Store the user message UUID for rewinding
    session_id = None  # Store the session ID for resuming

    print("Running agent to add doc comments to utils.py...\n")

    # Run the agent and capture checkpoint data from the response stream
    async with ClaudeSDKClient(options) as client:
        await client.query("Add doc comments to utils.py")

        async for message in client.receive_response():
            # Capture the first user message UUID - this is our restore point
            if isinstance(message, UserMessage) and message.uuid and not checkpoint_id:
                checkpoint_id = message.uuid
            # Capture the session ID so we can resume later
            if isinstance(message, ResultMessage):
                session_id = message.session_id

    print("Done! Open utils.py to see the added doc comments.\n")

    # Ask the user if they want to rewind the changes
    if checkpoint_id and session_id:
        response = input("Rewind to remove the doc comments? (y/n): ")

        if response.lower() == "y":
            # Resume the session with an empty prompt, then rewind
            async with ClaudeSDKClient(
                ClaudeAgentOptions(enable_file_checkpointing=True, resume=session_id)
            ) as client:
                await client.query("")  # Empty prompt opens the connection
                async for message in client.receive_response():
                    await client.rewind_files(checkpoint_id)  # Restore files
                    break

            print(
                "\n✓ File restored! Open utils.py to verify the doc comments are gone."
            )
        else:
            print("\nKept the modified file.")


asyncio.run(main())
```

```typescript try_checkpointing.ts theme={null}
import { query } from "@anthropic-ai/claude-agent-sdk";
import * as readline from "readline";

async function main() {
  // Configure the SDK with checkpointing enabled
  // - enableFileCheckpointing: Track file changes for rewinding
  // - permissionMode: Auto-accept file edits without prompting
  // - extraArgs: Required to receive user message UUIDs in the stream
  const opts = {
    enableFileCheckpointing: true,
    permissionMode: "acceptEdits" as const,
    extraArgs: { "replay-user-messages": null }
  };

  let sessionId: string | undefined; // Store the session ID for resuming
  let checkpointId: string | undefined; // Store the user message UUID for rewinding

  console.log("Running agent to add doc comments to utils.ts...\n");

  // Run the agent and capture checkpoint data from the response stream
  const response = query({
    prompt: "Add doc comments to utils.ts",
    options: opts
  });

  try {
    for await (const message of response) {
      // Capture the first user message UUID - this is our restore point
      if (message.type === "user" && message.uuid && !checkpointId) {
        checkpointId = message.uuid;
      }
      // Capture the session ID so we can resume later
      if ("session_id" in message) {
        sessionId = message.session_id;
      }
    }
  } catch (error) {
    // A single-shot query() throws after yielding an error result. If the
    // failure was an error result, checkpointId and sessionId were already
    // captured by the loop above; connection or process failures yield no
    // result message.
    console.error(`Session ended with an error: ${error}`);
  }

  console.log("Done! Open utils.ts to see the added doc comments.\n");

  // Ask the user if they want to rewind the changes
  if (checkpointId && sessionId) {
    const rl = readline.createInterface({
      input: process.stdin,
      output: process.stdout
    });

    const answer = await new Promise<string>((resolve) => {
      rl.question("Rewind to remove the doc comments? (y/n): ", resolve);
    });
    rl.close();

    if (answer.toLowerCase() === "y") {
      // Resume the session with an empty prompt, then rewind
      const rewindQuery = query({
        prompt: "", // Empty prompt opens the connection
        options: { ...opts, resume: sessionId }
      });

      for await (const msg of rewindQuery) {
        await rewindQuery.rewindFiles(checkpointId); // Restore files
        break;
      }

      console.log("\n✓ File restored! Open utils.ts to verify the doc comments are gone.");
    } else {
      console.log("\nKept the modified file.");
    }
  }
}

main();
```

**3. Run the example**

Run the script from the same directory as your utility file.

> [!TIP]
>
> Open your utility file (`utils.py` or `utils.ts`) in your IDE or editor before running the script. You'll see the file update in real-time as the agent adds doc comments, then revert back to the original when you choose to rewind.

> [tab] Python
>
> ```bash theme={null}
> python try_checkpointing.py
> ```

> [tab] TypeScript
>
> ```bash theme={null}
> npx tsx try_checkpointing.ts
> ```

You'll see the agent add doc comments, then a prompt asking if you want to rewind. If you choose yes, the file is restored to its original state.
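To confirm the result without opening an editor, you can read the file before the agent runs and diff it later. This is a minimal sketch using the standard library's `difflib`; `file_diff` is a hypothetical helper, and the sample docstring is made up for illustration.

```python
import difflib


def file_diff(before: str, after: str, name: str) -> str:
    """Hypothetical helper: unified diff, or an empty string if unchanged."""
    lines = difflib.unified_diff(
        before.splitlines(keepends=True),
        after.splitlines(keepends=True),
        fromfile=f"{name} (before)",
        tofile=f"{name} (after)",
    )
    return "".join(lines)


original = "def add(a, b):\n    return a + b\n"
# Made-up stand-in for the agent's edit
edited = 'def add(a, b):\n    """Return a + b."""\n    return a + b\n'

print(file_diff(original, edited, "utils.py"))  # Shows the added docstring line
print(file_diff(original, original, "utils.py") == "")  # True
```

After a successful rewind, diffing the saved contents against the file on disk should produce an empty string.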

## Limitations

File checkpointing has the following limitations:

| Limitation | Description |
| - | - |
| Bash command changes | Rewinding doesn't undo changes a Bash command made, except in files the main conversation had already edited with a tool such as Write or Edit |
| Subagent edits | Edits a [subagent](/docs/en/agent-sdk/subagents) applies aren't tracked, except edits from a skill with `context: fork` running in the foreground. A rewind reverts untracked subagent edits only in files the main conversation had already edited; use git to revert the rest |
| Same session | Checkpoints are tied to the session that created them |
| File content only | Creating, moving, or deleting directories is not undone by rewinding |
| Local files | Remote or network files are not tracked |
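Because Bash and subagent changes can survive a rewind, git can show what is left afterward. This is a minimal sketch that assumes the project is a git repository with a clean working tree before the session started; both function names are hypothetical.

```python
import subprocess


def parse_status(output: str) -> tuple[list[str], list[str]]:
    """Hypothetical helper: split NUL-separated porcelain output by status."""
    changed, untracked = [], []
    for entry in output.split("\0"):
        if not entry:
            continue  # The output ends with a trailing NUL
        code, path = entry[:2], entry[3:]  # Each entry is "XY <path>"
        (untracked if code == "??" else changed).append(path)
    return changed, untracked


def leftover_changes(repo: str) -> tuple[list[str], list[str]]:
    # Assumption: the working tree was clean before the agent session
    result = subprocess.run(
        ["git", "status", "--porcelain", "-z", "--no-renames"],
        cwd=repo,
        check=True,
        capture_output=True,
        text=True,
    )
    return parse_status(result.stdout)


# Sample output with placeholder paths
print(parse_status(" M src/auth.py\0?? notes.txt\0"))  # (['src/auth.py'], ['notes.txt'])
```

The sketch only reports paths. Review them before discarding anything with a command such as `git restore`.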

## Troubleshooting

### Checkpointing options not recognized

If `enableFileCheckpointing` or `rewindFiles()` (TypeScript), or `enable_file_checkpointing` or `rewind_files()` (Python), isn't available, you may be on an older SDK version.

**Solution**: Update to the latest SDK version:

* **Python**: `pip install --upgrade claude-agent-sdk`
* **TypeScript**: `npm install @anthropic-ai/claude-agent-sdk@latest`
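To check support at startup, you can inspect the installed classes for the names this page uses. This is a minimal sketch: `missing_checkpoint_features` is hypothetical, the two stub classes stand in for an older SDK, and it assumes the option appears as a named constructor parameter.

```python
import inspect
from dataclasses import dataclass


def missing_checkpoint_features(client_cls, options_cls) -> list[str]:
    """Hypothetical helper: list checkpointing features the classes lack."""
    missing = []
    if not hasattr(client_cls, "rewind_files"):
        missing.append("rewind_files")
    # Assumption: the option is a named parameter of the constructor
    if "enable_file_checkpointing" not in inspect.signature(options_cls).parameters:
        missing.append("enable_file_checkpointing")
    return missing


class OldClient:
    """Stub for an SDK client without rewind support."""


@dataclass
class OldOptions:
    """Stub for SDK options without the checkpointing flag."""

    permission_mode: str = "acceptEdits"


print(missing_checkpoint_features(OldClient, OldOptions))
# ['rewind_files', 'enable_file_checkpointing']
```

With the SDK installed, call it as `missing_checkpoint_features(ClaudeSDKClient, ClaudeAgentOptions)`; a non-empty list suggests an upgrade is needed.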

### User messages don't have UUIDs

If `message.uuid` is `undefined` (TypeScript), `None` (Python), or missing, you're not receiving checkpoint UUIDs.

**Cause**: The `replay-user-messages` option isn't set.

**Solution**: Add `extra_args={"replay-user-messages": None}` (Python) or `extraArgs: { 'replay-user-messages': null }` (TypeScript) to your options.

### "No file checkpoint found for this message" error

This error occurs when the checkpoint data doesn't exist for the specified user message UUID.

**Common causes**:

* File checkpointing was not enabled on the original session (`enable_file_checkpointing` or `enableFileCheckpointing` was not set to `true`)
* The original session hadn't completed when you tried to resume it and rewind
* The UUID came from a user message that carries a tool result, which isn't a checkpoint

**Solution**: Ensure `enable_file_checkpointing=True` (Python) or `enableFileCheckpointing: true` (TypeScript) was set on the original session, then follow the pattern in the examples: capture the first user message UUID, let the session complete, resume it with an empty prompt, and call `rewind_files()` (Python) or `rewindFiles()` (TypeScript) once.

### "File rewinding is not enabled" error

This error occurs when you attempt a non-interactive rewind without checkpointing enabled: running bare `claude -p` with `--rewind-files`, or running an SDK session, including a resumed one, whose options don't enable checkpointing. The SDK sets the `CLAUDE_CODE_ENABLE_SDK_FILE_CHECKPOINTING` environment variable internally only when `enable_file_checkpointing` (Python) or `enableFileCheckpointing` (TypeScript) is enabled on the session performing the rewind; the bare CLI never sets it.

**Solution**: For the bare CLI, set the environment variable when running the command:

```bash theme={null}
CLAUDE_CODE_ENABLE_SDK_FILE_CHECKPOINTING=true claude -p --resume <session-id> --rewind-files <checkpoint-uuid>
```

For the SDK, set `enable_file_checkpointing=True` (Python) or `enableFileCheckpointing: true` (TypeScript) on the resumed session, as the examples on this page do.

### "ProcessTransport is not ready for writing" error

This error occurs when you call `rewindFiles()` or `rewind_files()` after you've finished iterating through the response. The connection to the CLI process closes when the loop completes.

**Solution**: Resume the session with an empty prompt, then call rewind on the new query. The lead example under [Implement checkpointing](#implement-checkpointing) shows the resume-and-rewind call in both languages, at the comment marked Step 3.
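The three rewind errors above can be mapped to their fixes when you catch a failed call. This is a minimal sketch: `rewind_hint` is hypothetical, and it assumes the error text from the headings appears in the exception's message. This page doesn't name the exception types, so the demo uses `RuntimeError` as a placeholder.

```python
from typing import Optional

# Error text from this section, paired with a short form of each solution
HINTS = {
    "No file checkpoint found for this message": (
        "Enable checkpointing on the original session and use a prompt's UUID"
    ),
    "File rewinding is not enabled": (
        "Enable checkpointing on the session that performs the rewind"
    ),
    "ProcessTransport is not ready for writing": (
        "Resume with an empty prompt and rewind inside the response loop"
    ),
}


def rewind_hint(error: BaseException) -> Optional[str]:
    """Hypothetical helper: return a fix for a known error, or None."""
    text = str(error)  # Assumption: the message contains the heading text
    return next((hint for key, hint in HINTS.items() if key in text), None)


hint = rewind_hint(RuntimeError("File rewinding is not enabled"))  # Placeholder type
print(hint)  # Enable checkpointing on the session that performs the rewind
```

When `rewind_hint` returns `None`, re-raise the exception so unrelated failures aren't hidden.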

## Next steps

* **[Sessions](/docs/en/agent-sdk/sessions)**: learn how to resume sessions, which is required for rewinding after the stream completes. Covers session IDs, resuming conversations, and session forking.
* **[Permissions](/docs/en/agent-sdk/permissions)**: configure which tools Claude can use and how file modifications are approved. Useful if you want more control over when edits happen.
* **[TypeScript SDK reference](/docs/en/agent-sdk/typescript)**: complete API reference including all options for `query()` and the `rewindFiles()` method.
* **[Python SDK reference](/docs/en/agent-sdk/python)**: complete API reference including all options for `ClaudeAgentOptions` and the `rewind_files()` method.