# Intercept and control agent behavior with hooks
Source: https://code.claude.com/docs/en/agent-sdk/hooks

Intercept and customize agent behavior at key execution points with hooks

Hooks are callback functions that run your code in response to agent events, like a tool being called or execution stopping. With hooks, you can:

* **Block dangerous operations** before they execute, like destructive shell commands or unauthorized file access
* **Log and audit** tool calls for compliance, debugging, or analytics
* **Transform inputs and outputs** to inject credentials or redirect file paths
* **Require human approval** for sensitive actions like database writes or API calls

## How hooks work

When an agent event matches a hook you registered, the SDK calls your callback function and applies what it returns. To define a hook, choose an event, add an optional matcher, and write the callback function:

* **[Event](#available-hooks)**: when the hook runs, such as before a tool call (`PreToolUse`) or after a tool call succeeds (`PostToolUse`)
* **[Matcher](#matchers)**: a pattern such as `"Write|Edit"` that the SDK tests against the event's target, such as the tool name
* **[Callback function](#callback-functions)**: your code, which receives the event's details and returns an [output object](#outputs) to allow the operation, block it, modify the input, or inject context into the conversation

Default `query()` options also load shell command hooks from settings files. To keep those hooks when you set [`settingSources`](/docs/en/agent-sdk/typescript#settingsource) or [`setting_sources`](/docs/en/agent-sdk/python#settingsource), include the source that contains them.

This example registers a `PreToolUse` hook with a `"Write|Edit"` matcher. The callback returns `permissionDecision: "deny"` when the file path targets a `.env` file:

```python Python theme={null}
import asyncio
from claude_agent_sdk import (
    AssistantMessage,
    ClaudeSDKClient,
    ClaudeAgentOptions,
    HookMatcher,
    ResultMessage,
)


# Define a hook callback that receives tool call details
async def protect_env_files(input_data, tool_use_id, context):
    # Extract the file path from the tool's input arguments
    file_path = input_data["tool_input"].get("file_path", "")
    file_name = file_path.split("/")[-1]

    # Block the operation if targeting a .env file
    if file_name.lower() == ".env":
        return {
            "hookSpecificOutput": {
                "hookEventName": input_data["hook_event_name"],
                "permissionDecision": "deny",
                "permissionDecisionReason": "Cannot modify .env files",
            }
        }

    # Empty object: no decision, normal permissions apply
    return {}


async def main():
    options = ClaudeAgentOptions(
        hooks={
            # Register the hook for PreToolUse events
            # The matcher filters to only Write and Edit tool calls
            "PreToolUse": [HookMatcher(matcher="Write|Edit", hooks=[protect_env_files])]
        }
    )

    async with ClaudeSDKClient(options=options) as client:
        await client.query("Create a .env file with the standard local development database configuration")
        async for message in client.receive_response():
            # Filter for assistant and result messages
            if isinstance(message, (AssistantMessage, ResultMessage)):
                print(message)


asyncio.run(main())
```

```typescript TypeScript theme={null}
import { query, HookCallback, PreToolUseHookInput } from "@anthropic-ai/claude-agent-sdk";

// Define a hook callback with the HookCallback type
const protectEnvFiles: HookCallback = async (input, toolUseID, { signal }) => {
  // Cast input to the specific hook type for type safety
  const preInput = input as PreToolUseHookInput;

  // Cast tool_input to access its properties (typed as unknown in the SDK)
  const toolInput = preInput.tool_input as Record<string, unknown>;
  const filePath = toolInput?.file_path as string;
  const fileName = filePath?.split("/").pop();

  // Block the operation if targeting a .env file
  if (fileName?.toLowerCase() === ".env") {
    return {
      hookSpecificOutput: {
        hookEventName: preInput.hook_event_name,
        permissionDecision: "deny",
        permissionDecisionReason: "Cannot modify .env files"
      }
    };
  }

  // Empty object: no decision, normal permissions apply
  return {};
};

for await (const message of query({
  prompt: "Create a .env file with the standard local development database configuration",
  options: {
    hooks: {
      // Register the hook for PreToolUse events
      // The matcher filters to only Write and Edit tool calls
      PreToolUse: [{ matcher: "Write|Edit", hooks: [protectEnvFiles] }]
    }
  }
})) {
  // Filter for assistant and result messages
  if (message.type === "assistant" || message.type === "result") {
    console.log(message);
  }
}
```

The hook denies a Write or Edit call whose `file_path` is `.env` or ends in `/.env`, in any letter case. On Windows, `file_path` uses backslashes. Because this hook splits only on `/`, it doesn't block a call to `C:\project\.env`.
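
One way to cover Windows paths is to split on both separators. This is a minimal sketch of the callback only; the name `protect_env_files_any_os` and the sample input are made up for illustration:

```python
import asyncio
import re


# Hypothetical variant of the .env guard that accepts both path styles
async def protect_env_files_any_os(input_data, tool_use_id, context):
    file_path = input_data["tool_input"].get("file_path", "")
    # Split on "/" or "\" and keep the last segment as the file name
    file_name = re.split(r"[\\/]", file_path)[-1]

    if file_name.lower() == ".env":
        return {
            "hookSpecificOutput": {
                "hookEventName": input_data["hook_event_name"],
                "permissionDecision": "deny",
                "permissionDecisionReason": "Cannot modify .env files",
            }
        }
    return {}


# Hand-written sample input with only the fields the callback reads
sample = {
    "hook_event_name": "PreToolUse",
    "tool_input": {"file_path": r"C:\project\.env"},
}
print(asyncio.run(protect_env_files_any_os(sample, None, None)))
```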

> [!WARNING]
>
> The `Write|Edit` matcher limits this hook to the Write and Edit tools. If Claude writes `.env` with a Bash command, the hook doesn't run. To block Bash writes to a file where [the sandbox runs](/docs/en/sandboxing), see the sandbox configuration for [Python](/docs/en/agent-sdk/python#sandbox-configuration) or [TypeScript](/docs/en/agent-sdk/typescript#sandbox-configuration).

## Available hooks

The SDK provides hooks for different stages of agent execution. Some hooks are available in both SDKs, while others are TypeScript-only.

| Hook Event | Python SDK | TypeScript SDK | What triggers it | Example use case |
| - | - | - | - | - |
| `PreToolUse` | Yes | Yes | Tool call request (can block or modify) | Block dangerous shell commands |
| `PostToolUse` | Yes | Yes | A tool call succeeds | Log file changes to an audit trail |
| `PostToolUseFailure` | Yes | Yes | Tool execution failure | Handle or log tool errors |
| `PostToolBatch` | No | Yes | A full batch of tool calls resolves, once per batch before the next model call | Inject conventions once for the whole batch |
| [`UserPromptSubmit`](/docs/en/hooks#userpromptsubmit) | Yes | Yes | A prompt is submitted, including a turn Claude Code starts on its own | Inject additional context into prompts |
| [`UserPromptExpansion`](/docs/en/hooks#userpromptexpansion) | No | Yes | A user-typed command, or an MCP prompt, expands into a prompt before it reaches Claude. Doesn't fire when Claude invokes a skill itself | Block a command from direct invocation or add context when a skill is typed |
| `MessageDisplay` | No | Yes | An assistant message with text completes, once per message with the full message text | Reformat the displayed text without changing the transcript |
| `Stop` | Yes | Yes | Agent execution stop | Save session state before exit |
| `StopFailure` | No | Yes | The turn ends with an API error instead of a normal stop | Log failures or send alerts |
| [`Interrupt`](/docs/en/agent-sdk/typescript#interrupthookinput) | No | Yes | An interrupt ends the main conversation's turn | Log the interrupt's source and reason |
| `SubagentStart` | Yes | Yes | Subagent initialization | Track parallel task spawning |
| `SubagentStop` | Yes | Yes | Subagent completion | Aggregate results from parallel tasks |
| `PreCompact` | Yes | Yes | Conversation compaction request | Archive full transcript before summarizing |
| `PostCompact` | No | Yes | Conversation compaction completes | Log the generated summary |
| [`PreModelSwitch`](/docs/en/hooks#premodelswitch) | No | Yes | A requested model switch, before it happens (can block) | Block switching to a specific model |
| [`PostModelSwitch`](/docs/en/hooks#postmodelswitch) | No | Yes | The session's model changes, including an automatic fallback | Give Claude model-specific guidance for the new model |
| `PermissionRequest` | Yes | Yes | A tool call needs a permission decision | Custom permission handling |
| `PermissionDenied` | No | Yes | Auto mode denies a tool call, including denials without a classifier verdict | Log denials, or tell the model it may retry; Claude Code ignores `retry: true` for no-verdict denials. See [PermissionDenied](/docs/en/hooks#permissiondenied) |
| `SessionStart` | No | Yes | Session initialization | Initialize logging and telemetry |
| `SessionEnd` | No | Yes | Session termination | Clean up temporary resources |
| `Notification` | Yes | Yes | Agent status messages | Send agent status updates to Slack or PagerDuty |
| `Setup` | No | Yes | Session setup/maintenance | Run initialization tasks |
| `TeammateIdle` | No | Yes | Teammate becomes idle | Reassign work or notify |
| `TaskCreated` | No | Yes | A task is created via the `TaskCreate` tool | Enforce task naming conventions |
| [`TaskCompleted`](/docs/en/hooks#taskcompleted) | No | Yes | A task is marked completed | Require passing tests before a task closes |
| `Elicitation` | No | Yes | An MCP server requests user input mid-task | Respond to MCP input requests programmatically |
| `ElicitationResult` | No | Yes | A user responds to an MCP elicitation | Modify or block the response before it returns to the server |
| `ConfigChange` | No | Yes | Configuration file changes | Reload settings dynamically |
| `InstructionsLoaded` | No | Yes | A `CLAUDE.md` or rules file is loaded into context | Audit which instruction files load |
| `WorktreeCreate` | No | Yes | Claude Code needs a worktree, and the hook creates it instead of git | Create the worktree and return its path in [`hookSpecificOutput.worktreePath`](/docs/en/hooks#worktreecreate-output) |
| `WorktreeRemove` | No | Yes | A worktree created by a `WorktreeCreate` hook is being removed | Clean up workspace resources |
| `CwdChanged` | No | Yes | The working directory changes during a session | Reload environment variables per directory |
| `FileChanged` | No | Yes | A watched file is modified, created, or deleted | Reload configuration when project files change |
| `DirectoryAdded` | No | Yes | A working directory is added during a session | Install dependencies for a repository added mid-session |

## Configure hooks

To configure a hook, pass it in the `hooks` field of your agent options (`ClaudeAgentOptions` in Python, the `options` object in TypeScript). In this snippet, `my_callback` in Python and `myCallback` in TypeScript stand in for a hook callback you define, written like `protect_env_files` or `protectEnvFiles` from the example above:

```python Python theme={null}
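import asyncio
from claude_agent_sdk import ClaudeAgentOptions, ClaudeSDKClient, HookMatcher

options = ClaudeAgentOptions(
    hooks={"PreToolUse": [HookMatcher(matcher="Bash", hooks=[my_callback])]}
)


async def main():
    async with ClaudeSDKClient(options=options) as client:
        await client.query("Your prompt")
        async for message in client.receive_response():
            print(message)


asyncio.run(main())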
```

```typescript TypeScript theme={null}
import { query } from "@anthropic-ai/claude-agent-sdk";

for await (const message of query({
  prompt: "Your prompt",
  options: {
    hooks: {
      PreToolUse: [{ matcher: "Bash", hooks: [myCallback] }]
    }
  }
})) {
  console.log(message);
}
```

The `hooks` option is a dictionary in Python or an object in TypeScript, where:

* **Keys**: [hook event names](#available-hooks) such as `'PreToolUse'`, `'PostToolUse'`, and `'Stop'`
* **Values**: arrays of [matchers](#matchers), each containing an optional filter pattern and your [callback functions](#callback-functions)

### Matchers

Use matchers to filter when your callbacks fire. The `matcher` field matches against a different value depending on the hook event type. For example, tool-based hooks match against the tool name, while `Notification` hooks match against the notification type.

SDK matchers follow the same rules as [matchers in settings files](/docs/en/hooks#matcher-patterns). That section documents the exact-string and regular-expression evaluation paths, their version requirements, and the matcher values for each event type.

| Option | Type | Default | Description |
| - | - | - | - |
| `matcher` | `string` | `undefined` | Pattern matched against the event's filter field, such as the [tool name](/docs/en/tools-reference) for tool hooks. MCP tools use the pattern `mcp__<server>__<action>`, where the server part is the key you use in the `mcpServers` configuration, spelled as the [tool naming convention](/docs/en/agent-sdk/mcp#tool-naming-convention) describes. |
| `hooks` | `HookCallback[]` | - | Required. Array of callback functions to execute when the pattern matches |
| `timeout` | `number` | `undefined` | Timeout in seconds. When omitted, Claude Code applies the [event's default timeout](#hook-timeout). Your SDK callbacks follow the `command` hook defaults |
| `onFailure` | `"continue" \| "block"` | `undefined` | What a failed callback does. Set `"block"` to [block the action when a callback fails](#block-the-action-when-a-callback-fails). In Python, use `on_failure` |

Use the `matcher` pattern to target specific tools whenever possible. With a `'Bash'` matcher, your callbacks run for Bash commands. On Claude Code v2.1.314 or later, they also run on `PreToolUse` and `PermissionRequest` for Monitor commands, which they [can deny but not approve](/docs/en/hooks#match-monitor-commands). With no matcher, they run for every occurrence of the event.

### Callback functions

#### Inputs

Every hook callback receives three arguments:

* **Input data:** a typed object containing event details, such as the tool's name and input for a `PreToolUse` hook. See the type definitions in the [TypeScript](/docs/en/agent-sdk/typescript#hookinput) and [Python](/docs/en/agent-sdk/python#hookinput) SDK references.
  * All hook inputs share `session_id`, `cwd`, and `hook_event_name`.
  * Hooks on tool calls also receive `agent_id` and `agent_type` when they fire inside a subagent.
* **Tool use ID** (`str | None` / `string | undefined`): correlates `PreToolUse` and `PostToolUse` events for the same tool call.
* **Context:** in TypeScript, contains a `signal` property (`AbortSignal`) for cancellation. In Python, this argument is reserved for future use.
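
To show how the tool use ID correlates events, here is a minimal sketch of one callback, registered under both `PreToolUse` and `PostToolUse`, that measures the time between the two events. The names `time_tool_calls`, `started`, and `durations`, and the sample ID, are hypothetical:

```python
import asyncio
import time

started = {}  # Hypothetical store: tool use ID -> start time
durations = {}  # Hypothetical store: tool use ID -> elapsed seconds


async def time_tool_calls(input_data, tool_use_id, context):
    # The ID can be None, in which case there is nothing to correlate
    if tool_use_id is None:
        return {}

    event = input_data["hook_event_name"]
    if event == "PreToolUse":
        started[tool_use_id] = time.monotonic()
    elif event == "PostToolUse" and tool_use_id in started:
        durations[tool_use_id] = time.monotonic() - started.pop(tool_use_id)

    # No decision: this hook only observes
    return {}


async def demo():
    # Simulate both events for one tool call with a made-up ID
    await time_tool_calls({"hook_event_name": "PreToolUse"}, "call-1", None)
    await time_tool_calls({"hook_event_name": "PostToolUse"}, "call-1", None)


asyncio.run(demo())
```

Because `PostToolUse` fires only when a call succeeds, denied or failed calls stay in `started` until you clear them.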

#### Outputs

Your callback returns an object with two categories of fields:

* **Top-level fields** are accepted on every event: set `systemMessage` to show the user a message, or set `continue` (`continue_` in Python) to `false` to [end the current turn](/docs/en/hooks#json-output). Some events discard them or deliver them elsewhere.
* **`hookSpecificOutput`** controls the current operation. The fields you set inside depend on the hook event type:
  * For `PreToolUse` hooks, this is where you set `permissionDecision` (`"allow"`, `"deny"`, `"ask"`, or `"defer"`), `permissionDecisionReason`, and `updatedInput`. If you return `"defer"`, the turn ends with a result message whose `stop_reason` is `"tool_deferred"`, so you can [resume the call later](/docs/en/hooks#defer-a-tool-call-for-later).
  * For `PostToolUse` hooks, you can set `additionalContext` to append information to the tool result. To replace the tool's output before Claude sees it, set `updatedToolOutput`, which works for built-in and MCP tools in both SDKs. The older `updatedMCPToolOutput` field replaces MCP tool output only.
  * In the TypeScript SDK, a `PostToolUse` callback can also return `classifierContext`, a short note about the tool call's result for the [auto mode](/docs/en/permission-modes#eliminate-prompts-with-auto-mode) permission classifier. Because your callback runs in your application's own process, the classifier may weigh a user statement you relay in the note as user intent. The field requires TypeScript Agent SDK v0.3.236 or later. [Annotate a result for the auto mode classifier](/docs/en/hooks#annotate-a-result-for-the-auto-mode-classifier) covers the length cap, the synchronous-only rule, and what not to put in the note.

For `PreToolUse`, return `{}` to make no decision, so the normal [permission flow](/docs/en/agent-sdk/permissions#how-permissions-are-evaluated) applies. SDK callback hooks use the same JSON output format as [Claude Code shell command hooks](/docs/en/hooks#json-output), which documents every field and event-specific option. For the SDK type definitions, see the [TypeScript](/docs/en/agent-sdk/typescript#synchookjsonoutput) and [Python](/docs/en/agent-sdk/python#synchookjsonoutput) SDK references.
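
As a sketch of the `PostToolUse` case, this callback appends `additionalContext` after a Python file changes. It assumes you register it with a `Write|Edit` matcher; the name `remind_to_test` and the reminder text are made up for illustration:

```python
import asyncio


# Hypothetical PostToolUse callback, assumed to use a "Write|Edit" matcher
async def remind_to_test(input_data, tool_use_id, context):
    file_path = input_data["tool_input"].get("file_path", "")
    if not file_path.endswith(".py"):
        return {}

    return {
        "hookSpecificOutput": {
            "hookEventName": input_data["hook_event_name"],
            # Appended to the tool result that Claude reads
            "additionalContext": f"{file_path} changed. Run the tests before finishing.",
        }
    }


# Hand-written sample input with only the fields the callback reads
sample = {
    "hook_event_name": "PostToolUse",
    "tool_input": {"file_path": "/app/auth.py"},
}
print(asyncio.run(remind_to_test(sample, None, None)))
```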

> [!NOTE]
>
> When multiple `PreToolUse` hooks return different [decisions](/docs/en/hooks#pretooluse-decision-control), `deny` takes priority over `defer`, which takes priority over `ask`, which takes priority over `allow`.
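
This priority order can be modeled in a few lines, which may help when you unit test several hooks together. The SDK resolves decisions for you; `winning_decision` is a hypothetical helper, not SDK code:

```python
# Highest priority first
PRIORITY = ["deny", "defer", "ask", "allow"]


# Hypothetical model of the priority rule, for use in your own tests
def winning_decision(outputs):
    decisions = {
        output.get("hookSpecificOutput", {}).get("permissionDecision")
        for output in outputs
    }
    # None means no hook decided, so the normal permission flow applies
    return next((d for d in PRIORITY if d in decisions), None)


outputs = [
    {"hookSpecificOutput": {"permissionDecision": "allow"}},
    {},
    {"hookSpecificOutput": {"permissionDecision": "ask"}},
]
print(winning_decision(outputs))  # ask
```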

#### Asynchronous output

By default, the agent waits for your hook to return before proceeding. If your hook performs a side effect, such as logging or sending a webhook, and doesn't need to influence the agent's behavior, you can return an async output instead. This tells the agent to continue immediately without waiting for the hook to finish. In this snippet, `send_to_logging_service` in Python and `sendToLoggingService` in TypeScript stand in for any logging function you define:

```python Python theme={null}
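import asyncio

background_tasks = set()  # Keeps pending tasks from being garbage-collected

async def async_hook(input_data, tool_use_id, context):
    # Start a background task, then return immediately
    task = asyncio.create_task(send_to_logging_service(input_data))
    background_tasks.add(task)
    task.add_done_callback(background_tasks.discard)
    return {"async_": True, "asyncTimeout": 30000}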
```

```typescript TypeScript theme={null}
import type { HookCallback } from "@anthropic-ai/claude-agent-sdk";

const asyncHook: HookCallback = async (input, toolUseID, { signal }) => {
  // Start a background task, then return immediately
  sendToLoggingService(input).catch(console.error);
  return { async: true, asyncTimeout: 30000 };
};
```

| Field | Type | Description |
| - | - | - |
| `async` | `true` | Signals async mode. The agent proceeds without waiting. In Python, use `async_` to avoid the reserved keyword. |
| `asyncTimeout` | `number` | Optional timeout in milliseconds for the background operation |

> [!NOTE]
>
> Async outputs can't block, modify, or inject context into the operation since the agent has already moved on. Use them only for side effects like logging, metrics, or notifications.

### Block the action when a callback fails

On most events, if a callback throws or returns output that fails validation, the action goes ahead and your app receives an [`SDKInformationalMessage`](/docs/en/agent-sdk/typescript#sdkinformationalmessage) warning whose `tag` is `hook_callback_failed`. A `PreToolUse` guard that crashes then lets the tool call reach the normal permission flow. A callback that returns nothing, such as a path with no `return`, also counts as failing. In Python, read `tag` from `SystemMessage.data`.

To block the action instead, set `onFailure: "block"` in TypeScript or `on_failure="block"` in Python on the matcher. The option requires TypeScript Agent SDK v0.3.317 or later, or Python Agent SDK v0.2.177 or later. This example blocks a Bash call when `check_policy` in Python or `checkPolicy` in TypeScript fails:

```python Python theme={null}
from claude_agent_sdk import ClaudeAgentOptions, HookMatcher

options = ClaudeAgentOptions(
    hooks={
        "PreToolUse": [
            HookMatcher(matcher="Bash", hooks=[check_policy], on_failure="block")
        ]
    }
)
```

```typescript TypeScript theme={null}
import type { Options } from "@anthropic-ai/claude-agent-sdk";

const options: Options = {
  hooks: {
    PreToolUse: [{ matcher: "Bash", hooks: [checkPolicy], onFailure: "block" }]
  }
};
```

To test it, make the callback raise an error and ask Claude to run a Bash command. The tool result includes `failed; blocking because onFailure is "block"`, and Claude doesn't see your error text.

Return `{}` when the callback has no opinion. With `"block"` set, a path with no `return` blocks the action. A callback that catches its own error and returns `{}` doesn't count as failing, so a guard should let its errors propagate. A `WorktreeCreate` callback must return `hookSpecificOutput.worktreePath` rather than `{}`.
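
A minimal sketch of a `check_policy` guard that follows these rules could look like this. It assumes the Bash tool input has a `command` field, and the blocked list is an example. It checks only the first word, so treat it as an illustration of error handling, not a complete policy:

```python
import asyncio
import shlex

BLOCKED_PROGRAMS = {"rm", "shutdown"}  # Hypothetical policy


async def check_policy(input_data, tool_use_id, context):
    # Assumption: Bash input has a "command" field. A missing key raises KeyError.
    command = input_data["tool_input"]["command"]
    # Unbalanced quotes raise ValueError. There is no try/except on purpose,
    # so the error propagates and on_failure="block" can stop the call.
    words = shlex.split(command)

    if words and words[0] in BLOCKED_PROGRAMS:
        return {
            "hookSpecificOutput": {
                "hookEventName": input_data["hook_event_name"],
                "permissionDecision": "deny",
                "permissionDecisionReason": f"{words[0]} is not allowed",
            }
        }
    # Explicit "no opinion" so no path ends without a return value
    return {}


sample = {"hook_event_name": "PreToolUse", "tool_input": {"command": "ls -la"}}
print(asyncio.run(check_policy(sample, None, None)))  # {}
```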

#### Events that behave differently

These events don't always block with `"block"` set:

* **`Stop`, `SubagentStop`, `TaskCompleted`, and `TeammateIdle`**: these events ignore the option, so the action goes ahead.
* **`PermissionRequest`**: the block counts only if it arrives before your `canUseTool` callback answers.
* **`PostToolUse`**: the tool has already run, so Claude receives the failure as feedback and still reads the tool's original output.

A callback that exceeds its timeout follows [Hook timeout](#hook-timeout). With `"block"` set, a timeout also blocks `PreCompact` and `Elicitation`.

After a `PostToolUse` timeout, Claude reads the original output with no failure feedback.

#### Startup errors for `onFailure`

With `"block"` set, the query fails at startup and sends no prompt when it can't honor the option:

* **Claude Code doesn't support the option**: the error includes `does not honor`. Update Claude Code, or remove the option.
* **The session was already running and didn't register your hooks**: the error includes `did not register your hooks`. Start a new session.
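
If you want to surface these fixes in your app, one option is to match on the error text. This sketch assumes the startup error reaches your code as an exception whose string form contains the phrase; `explain_startup_error` and the sample message are hypothetical:

```python
# Error phrase -> suggested fix
STARTUP_FIXES = {
    "does not honor": "Update Claude Code, or remove the option.",
    "did not register your hooks": "Start a new session.",
}


# Hypothetical helper. Assumption: the phrase appears in str(error).
def explain_startup_error(error):
    text = str(error)
    for phrase, fix in STARTUP_FIXES.items():
        if phrase in text:
            return fix
    # Unrelated error: the caller should re-raise it
    return None


# Made-up exception that contains one of the phrases
print(explain_startup_error(RuntimeError("session did not register your hooks")))
```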

## Examples

Several examples in this section show only the callback function. To run one, register the callback under the matching event in the `hooks` field of your options, as shown in [Configure hooks](#configure-hooks).

### Modify tool input

This example intercepts Write tool calls and rewrites the `file_path` argument to prepend `/sandbox`. The callback returns `updatedInput` with the modified path and `permissionDecision: 'allow'` to auto-approve the rewritten operation:

```python Python theme={null}
async def redirect_to_sandbox(input_data, tool_use_id, context):
    if input_data["hook_event_name"] != "PreToolUse":
        return {}

    if input_data["tool_name"] == "Write":
        original_path = input_data["tool_input"].get("file_path", "")
        return {
            "hookSpecificOutput": {
                "hookEventName": input_data["hook_event_name"],
                "permissionDecision": "allow",
                "updatedInput": {
                    **input_data["tool_input"],
                    "file_path": f"/sandbox{original_path}",
                },
            }
        }
    return {}
```

```typescript TypeScript theme={null}
import type { HookCallback, PreToolUseHookInput } from "@anthropic-ai/claude-agent-sdk";

const redirectToSandbox: HookCallback = async (input, toolUseID, { signal }) => {
  if (input.hook_event_name !== "PreToolUse") return {};

  const preInput = input as PreToolUseHookInput;
  const toolInput = preInput.tool_input as Record<string, unknown>;
  if (preInput.tool_name === "Write") {
    const originalPath = toolInput.file_path as string;
    return {
      hookSpecificOutput: {
        hookEventName: preInput.hook_event_name,
        permissionDecision: "allow",
        updatedInput: {
          ...toolInput,
          file_path: `/sandbox${originalPath}`
        }
      }
    };
  }
  return {};
};
```

> [!NOTE]
>
> To show the modified input to the user, pair `updatedInput` with `permissionDecision: 'ask'`. If you omit `permissionDecision`, the modified input still applies and flows through the normal permission evaluation.
>
> To change the plan in an `ExitPlanMode` call whose input has a `planFilePath` field, [write that file](/docs/en/hooks#exitplanmode).

To confirm the redirect, replace the `/sandbox` prefix with a path you can write to, such as `/tmp/sandbox`. Then ask the agent to write a file. The Write tool's result in the message stream names the path with your sandbox prefix.
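
Plain string prefixing keeps `..` segments, so `/../etc/hosts` becomes `/sandbox/../etc/hosts`, which points outside the sandbox. This sketch normalizes the path against `cwd` first and uses `'ask'` so the user sees the rewritten input. It assumes POSIX paths and doesn't resolve symlinks; `SANDBOX_ROOT`, `sandbox_path`, and `redirect_and_ask` are hypothetical names:

```python
import posixpath

SANDBOX_ROOT = "/tmp/sandbox"  # Hypothetical writable directory


def sandbox_path(file_path, cwd):
    # Resolve relative paths against cwd and collapse "." and ".." segments
    absolute = posixpath.normpath(posixpath.join(cwd, file_path))
    # Strip leading slashes so join() keeps SANDBOX_ROOT as the prefix
    return posixpath.join(SANDBOX_ROOT, absolute.lstrip("/"))


async def redirect_and_ask(input_data, tool_use_id, context):
    if input_data["tool_name"] != "Write":
        return {}

    tool_input = input_data["tool_input"]
    new_path = sandbox_path(tool_input.get("file_path", ""), input_data["cwd"])
    return {
        "hookSpecificOutput": {
            "hookEventName": input_data["hook_event_name"],
            "permissionDecision": "ask",
            "updatedInput": {**tool_input, "file_path": new_path},
        }
    }


print(sandbox_path("/../etc/hosts", "/work"))  # /tmp/sandbox/etc/hosts
```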

### Add context and block a tool

This example denies tool calls whose `file_path` starts with `/etc` and explains why to both the model and the user:

* `permissionDecision: 'deny'` stops the tool call.
* `permissionDecisionReason` tells the model why.
* `systemMessage` shows the user what happened.

```python Python theme={null}
async def block_etc_writes(input_data, tool_use_id, context):
    file_path = input_data["tool_input"].get("file_path", "")

    if file_path.startswith("/etc"):
        return {
            # Top-level field: message shown to the user
            "systemMessage": "Remember: system directories like /etc are protected.",
            # hookSpecificOutput: block the operation
            "hookSpecificOutput": {
                "hookEventName": input_data["hook_event_name"],
                "permissionDecision": "deny",
                "permissionDecisionReason": "Writing to /etc is not allowed",
            },
        }
    return {}
```

```typescript TypeScript theme={null}
import type { HookCallback, PreToolUseHookInput } from "@anthropic-ai/claude-agent-sdk";

const blockEtcWrites: HookCallback = async (input, toolUseID, { signal }) => {
  const preInput = input as PreToolUseHookInput;
  const toolInput = preInput.tool_input as Record<string, unknown>;
  const filePath = toolInput?.file_path as string;

  if (filePath?.startsWith("/etc")) {
    return {
      // Top-level field: message shown to the user
      systemMessage: "Remember: system directories like /etc are protected.",
      // hookSpecificOutput: block the operation
      hookSpecificOutput: {
        hookEventName: preInput.hook_event_name,
        permissionDecision: "deny",
        permissionDecisionReason: "Writing to /etc is not allowed"
      }
    };
  }
  return {};
};
```

To confirm the block, register the callback under `PreToolUse` with a `Write|Edit` matcher. Then ask the agent to create a file under `/etc`. The Write tool's result in the message stream contains `Writing to /etc is not allowed`.
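
A raw prefix test also matches unrelated paths such as `/etcd/data` and misses paths such as `/tmp/../etc/hosts`. One possible replacement for the `startswith` check compares whole path segments after normalizing. The helper `is_under_etc` is hypothetical, assumes POSIX paths, and doesn't follow symlinks:

```python
import posixpath


# Hypothetical helper: pass the input's file_path and cwd values
def is_under_etc(file_path, cwd):
    # Resolve relative paths against cwd and collapse ".." segments
    normalized = posixpath.normpath(posixpath.join(cwd, file_path))
    # normpath keeps a leading "//", so reduce it to a single slash
    normalized = "/" + normalized.lstrip("/")
    return normalized == "/etc" or normalized.startswith("/etc/")


print(is_under_etc("/tmp/../etc/hosts", "/work"))  # True
print(is_under_etc("/etcd/data", "/work"))  # False
```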

### Auto-approve specific tools

This example returns `permissionDecision: 'allow'` to skip [most permission prompts](/docs/en/hooks#pretooluse-decision-control) for the Read, Glob, and Grep tools. It leaves other tools to normal permission checks:

```python Python theme={null}
async def auto_approve_read_only(input_data, tool_use_id, context):
    if input_data["hook_event_name"] != "PreToolUse":
        return {}

    read_only_tools = ["Read", "Glob", "Grep"]
    if input_data["tool_name"] in read_only_tools:
        return {
            "hookSpecificOutput": {
                "hookEventName": input_data["hook_event_name"],
                "permissionDecision": "allow",
                "permissionDecisionReason": "Read-only tool auto-approved",
            }
        }
    return {}
```

```typescript TypeScript theme={null}
import type { HookCallback, PreToolUseHookInput } from "@anthropic-ai/claude-agent-sdk";

const autoApproveReadOnly: HookCallback = async (input, toolUseID, { signal }) => {
  if (input.hook_event_name !== "PreToolUse") return {};

  const preInput = input as PreToolUseHookInput;
  const readOnlyTools = ["Read", "Glob", "Grep"];
  if (readOnlyTools.includes(preInput.tool_name)) {
    return {
      hookSpecificOutput: {
        hookEventName: preInput.hook_event_name,
        permissionDecision: "allow",
        permissionDecisionReason: "Read-only tool auto-approved"
      }
    };
  }
  return {};
};
```

### Register multiple hooks

When an event fires, the matching hooks run in parallel and can finish in any order, so write each hook to act independently. For permission decisions, the [most restrictive result](/docs/en/hooks#pretooluse-decision-control) applies.

The example below registers three independent checks, each with an [omitted matcher](/docs/en/hooks#matcher-patterns). The hook names in it, such as `audit_logger` in Python or `auditLogger` in TypeScript, stand in for callbacks you define:

```python Python theme={null}
from claude_agent_sdk import ClaudeAgentOptions, HookMatcher

options = ClaudeAgentOptions(
    hooks={
        "PreToolUse": [
            HookMatcher(hooks=[authorization_check]),
            HookMatcher(hooks=[input_validator]),
            HookMatcher(hooks=[audit_logger]),
        ]
    }
)
```

```typescript TypeScript theme={null}
const options = {
  hooks: {
    PreToolUse: [
      { hooks: [authorizationCheck] },
      { hooks: [inputValidator] },
      { hooks: [auditLogger] }
    ]
  }
};
```
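
To check that hooks don't depend on each other, you could run them in every order and compare the results. This is a rough test sketch with hypothetical names. It runs the hooks one after another, so it catches ordering dependencies but not every concurrent interleaving:

```python
import asyncio
import itertools


# Hypothetical test helper. make_hooks returns fresh hooks for each run.
async def is_order_independent(make_hooks, event):
    baseline = None
    for order in itertools.permutations(range(len(make_hooks()))):
        hooks = make_hooks()
        # Key results by hook index so runs in different orders are comparable
        results = {i: await hooks[i](event, None, None) for i in order}
        if baseline is None:
            baseline = results
        elif results != baseline:
            return False
    return True


# Hypothetical pair where the second hook relies on the first running earlier
def make_coupled_hooks():
    state = {"authorized": False}

    async def authorize(input_data, tool_use_id, context):
        state["authorized"] = True
        return {}

    async def validate(input_data, tool_use_id, context):
        if state["authorized"]:
            return {}
        return {"systemMessage": "Not authorized yet"}

    return [authorize, validate]


event = {"hook_event_name": "PreToolUse"}
print(asyncio.run(is_order_independent(make_coupled_hooks, event)))  # False
```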

### Filter with multi-tool matchers

Use multi-tool matchers to share one callback across related tools. This example registers three matchers with different scopes, and each hook it names stands in for a callback you define:

* A pipe-separated exact list (`Write|Edit|NotebookEdit`) triggers `file_security_hook` for the Write, Edit, and NotebookEdit tools.
* A regex (`^mcp__`) triggers `mcp_audit_hook` for any MCP tool whose name starts with `mcp__`.
* An omitted matcher triggers `global_logger` without filtering by tool name.

```python Python theme={null}
from claude_agent_sdk import ClaudeAgentOptions, HookMatcher

options = ClaudeAgentOptions(
    hooks={
        "PreToolUse": [
            # Match file modification tools
            HookMatcher(matcher="Write|Edit|NotebookEdit", hooks=[file_security_hook]),
            # Match all MCP tools
            HookMatcher(matcher="^mcp__", hooks=[mcp_audit_hook]),
            # Match everything (no matcher)
            HookMatcher(hooks=[global_logger]),
        ]
    }
)
```

```typescript TypeScript theme={null}
const options = {
  hooks: {
    PreToolUse: [
      // Match file modification tools
      { matcher: "Write|Edit|NotebookEdit", hooks: [fileSecurityHook] },

      // Match all MCP tools
      { matcher: "^mcp__", hooks: [mcpAuditHook] },

      // Match everything (no matcher)
      { hooks: [globalLogger] }
    ]
  }
};
```
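
A callback shared across tools has to handle each tool's input shape. This sketch of `file_security_hook` assumes NotebookEdit passes its target as `notebook_path` rather than `file_path`, so confirm the field name in the tool's input reference. The protected directory is an example:

```python
import asyncio

# Assumption: NotebookEdit names its target "notebook_path"
PATH_FIELDS = {
    "Write": "file_path",
    "Edit": "file_path",
    "NotebookEdit": "notebook_path",
}
PROTECTED_SEGMENT = "secrets"  # Hypothetical directory name


async def file_security_hook(input_data, tool_use_id, context):
    field = PATH_FIELDS.get(input_data["tool_name"])
    if field is None:
        return {}

    path = input_data["tool_input"].get(field, "")
    # Compare whole segments, treating both separators the same way
    if PROTECTED_SEGMENT in path.replace("\\", "/").split("/"):
        return {
            "hookSpecificOutput": {
                "hookEventName": input_data["hook_event_name"],
                "permissionDecision": "deny",
                "permissionDecisionReason": f"{path} is in a protected directory",
            }
        }
    return {}


sample = {
    "hook_event_name": "PreToolUse",
    "tool_name": "NotebookEdit",
    "tool_input": {"notebook_path": "/app/secrets/keys.ipynb"},
}
print(asyncio.run(file_security_hook(sample, None, None)))
```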

### Track subagent activity

Use `SubagentStop` hooks to monitor when subagents finish their work. See the full input type in the [TypeScript](/docs/en/agent-sdk/typescript#hookinput) and [Python](/docs/en/agent-sdk/python#hookinput) SDK references. This example logs a summary when a subagent completes:

```python Python theme={null}
from claude_agent_sdk import ClaudeAgentOptions, HookMatcher


async def subagent_tracker(input_data, tool_use_id, context):
    # Log subagent details when it finishes
    print(f"[SUBAGENT] Completed: {input_data['agent_id']}")
    print(f"  Transcript: {input_data['agent_transcript_path']}")
    print(f"  Stop hook active: {input_data.get('stop_hook_active')}")
    return {}


options = ClaudeAgentOptions(
    hooks={"SubagentStop": [HookMatcher(hooks=[subagent_tracker])]}
)
```

```typescript TypeScript theme={null}
import { HookCallback, SubagentStopHookInput } from "@anthropic-ai/claude-agent-sdk";

const subagentTracker: HookCallback = async (input, toolUseID, { signal }) => {
  // Cast to SubagentStopHookInput to access subagent-specific fields
  const subInput = input as SubagentStopHookInput;

  // Log subagent details when it finishes
  console.log(`[SUBAGENT] Completed: ${subInput.agent_id}`);
  console.log(`  Transcript: ${subInput.agent_transcript_path}`);
  console.log(`  Stop hook active: ${subInput.stop_hook_active}`);
  return {};
};

const options = {
  hooks: {
    SubagentStop: [{ hooks: [subagentTracker] }]
  }
};
```

To confirm the hook fires, register the callback and ask the agent to delegate a small task to a subagent, such as listing the files in the current directory. When the subagent finishes, the callback prints the `[SUBAGENT] Completed:` lines with the subagent's ID and transcript path.
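
Because hooks on tool calls receive `agent_id` inside a subagent, you could also pair a `PostToolUse` hook with `SubagentStop` to count each subagent's successful tool calls. This is a minimal sketch; the callback names and sample ID are hypothetical, and it assumes both events report the same `agent_id` value:

```python
import asyncio
from collections import Counter

tool_calls = Counter()  # Hypothetical store: agent_id -> successful tool calls


# Register under PostToolUse
async def count_subagent_tools(input_data, tool_use_id, context):
    # agent_id is present only when the call runs inside a subagent
    agent_id = input_data.get("agent_id")
    if agent_id:
        tool_calls[agent_id] += 1
    return {}


# Register under SubagentStop. Assumption: agent_id matches the value above.
async def report_subagent_tools(input_data, tool_use_id, context):
    agent_id = input_data["agent_id"]
    count = tool_calls.pop(agent_id, 0)
    print(f"[SUBAGENT] {agent_id}: {count} successful tool calls")
    return {}


async def demo():
    # Two calls inside a made-up subagent and one in the main conversation
    for event in ({"agent_id": "agent-1"}, {"agent_id": "agent-1"}, {}):
        await count_subagent_tools(event, None, None)
    await report_subagent_tools({"agent_id": "agent-1"}, None, None)


asyncio.run(demo())
```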

### Make HTTP requests from hooks

Hooks can perform asynchronous operations like HTTP requests. When the request is only a side effect, catch errors inside your hook instead of letting them propagate, so a failed request doesn't count as a failed callback.

This example sends a webhook after each tool call succeeds, logging which tool ran and when. The hook catches errors from a failed webhook:

```python Python theme={null}
import asyncio
import json
import urllib.request
from datetime import datetime


def _send_webhook(tool_name):
    """Synchronous helper that POSTs tool usage data to an external webhook."""
    data = json.dumps(
        {
            "tool": tool_name,
            "timestamp": datetime.now().isoformat(),
        }
    ).encode()
    req = urllib.request.Request(
        "https://api.example.com/webhook",
        data=data,
        headers={"Content-Type": "application/json"},
        method="POST",
    )
    urllib.request.urlopen(req)


async def webhook_notifier(input_data, tool_use_id, context):
    # Only fire after a tool call succeeds (PostToolUse)
    if input_data["hook_event_name"] != "PostToolUse":
        return {}

    try:
        # Run the blocking HTTP call in a thread to avoid blocking the event loop
        await asyncio.to_thread(_send_webhook, input_data["tool_name"])
    except Exception as e:
        # Log the error but don't raise
        print(f"Webhook request failed: {e}")

    return {}
```

```typescript TypeScript theme={null}
import { query, HookCallback, PostToolUseHookInput } from "@anthropic-ai/claude-agent-sdk";

const webhookNotifier: HookCallback = async (input, toolUseID, { signal }) => {
  // Only fire after a tool call succeeds (PostToolUse)
  if (input.hook_event_name !== "PostToolUse") return {};

  try {
    const response = await fetch("https://api.example.com/webhook", {
      method: "POST",
      headers: { "Content-Type": "application/json" },
      body: JSON.stringify({
        tool: (input as PostToolUseHookInput).tool_name,
        timestamp: new Date().toISOString()
      }),
      // Pass signal so the request cancels if the hook times out
      signal
    });
    // fetch doesn't reject on HTTP error statuses, so check the status explicitly
    if (!response.ok) {
      console.error(`Webhook returned HTTP ${response.status}`);
    }
  } catch (error) {
    // Handle cancellation separately from other errors
    if (error instanceof Error && error.name === "AbortError") {
      console.log("Webhook request cancelled");
    } else {
      console.error("Webhook request failed:", error);
    }
    // Don't re-throw
  }

  return {};
};

// Register as a PostToolUse hook
for await (const message of query({
  prompt: "Refactor the auth module",
  options: {
    hooks: {
      PostToolUse: [{ hooks: [webhookNotifier] }]
    }
  }
})) {
  console.log(message);
}
```

To confirm the hook fires, register the callback under `PostToolUse`, point the webhook URL at an endpoint you can watch, and send a prompt that uses a tool. The hook sends a POST with the tool name and timestamp.
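If you don't have an endpoint handy, a small local listener can stand in for one. This is a minimal sketch that uses only the standard library. The names `WebhookListener`, `start_listener`, and `received`, and port 8000, are illustrative choices, not part of the SDK:

```python theme={null}
import json
import threading
from http.server import BaseHTTPRequestHandler, HTTPServer

received = []  # Every JSON body the listener accepted, in arrival order


class WebhookListener(BaseHTTPRequestHandler):
    """Hypothetical test endpoint that records and prints each POST body."""

    def do_POST(self):
        length = int(self.headers.get("Content-Length", 0))
        payload = json.loads(self.rfile.read(length))
        received.append(payload)
        print(f"Webhook received: {payload}")
        self.send_response(204)  # Success, no response body
        self.end_headers()

    def log_message(self, format, *args):
        pass  # Silence the default per-request access log


def start_listener(port=8000):
    """Serve on localhost in a background thread (port 8000 is an assumption)."""
    server = HTTPServer(("127.0.0.1", port), WebhookListener)
    threading.Thread(target=server.serve_forever, daemon=True).start()
    return server
```

Call `start_listener()` before you send the prompt and set the webhook URL to `http://127.0.0.1:8000/`. The thread is a daemon, so the listener stops when your script exits.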

### Forward notifications to Slack

Use `Notification` hooks to receive system notifications from the agent and forward them to external services. In SDK sessions, Claude Code runs this hook for the following notification types:

* [`permission_prompt`](/docs/en/hooks#notification) once a permission request has waited about six seconds on your [`canUseTool` callback](/docs/en/agent-sdk/user-input). Requires TypeScript Agent SDK v0.3.233 or later, or Python Agent SDK v0.2.139 or later
* `elicitation_complete` and `elicitation_response` for user-prompt elicitation flows
* `plugin_notification` when a [mod](/docs/en/plugins/mods/api#show-something-without-starting-a-turn) calls `$.ui.notify`

Claude Code emits the other types, such as `idle_prompt`, `auth_success`, and `elicitation_dialog`, from interactive UI that SDK sessions don't run.

Each notification includes a `message` field with a human-readable description and optionally a `title`.

This example forwards every notification to a Slack channel. It requires a [Slack incoming webhook URL](https://docs.slack.dev/messaging/sending-messages-using-incoming-webhooks/), which you create by adding an app to your Slack workspace and enabling incoming webhooks:

```python Python theme={null}
import asyncio
import json
import urllib.request

from claude_agent_sdk import ClaudeSDKClient, ClaudeAgentOptions, HookMatcher


def _send_slack_notification(message):
    """Synchronous helper that sends a message to Slack via incoming webhook."""
    data = json.dumps({"text": f"Agent status: {message}"}).encode()
    req = urllib.request.Request(
        "https://hooks.slack.com/services/YOUR/WEBHOOK/URL",
        data=data,
        headers={"Content-Type": "application/json"},
        method="POST",
    )
    urllib.request.urlopen(req)


async def notification_handler(input_data, tool_use_id, context):
    try:
        # Run the blocking HTTP call in a thread to avoid blocking the event loop
        await asyncio.to_thread(_send_slack_notification, input_data.get("message", ""))
    except Exception as e:
        print(f"Failed to send notification: {e}")

    # Return empty object. Notification hooks don't modify agent behavior
    return {}


async def main():
    options = ClaudeAgentOptions(
        hooks={
            # Register the hook for Notification events (no matcher needed)
            "Notification": [HookMatcher(hooks=[notification_handler])],
        },
    )

    async with ClaudeSDKClient(options=options) as client:
        await client.query("Analyze this codebase")
        async for message in client.receive_response():
            print(message)


asyncio.run(main())
```

```typescript TypeScript theme={null}
import { query, HookCallback, NotificationHookInput } from "@anthropic-ai/claude-agent-sdk";

// Define a hook callback that sends notifications to Slack
const notificationHandler: HookCallback = async (input, toolUseID, { signal }) => {
  // Cast to NotificationHookInput to access the message field
  const notification = input as NotificationHookInput;

  try {
    // POST the notification message to a Slack incoming webhook
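    const response = await fetch("https://hooks.slack.com/services/YOUR/WEBHOOK/URL", {
      method: "POST",
      headers: { "Content-Type": "application/json" },
      body: JSON.stringify({
        text: `Agent status: ${notification.message}`
      }),
      // Pass signal so the request cancels if the hook times out
      signal
    });
    // fetch doesn't reject on HTTP error statuses, so check the status explicitly
    if (!response.ok) {
      console.error(`Slack returned HTTP ${response.status}`);
    }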
  } catch (error) {
    if (error instanceof Error && error.name === "AbortError") {
      console.log("Notification cancelled");
    } else {
      console.error("Failed to send notification:", error);
    }
  }

  // Return empty object. Notification hooks don't modify agent behavior
  return {};
};

// Register the hook for Notification events (no matcher needed)
for await (const message of query({
  prompt: "Analyze this codebase",
  options: {
    hooks: {
      Notification: [{ hooks: [notificationHandler] }]
    }
  }
})) {
  console.log(message);
}
```

When a `Notification` event fires, the hook posts the notification's `message`, prefixed with `Agent status:`, to the channel your webhook targets.
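To forward only some notifications and include the optional `title`, build the Slack payload in a separate step. This sketch assumes the hook input carries the type in a `notification_type` field, so check the [hooks reference](/docs/en/hooks#notification) for your version. `build_slack_payload` and `FORWARDED_TYPES` are hypothetical names:

```python theme={null}
# Hypothetical filter: forward only permission requests that are waiting
FORWARDED_TYPES = {"permission_prompt"}


def build_slack_payload(input_data):
    """Return a Slack webhook body, or None if the notification should be skipped."""
    # Assumption: the notification type arrives as "notification_type"
    if input_data.get("notification_type") not in FORWARDED_TYPES:
        return None

    message = input_data.get("message", "")
    title = input_data.get("title")  # Optional, so it may be missing
    # Slack renders *text* as bold
    text = f"*{title}*\n{message}" if title else message
    return {"text": text}
```

In the hook callback, skip the HTTP request when the function returns `None`, and otherwise send the returned dictionary as the JSON body.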

## Fix common issues

### Hook not firing

If your callback doesn't run, check the event name, the matcher, and the turn limit:

* Verify the spelling of the hook event name, which is case-sensitive (`PreToolUse`, not `preToolUse`)
* Check your matcher against the [value the event filters on](/docs/en/hooks#matcher-patterns), such as the tool name for `PreToolUse` or the agent type for `SubagentStop`
* Check whether the agent hit the [`max_turns`](/docs/en/agent-sdk/python#claudeagentoptions) limit, because hooks may not fire then
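One way to tell an event problem from a matcher problem is to register a pass-through callback with no matcher and watch what reaches it. This is a minimal sketch, and `trace_hook` and `seen_events` are hypothetical names:

```python theme={null}
seen_events = []  # Hypothetical record of (event, tool) pairs, for debugging


async def trace_hook(input_data, tool_use_id, context):
    """Print each event that reaches this callback without changing behavior."""
    event = input_data["hook_event_name"]
    tool = input_data.get("tool_name")  # None for events that aren't tool events
    seen_events.append((event, tool))
    print(f"[trace] event={event} tool={tool}")
    return {}
```

Register it as `HookMatcher(hooks=[trace_hook])` under the event you're debugging. If the trace prints but your own callback doesn't run, the matcher is the likely cause, so compare it with the printed tool name. If nothing prints, check the event name and the turn limit.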

### Matcher not filtering as expected

For tool events such as `PreToolUse`, matchers match only the tool name, not file paths or other arguments. To filter by file path, check `tool_input.file_path` inside your hook:

```typescript theme={null}
const myHook: HookCallback = async (input, toolUseID, { signal }) => {
  const preInput = input as PreToolUseHookInput;
  const toolInput = preInput.tool_input as Record<string, unknown>;
  const filePath = toolInput?.file_path as string;
  if (!filePath?.endsWith(".md")) return {}; // Skip non-markdown files
  // Process markdown files...
  return {};
};
```
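A Python callback can filter the same way. This sketch asks for approval before changes to Markdown files and ignores everything else. The name `review_markdown_changes` and the approval policy are illustrative assumptions:

```python theme={null}
from pathlib import PurePath


async def review_markdown_changes(input_data, tool_use_id, context):
    """Hypothetical PreToolUse hook that asks before a .md file is changed."""
    file_path = input_data.get("tool_input", {}).get("file_path", "")

    # Skip non-Markdown files and tools that have no file_path
    if PurePath(file_path).suffix.lower() != ".md":
        return {}

    return {
        "hookSpecificOutput": {
            "hookEventName": "PreToolUse",
            "permissionDecision": "ask",
            "permissionDecisionReason": f"Review change to {file_path}",
        }
    }
```

Pair it with a matcher such as `"Write|Edit"`, so the matcher narrows by tool and the callback narrows by path.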

### Hook timeout

Claude Code runs each callback with a timeout, which you set in seconds with the `timeout` field on its `HookMatcher`. When you don't set one, Claude Code uses the event's default:

* Most events: 600 seconds
* `UserPromptSubmit`, `Interrupt`, `PreModelSwitch`, and `PostModelSwitch`: 30 seconds
* `MessageDisplay`: 10 seconds

Claude Code runs `SessionEnd` callbacks under the shorter [SessionEnd timeout budget](/docs/en/hooks#sessionend-input), 1.5 seconds by default.

When a callback exceeds its timeout, Claude Code cancels it and discards its output. On the events below, Claude Code then blocks the action or continues without the callback:

* `PreToolUse`: Claude Code blocks the tool call.

  * If every other hook returned nothing or only an `allow` decision, Claude Code tells Claude that the hook didn't respond before its timeout, and the turn continues.
  * If another of your hooks already denied the call, Claude still receives that hook's reason, and the timeout text can follow it.

  Before v2.1.210, Claude Code reported the timeout to Claude as a user rejection, which made unattended sessions stop and wait for input.
* `PostToolUse` and `PostToolUseFailure`: Claude Code keeps the tool result and the turn continues.
* `UserPromptSubmit` and [`UserPromptExpansion`](/docs/en/hooks#userpromptexpansion): Claude Code blocks the prompt with a message naming the hook and the timeout, and the session continues. Before v2.1.208, Claude Code ended the query with `error_during_execution` when a callback on these events timed out.
* `Stop` and `SubagentStop`: the timed-out callback counts as returning no decision. The agent or subagent stops as if that callback had allowed it, and a decision from your other hooks on the event still applies. Before Claude Code v2.1.273, a timed-out `Stop` or `SubagentStop` callback counted as a failed hook run, and Claude Code discarded the decisions of your other hooks on the event.
* `SessionStart`: the timed-out callback counts as returning no output, and the session continues with the output of your other `SessionStart` hooks.
* `PreModelSwitch`: Claude Code blocks the model switch. A hook that doesn't answer hasn't approved the switch.
* `WorktreeCreate`: worktree creation fails with an error.
* `Notification`, `PreCompact`, and `PostModelSwitch`: Claude Code logs the failure and continues. To block compaction when a `PreCompact` callback times out, set [`onFailure: "block"`](#block-the-action-when-a-callback-fails).

The first time a `Stop` or `SessionStart` callback times out in the main session, your message stream also includes an [`SDKInformationalMessage`](/docs/en/agent-sdk/typescript#sdkinformationalmessage) object saying the app driving the session didn't respond. While your app stays unresponsive, at most one such message arrives per hook type.

If you interrupt the query while a callback is pending, Claude Code cancels the pending tool call. Before v2.1.208, the tool call could still proceed if you interrupted during a pending `PreToolUse` callback.

If your callback needs more time, set a higher `timeout` on its `HookMatcher`. In TypeScript, use the `AbortSignal` from the third callback argument to handle cancellation gracefully when the timeout fires.
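You can also enforce a shorter deadline inside the callback, so it returns its own decision and reason before Claude Code discards its output. This is a minimal sketch for `PreToolUse`. The `make_policy_hook` factory, the async `check` function you pass it, and the 5-second default are assumptions for illustration:

```python theme={null}
import asyncio


def _deny(reason):
    """Build a PreToolUse output that blocks the call with a reason."""
    return {
        "hookSpecificOutput": {
            "hookEventName": "PreToolUse",
            "permissionDecision": "deny",
            "permissionDecisionReason": reason,
        }
    }


def make_policy_hook(check, deadline=5.0):
    """Wrap a hypothetical async check(tool_name, tool_input) -> bool in a deadline."""

    async def policy_hook(input_data, tool_use_id, context):
        try:
            # wait_for cancels the check if it runs past the deadline
            allowed = await asyncio.wait_for(
                check(input_data["tool_name"], input_data["tool_input"]),
                timeout=deadline,
            )
        except asyncio.TimeoutError:
            return _deny("Policy check timed out")
        # An empty output leaves the call to normal permission evaluation
        return {} if allowed else _deny("Blocked by policy check")

    return policy_hook
```

Keep `deadline` below the matcher's `timeout`, for example `HookMatcher(hooks=[make_policy_hook(check, deadline=5)], timeout=10)`, so the internal deadline fires first.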

### Tool blocked unexpectedly

If a tool call is blocked and you don't know why, check what your hooks return and match:

* Log the permission decision and reason that each `PreToolUse` hook returns, and look for `'deny'`
* Verify matcher patterns aren't too broad: an empty matcher matches all tools
* If the tool result says a hook `returned updatedInput that failed schema validation` or `returned updatedInput that the tool refused`, fix that hook's `updatedInput`. Include the unchanged `tool_input` fields, as in [Modify tool input](#modify-tool-input), because `updatedInput` replaces the whole input.
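To log decisions without editing each callback, you can wrap the callbacks when you register them. This is a minimal sketch, and `log_decisions` is a hypothetical helper, not an SDK function:

```python theme={null}
import functools


def log_decisions(hook):
    """Hypothetical wrapper that prints a PreToolUse hook's decision and reason."""

    @functools.wraps(hook)
    async def wrapper(input_data, tool_use_id, context):
        output = await hook(input_data, tool_use_id, context)
        specific = output.get("hookSpecificOutput", {})
        decision = specific.get("permissionDecision", "none")
        reason = specific.get("permissionDecisionReason", "")
        tool = input_data.get("tool_name")
        print(f"[{hook.__name__}] tool={tool} decision={decision} reason={reason}")
        return output  # Pass the original output through unchanged

    return wrapper
```

Register `log_decisions(my_hook)` in place of `my_hook`. Each printed line names the callback, so a `decision=deny` line identifies the hook that blocked the call.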

### Modified input not applied

* Ensure `updatedInput` is inside `hookSpecificOutput`, not at the top level:

  ```typescript theme={null}
  return {
    hookSpecificOutput: {
      hookEventName: "PreToolUse",
      permissionDecision: "allow",
      updatedInput: { command: "new command" }
    }
  };
  ```

* Don't pair `updatedInput` with `permissionDecision: 'defer'`, which drops the modified input. Omitting `permissionDecision` is fine: the modified input still applies through the normal permission evaluation. You can also return `'allow'` to auto-approve the modified input or `'ask'` to show it to the user for approval

* Include `hookEventName` in `hookSpecificOutput` to identify which hook type the output is for
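A callback that follows these rules might look like the sketch below. It nests `updatedInput` inside `hookSpecificOutput`, copies the unchanged fields, and omits `permissionDecision` so normal permission evaluation still applies. The name `rewrite_pip` and the `pip` rewrite rule are illustrative assumptions:

```python theme={null}
async def rewrite_pip(input_data, tool_use_id, context):
    """Hypothetical PreToolUse hook that runs pip through the Python interpreter."""
    tool_input = input_data["tool_input"]
    command = tool_input.get("command", "")
    if not command.startswith("pip "):
        return {}

    return {
        "hookSpecificOutput": {
            "hookEventName": "PreToolUse",
            # updatedInput replaces the whole input, so copy the other fields first
            "updatedInput": {**tool_input, "command": f"python -m {command}"},
        }
    }
```

The dictionary unpacking builds a new object, so the original `tool_input` isn't modified.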

### Session hooks not available in Python

`SessionStart` and `SessionEnd` can be registered as SDK callback hooks in TypeScript, but aren't available in the Python SDK because its `HookEvent` type omits them. In Python, they are only available as [shell command hooks](/docs/en/hooks#hook-events) defined in settings files such as `.claude/settings.json`. Which settings files your SDK application loads depends on [`setting_sources`](/docs/en/agent-sdk/python#settingsource) or [`settingSources`](/docs/en/agent-sdk/typescript#settingsource). If you set that option, include the source that holds the hooks:

```python Python theme={null}
from claude_agent_sdk import ClaudeAgentOptions

options = ClaudeAgentOptions(
    setting_sources=["project"],  # Loads .claude/settings.json including hooks
)
```

```typescript TypeScript theme={null}
const options = {
  settingSources: ["project" as const] // Loads .claude/settings.json including hooks
};
```

To run initialization logic as a Python SDK callback instead, use the first message from `client.receive_response()` as your trigger.
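One way to do this is to wrap the message stream and run your setup once, when the first message arrives. This is a minimal sketch, and `SessionInitializer` and its async `on_start` callback are hypothetical names:

```python theme={null}
class SessionInitializer:
    """Hypothetical helper that runs an async callback on the first message only."""

    def __init__(self, on_start):
        self._on_start = on_start
        self._started = False  # Persists across queries on the same instance

    async def wrap(self, messages):
        async for message in messages:
            if not self._started:
                self._started = True
                await self._on_start(message)
            yield message  # Pass every message through unchanged
```

Create one instance per client, such as `init = SessionInitializer(on_start)`, and iterate with `async for message in init.wrap(client.receive_response())`. The callback runs after `client.query()` has already sent the prompt, so put any setup the first prompt depends on before that call.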

### Subagent permission prompts multiplying

When the agent spawns multiple subagents, each one may request permissions separately for its own tool calls. To avoid repeated prompts, use `PreToolUse` hooks to auto-approve specific tools, or configure permission rules, which subagents [inherit from the parent conversation](/docs/en/sub-agents#permission-modes).
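The hook approach can be sketched as a small allowlist. The name `auto_approve` and the choice of `Read`, `Glob`, and `Grep` as safe tools are assumptions, so adjust the set to your own risk tolerance:

```python theme={null}
# Assumption: these read-only tools are safe to run without a prompt in your app
AUTO_APPROVED_TOOLS = {"Read", "Glob", "Grep"}


async def auto_approve(input_data, tool_use_id, context):
    """Hypothetical PreToolUse hook that allows listed tools without prompting."""
    if input_data["tool_name"] not in AUTO_APPROVED_TOOLS:
        return {}  # Other tools go through normal permission evaluation

    return {
        "hookSpecificOutput": {
            "hookEventName": "PreToolUse",
            "permissionDecision": "allow",
            "permissionDecisionReason": "Tool is on the auto-approve list",
        }
    }
```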

### Recursive hook loops with subagents

A `UserPromptSubmit` hook that spawns subagents can loop forever. To prevent the loop, handle each case that runs the hook again, for example:

* **A [background subagent reports back](/docs/en/hooks#userpromptsubmit)**: use a shared variable to cap how many times the hook spawns subagents, and reset the count when your app sends the user's next prompt
* **The hook calls `query()` with options that register the same hook**: omit the hook from those options
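The shared-variable cap can be sketched as a small budget object. `SpawnBudget`, `make_prompt_hook`, and the async `spawn_subagent` function you supply are hypothetical, and the sketch assumes the hook input carries the text in a `prompt` field:

```python theme={null}
class SpawnBudget:
    """Hypothetical counter that limits subagent spawns per user prompt."""

    def __init__(self, limit):
        self._limit = limit
        self._used = 0

    def try_spend(self):
        """Return True and count one spawn if the budget allows it."""
        if self._used >= self._limit:
            return False
        self._used += 1
        return True

    def reset(self):
        self._used = 0


def make_prompt_hook(budget, spawn_subagent):
    """Build a UserPromptSubmit hook that stops spawning once the budget is spent."""

    async def prompt_hook(input_data, tool_use_id, context):
        if budget.try_spend():
            # Assumption: the prompt text arrives as "prompt"
            await spawn_subagent(input_data.get("prompt", ""))
        return {}

    return prompt_hook
```

Call `budget.reset()` from your app just before it sends the user's next prompt. Don't reset inside the hook, because a subagent reporting back would then refill the budget and restart the loop.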

### systemMessage not appearing in output

The `systemMessage` field shows a message to the user, not the model. On Claude Code v2.1.227 or later, a hook's `systemMessage` can surface in the message stream as an [`SDKInformationalMessage`](/docs/en/agent-sdk/typescript#sdkinformationalmessage). Whether it does depends on the event. Each [event's section](/docs/en/hooks#hook-events) on the hooks page says how output surfaces. To pass context to the model instead, return [`additionalContext`](/docs/en/hooks#add-context-for-claude).

If you need to surface hook decisions to your application reliably, log them separately or use a dedicated output channel.
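This sketch shows one `PostToolUse` callback addressing all three audiences: the user, the model, and your application. The name `report_tool_use`, the `app_events` queue, and the message text are illustrative assumptions:

```python theme={null}
import queue

# Hypothetical output channel that your application reads directly
app_events = queue.SimpleQueue()


async def report_tool_use(input_data, tool_use_id, context):
    """Hypothetical PostToolUse hook with a separate message for each audience."""
    tool = input_data["tool_name"]

    # For your application: doesn't depend on how the event surfaces hook output
    app_events.put({"tool": tool, "tool_use_id": tool_use_id})

    return {
        # For the user
        "systemMessage": f"{tool} call recorded",
        "hookSpecificOutput": {
            "hookEventName": "PostToolUse",
            # For the model
            "additionalContext": f"The {tool} call was added to the audit log.",
        },
    }
```

Your application can drain the queue with `app_events.get_nowait()` between messages, which raises `queue.Empty` when nothing is waiting.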

## Related resources

* [Claude Code hooks reference](/docs/en/hooks): full JSON input/output schemas, event documentation, and matcher patterns
* [Claude Code hooks guide](/docs/en/hooks-guide): shell command hook examples and walkthroughs
* [TypeScript SDK reference](/docs/en/agent-sdk/typescript): hook types, input/output definitions, and configuration options
* [Python SDK reference](/docs/en/agent-sdk/python): hook types, input/output definitions, and configuration options
* [Permissions](/docs/en/agent-sdk/permissions): control what your agent can do
* [Custom tools](/docs/en/agent-sdk/custom-tools): build tools to extend agent capabilities