# Hosting the Agent SDK
Source: https://code.claude.com/docs/en/agent-sdk/hosting

Deploy the Agent SDK in production: subprocess architecture, session persistence, scaling, observability, and multi-tenant isolation for Docker, Kubernetes, and sandbox providers.

The Agent SDK spawns and supervises a `claude` CLI subprocess that owns a shell, a working directory, and session files on disk. Every running agent is a long-lived process tied to local state, which shapes how you allocate resources, persist sessions, and scale across tenants.

If you don't need to run the agent loop itself on your own infrastructure, consider [Managed Agents](https://platform.claude.com/docs/en/managed-agents/overview) instead. Anthropic hosts the agent loop, and your application sends events and receives streamed results through the client SDKs or the REST API. Tool execution runs in an Anthropic-managed cloud sandbox or a [self-hosted sandbox](https://platform.claude.com/docs/en/managed-agents/self-hosted-sandboxes) on your own infrastructure.

## The subprocess model

When your code calls `query()`, the SDK spawns a separate `claude` CLI process and talks to it over stdio.

![Request flow: client to your app, which spawns a claude CLI subprocess over stdio inside the container; the subprocess writes to local disk and calls api.anthropic.com over HTTPS](https://mintcdn.com/claude-code/gL7ZNMqlDOLl_1GR/images/agent-sdk/hosting-subprocess.svg?fit=max\&auto=format\&n=gL7ZNMqlDOLl_1GR\&q=85\&s=ac9b000f48e372c99ff216f6070c0d9f)

Running N concurrent sessions takes N subprocesses, each with its own process tree and transcript file. By default they all inherit your application's working directory.

When sessions need separate working directories, pass a distinct `cwd` in the options of each session's `query()` call:

```typescript TypeScript theme={null}
import { query } from "@anthropic-ai/claude-agent-sdk";

for await (const message of query({
  prompt: "Summarize the files in this directory",
  options: { cwd: "/work/session-a" },
})) {
  console.log(message);
}
```

```python Python theme={null}
import asyncio

from claude_agent_sdk import ClaudeAgentOptions, query


async def main():
    async for message in query(
        prompt="Summarize the files in this directory",
        options=ClaudeAgentOptions(cwd="/work/session-a"),
    ):
        print(message)


asyncio.run(main())
```

The TypeScript examples on this page use top-level `await`, so save them as `.mts` files or set `"type": "module"` in `package.json`.

### State that lives on local disk

Three kinds of agent state live on the container's filesystem by default. None of them survives a container restart, a scale-down, or a move to a different node.

| State | Default location |
| - | - |
| Session transcripts | `~/.claude/projects/`, or the `projects/` directory under `CLAUDE_CONFIG_DIR` if set |
| `CLAUDE.md` memory files | User tier: `~/.claude/CLAUDE.md`, or `CLAUDE.md` under `CLAUDE_CONFIG_DIR` if set. Project tier: the session's working directory |
| Working-directory artifacts | The session's working directory |

To persist transcripts across hosts, configure a [`SessionStore` adapter](/docs/en/agent-sdk/session-storage). Memory files and other working-directory artifacts need their own storage strategy, such as a mounted volume or an object-store sync.
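
As a rough startup check, you can resolve the default locations from the table and flag any that fall outside a mounted volume. This is a minimal sketch: `state_locations` and `unmounted` are hypothetical helpers, not SDK functions, and it assumes the project-tier memory file sits at the root of the working directory.

```python
from pathlib import Path


def state_locations(env: dict[str, str], cwd: Path, home: Path) -> dict[str, Path]:
    """Hypothetical helper: resolve the default on-disk locations of agent state."""
    # CLAUDE_CONFIG_DIR takes the place of ~/.claude when it is set.
    config_dir = Path(env.get("CLAUDE_CONFIG_DIR") or home / ".claude")
    return {
        "transcripts": config_dir / "projects",
        "user_memory": config_dir / "CLAUDE.md",
        "project_memory": cwd / "CLAUDE.md",  # assumption: file at the cwd root
        "artifacts": cwd,
    }


def unmounted(locations: dict[str, Path], mounts: list[Path]) -> list[str]:
    """Hypothetical helper: name the state that is not under any durable mount."""
    return sorted(
        name
        for name, path in locations.items()
        if not any(path.is_relative_to(mount) for mount in mounts)
    )
```

With only the working directory mounted, the transcripts and user-tier memory file show up as unmounted. A `SessionStore` covers the transcripts, but not the memory file.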

For how sessions, resumption, and forking work at the API level, see [Sessions](/docs/en/agent-sdk/sessions).

## Choose a session pattern

Choose a session pattern by how long a container lives relative to the sessions it serves. For where the container runs, the [hosting cookbook](https://github.com/anthropics/claude-cookbooks/blob/main/claude_agent_sdk/07_Hosting_the_agent.ipynb) has [deployable code](https://github.com/anthropics/claude-cookbooks/tree/main/claude_agent_sdk/hosting) for local Docker, Modal, and Kubernetes.

### Ephemeral sessions

Create a container for each user task and destroy it when the task completes. Best for one-off tasks. The user can still interact with the agent while the task runs.

Example workloads include investigating and fixing a bug, invoice and receipt extraction, document translation, and media transformation.

The container runs a one-shot entrypoint that reads the task from the `TASK_PROMPT` environment variable, calls the SDK, and exits.

```typescript TypeScript theme={null}
import { query } from "@anthropic-ai/claude-agent-sdk";

const prompt = process.env.TASK_PROMPT!;
for await (const message of query({ prompt, options: { maxTurns: 20 } })) {
  console.log(message);
}
```

```python Python theme={null}
import asyncio
import os

from claude_agent_sdk import ClaudeAgentOptions, query


async def main():
    async for message in query(
        prompt=os.environ["TASK_PROMPT"],
        options=ClaudeAgentOptions(max_turns=20),
    ):
        print(message)


asyncio.run(main())
```

The script prints each message as it arrives, including a result message whose `subtype` is `success` when the task completes within the turn limit. If the task hits the 20-turn limit instead, the result message's `subtype` is `error_max_turns` and the `query()` call raises an error after yielding it, so wrap the loop in a try block if the container needs to exit cleanly. See [Handle the result](/docs/en/agent-sdk/agent-loop#handle-the-result) for the error subtypes.
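
One way to exit cleanly is to remember the result's `subtype`, catch the error, and map both to a process exit code. In this sketch, `exit_code` and the code values (0, 1, 2) are hypothetical choices, and the result message class is passed in as a parameter so the helper stays independent of the SDK.

```python
import sys
from collections.abc import AsyncIterator


async def exit_code(messages: AsyncIterator, result_type: type) -> int:
    """Hypothetical helper: drain a message stream and pick an exit code."""
    subtype = None
    try:
        async for message in messages:
            print(message)
            if isinstance(message, result_type):
                subtype = message.subtype  # kept for use after a later exception
    except Exception as exc:
        print(f"query failed: {exc}", file=sys.stderr)
        # Assumed convention: 2 means turn limit reached, 1 means any other failure.
        return 2 if subtype == "error_max_turns" else 1
    return 0 if subtype == "success" else 1
```

Assuming the Python SDK's result class is `ResultMessage`, the entrypoint would pass the `query()` stream and that class to `exit_code`, then hand the return value to `sys.exit`. A distinct code for the turn limit lets the orchestrator decide whether a retry makes sense.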

### Long-running sessions

Run persistent container instances, often hosting multiple SDK processes per container, to serve ongoing work. Best for agents that take autonomous action, serve content, or handle high-volume message streams.

Example workloads include an email agent that triages and responds to incoming mail, a site builder that hosts a per-user editable site through container ports, and a chatbot that handles continuous traffic from a platform like Slack.

The container exposes an HTTP or WebSocket endpoint and maps each active session to a long-lived query and the subprocess behind it. The calls that keep sessions open and warm differ between the SDKs:

* **TypeScript**: use [streaming input](/docs/en/agent-sdk/streaming-vs-single-mode#send-more-than-one-message-to-a-session) to add turns to an active session. Call [`startup()`](/docs/en/agent-sdk/typescript#startup) to pre-warm subprocesses ahead of incoming traffic. If you don't know a session's working directory until its first request arrives, pre-warm with [`prewarm()`](/docs/en/agent-sdk/typescript#prewarm) instead.
* **Python**: use [`ClaudeSDKClient`](/docs/en/agent-sdk/python#claudesdkclient) to hold a session open across turns.
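
The session-to-subprocess mapping can be sketched as one background task per session that owns the client and processes turns from a queue. `SessionWorker` and `SessionRegistry` are hypothetical names, and the sketch assumes the client is an async context manager with `query()` and `receive_response()` methods, as `ClaudeSDKClient` is expected to be. Check the reference for your SDK version.

```python
import asyncio


class SessionWorker:
    """Hypothetical: one task owns one client from open to close."""

    def __init__(self, client):
        self._inbox = asyncio.Queue()
        self._task = asyncio.create_task(self._run(client))

    async def _run(self, client):
        async with client:  # assumption: opens on entry, closes on exit
            while (item := await self._inbox.get()) is not None:
                prompt, reply = item
                try:
                    await client.query(prompt)
                    reply.set_result([m async for m in client.receive_response()])
                except Exception as exc:
                    reply.set_exception(exc)

    async def send(self, prompt):
        reply = asyncio.get_running_loop().create_future()
        await self._inbox.put((prompt, reply))
        # Also watch the task so a failed open doesn't leave the caller waiting.
        await asyncio.wait({reply, self._task}, return_when=asyncio.FIRST_COMPLETED)
        if not reply.done():
            self._task.result()  # re-raises the worker's error, if any
            raise RuntimeError("session closed")
        return reply.result()

    async def close(self):
        await self._inbox.put(None)  # sentinel that ends the loop
        await self._task


class SessionRegistry:
    """Hypothetical: maps each active session ID to its worker."""

    def __init__(self, client_factory):
        self._factory = client_factory
        self._workers = {}

    async def send(self, session_id, prompt):
        if session_id not in self._workers:
            self._workers[session_id] = SessionWorker(self._factory(session_id))
        return await self._workers[session_id].send(prompt)

    async def evict(self, session_id):
        worker = self._workers.pop(session_id, None)
        if worker is not None:
            await worker.close()
```

The queue serializes turns within a session, so two requests for the same session never interleave, while different sessions still run concurrently.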

### Hybrid sessions

Run ephemeral containers that hydrate from a [`SessionStore`](/docs/en/agent-sdk/session-storage) on startup and persist updates back to it. Best for sessions that span many interactions but sit idle between them. The container spins down during idle periods and spins back up when the user returns.

Example workloads include a personal project manager with intermittent check-ins, deep research that pauses and resumes over hours, and a customer support agent that loads ticket history across interactions.

Tune your provider's idle timeout to how frequently you expect users to return. Without a `SessionStore`, shutting down a container also loses its transcript, so this pattern requires the store.
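
One possible way to tune the timeout is to take a percentile of the observed gaps between a user's messages and cap it at what you're willing to pay for idle time. The `idle_timeout` helper, the nearest-rank percentile method, and the sample gaps are all illustrative assumptions.

```python
import math


def idle_timeout(gaps_s: list[int], warm_fraction: float, cap_s: int) -> int:
    """Hypothetical helper: timeout covering warm_fraction of returns, up to cap_s."""
    if not gaps_s:
        raise ValueError("need at least one observed gap")
    ordered = sorted(gaps_s)
    rank = max(1, math.ceil(warm_fraction * len(ordered)))  # nearest-rank percentile
    return min(ordered[rank - 1], cap_s)


# Made-up gaps in seconds: mostly quick follow-ups, plus two long absences.
gaps = [20, 45, 60, 90, 240, 300, 7200, 86400]
print(idle_timeout(gaps, warm_fraction=0.75, cap_s=900))  # prints 300
```

Returns that arrive after the timeout pay a cold start and resume from the store.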

The pattern hinges on resuming a session by ID with a shared store attached:

```typescript TypeScript theme={null}
import { query, type SessionStore } from "@anthropic-ai/claude-agent-sdk";

declare const userInput: string;
declare const sessionId: string;          // looked up from your database by user
declare const sessionStore: SessionStore; // an object store, key-value store, database, or your own adapter

for await (const message of query({
  prompt: userInput,
  options: { resume: sessionId, sessionStore },
})) {
  // ...
}
```

```python Python theme={null}
from claude_agent_sdk import query, ClaudeAgentOptions, SessionStore
import asyncio

user_input: str = ...
session_id: str = ...              # looked up from your database by user
session_store: SessionStore = ...  # an object store, key-value store, database, or your own adapter


async def main():
    async for message in query(
        prompt=user_input,
        options=ClaudeAgentOptions(
            resume=session_id,
            session_store=session_store,
        ),
    ):
        ...


asyncio.run(main())
```
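
A user's first request has no session ID to resume, so the lookup needs a miss path. The sketch below uses a hypothetical `SessionIndex` class and table layout, with SQLite standing in for a database that lives outside the container.

```python
import sqlite3


class SessionIndex:
    """Hypothetical user-to-session lookup. Use an external database in production."""

    def __init__(self, db: sqlite3.Connection):
        self._db = db
        db.execute(
            "CREATE TABLE IF NOT EXISTS sessions "
            "(user_id TEXT PRIMARY KEY, session_id TEXT NOT NULL)"
        )

    def resume_kwargs(self, user_id: str) -> dict[str, str]:
        """Return the resume option for a known user, or nothing for a new one."""
        row = self._db.execute(
            "SELECT session_id FROM sessions WHERE user_id = ?", (user_id,)
        ).fetchone()
        return {"resume": row[0]} if row else {}

    def remember(self, user_id: str, session_id: str) -> None:
        """Record the user's latest session ID."""
        with self._db:  # commits on success, rolls back on error
            self._db.execute(
                "INSERT OR REPLACE INTO sessions VALUES (?, ?)", (user_id, session_id)
            )
```

You would build options as `ClaudeAgentOptions(session_store=session_store, **index.resume_kwargs(user_id))` and call `remember` once the run reports its session ID. See [Sessions](/docs/en/agent-sdk/sessions) for where to read that ID.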

### Multi-agent container

Run multiple SDK subprocesses inside one container. Best for agents that must collaborate closely, for example multi-agent simulations where the agents interact with each other in a shared environment.

Give each agent its own working directory so they do not overwrite each other's files, and isolate settings loading so per-agent `CLAUDE.md` files do not leak across agents. See [Multi-tenant isolation](#multi-tenant-isolation) for the specific options.
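
A minimal sketch of that setup, assuming a hypothetical `run_agent(prompt, options)` coroutine that you write to build `ClaudeAgentOptions(**options)` and drain the `query()` stream. The `run_agents` name and the one-subdirectory-per-agent layout are also assumptions.

```python
import asyncio
from pathlib import Path


async def run_agents(root: Path, prompts: dict[str, str], run_agent) -> dict:
    """Hypothetical helper: run one agent per prompt, each in its own directory."""

    def options_for(name: str) -> dict:
        cwd = root / name  # assumed layout: <root>/<agent name>
        cwd.mkdir(parents=True, exist_ok=True)
        return {
            "cwd": str(cwd),
            "setting_sources": [],  # skip user, project, and local settings
            "env": {"CLAUDE_CODE_DISABLE_AUTO_MEMORY": "1"},
        }

    # gather returns results in argument order, so they line up with the names.
    results = await asyncio.gather(
        *(run_agent(prompt, options_for(name)) for name, prompt in prompts.items())
    )
    return dict(zip(prompts, results))
```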

## Provision the container

### Container-based sandboxing

Run the SDK inside a sandboxed container for process isolation, resource limits, network control, and an ephemeral filesystem.

Questions to answer when choosing a provider:

* **Who runs the sandbox**: a sandbox-as-a-service provider operates the infrastructure for you, while self-hosted options give you software to run on your own.
* **Cold-start latency**: how long from "create a sandbox" to "ready to accept the first request." Ephemeral patterns need sub-second starts. Long-running patterns tolerate more.
* **Persistent storage**: whether the provider offers durable volumes or only ephemeral disk. The hybrid pattern needs durable storage somewhere, whether in the sandbox or alongside it.
* **Pricing model**: per-second, per-request, or flat hourly billing. Per-second pricing suits bursty ephemeral workloads. Hourly suits long-running sessions.
* **Networking**: support for custom egress rules, outbound proxies, and private VPC peering for regulated environments.
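
The pricing question comes down to utilization. As a rough model, assume per-second billing charges only while the container runs and hourly billing charges around the clock. The function name and both prices below are hypothetical, not any provider's rates.

```python
def break_even_utilization(hourly_usd: float, per_second_usd: float) -> float:
    """Hypothetical helper: busy fraction at which both plans cost the same."""
    # Per-second cost for one hour at utilization u is u * 3600 * per_second_usd.
    return hourly_usd / (per_second_usd * 3600)


# Made-up prices for illustration only.
u = break_even_utilization(hourly_usd=0.072, per_second_usd=0.00004)
print(f"{u:.0%}")  # prints 50%
```

Under this model, per-second billing is cheaper below the break-even fraction and hourly billing is cheaper above it.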

For self-hosted options such as Docker, gVisor, and Firecracker, and detailed isolation configuration, see [Isolation Technologies](/docs/en/agent-sdk/secure-deployment#isolation-technologies).

### Runtime dependencies

The container needs your SDK's language runtime: Python 3.10+ for the Python SDK, or Node.js 18.14+ for the TypeScript SDK.

Both SDKs bundle a native Claude Code binary for most installs, and the spawned CLI needs no separate Node.js install. See the [quickstart's install note](/docs/en/agent-sdk/quickstart) for the cases where you must install native Claude Code separately.

The bundled binary is pinned to the SDK package version, so updating the SDK is how you update the CLI. Patch releases can include breaking changes, so review the [TypeScript](https://github.com/anthropics/claude-agent-sdk-typescript/blob/main/CHANGELOG.md) or [Python](https://github.com/anthropics/claude-agent-sdk-python/blob/main/CHANGELOG.md) changelog before each update.

### Resources

A reasonable starting point for a freshly started instance is 1 GiB RAM, 5 GiB disk, and 1 CPU per agent. Memory usage grows with session length and tool activity, so size for the session lengths and concurrency you actually need rather than the idle baseline. See [Scaling and concurrency](#scaling-and-concurrency) for how to work out agents per host.

### Network

The SDK needs outbound HTTPS to `api.anthropic.com`, or to your provider's regional endpoint when running on Amazon Bedrock or Google Cloud's Agent Platform. If your agents use [MCP servers](/docs/en/agent-sdk/mcp) or external tools, they need outbound access to those endpoints as well. For production, route outbound traffic through an egress proxy that enforces domain allowlists, injects credentials, and logs requests. See [Secure Deployment](/docs/en/agent-sdk/secure-deployment) for the full pattern.
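
The allowlist decision such a proxy makes can be sketched as an exact match on the parsed hostname. This covers only the check, not a working proxy, and `egress_allowed` and `mcp.example.com` are hypothetical.

```python
import logging
from urllib.parse import urlsplit

log = logging.getLogger("egress")

# mcp.example.com is a placeholder for your own MCP or tool endpoints.
ALLOWED_HOSTS = {"api.anthropic.com", "mcp.example.com"}


def egress_allowed(url: str) -> bool:
    """Hypothetical check: allow only HTTPS requests to listed hosts, and log each one."""
    parts = urlsplit(url)
    # hostname is lowercased and excludes any port or user:password@ prefix.
    allowed = parts.scheme == "https" and parts.hostname in ALLOWED_HOSTS
    log.info("egress host=%s allowed=%s", parts.hostname, allowed)
    return allowed
```

An exact match rejects lookalikes such as `api.anthropic.com.evil.example` that a prefix or substring check would let through.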

For inbound traffic, expose an HTTP or WebSocket port on the container. Your application handles client requests on that port and calls the SDK internally; the subprocess itself does not listen on the network.

## Handle production concerns

Work through these decisions before shipping a self-hosted agent.

### Session and state persistence

By default, the container's local disk is lost on restart, scale-down, or a move to a different node. For any session a user expects to resume, mirror the transcript to durable storage with a [`SessionStore` adapter](/docs/en/agent-sdk/session-storage). [Reference implementations](/docs/en/agent-sdk/session-storage#reference-implementations) has sample adapters for an object store, a key-value store, and a database, plus a conformance suite for testing your own.

Three things to know about how `SessionStore` behaves:

* **Transcripts only**: `SessionStore` mirrors transcripts, not `CLAUDE.md` memory files or other working-directory artifacts. Mount a shared volume or sync those separately.
* **Mirror, not replacement**: the subprocess writes to local disk first, and the SDK forwards a copy of each batch to the store. A fresh session's local transcript outlives the run; a run resumed from the store deletes its local copy at the end, so the store holds the only durable copy. See [Dual-write architecture](/docs/en/agent-sdk/session-storage#dual-write-architecture).
* **`mirror_error` messages**: when the SDK can't deliver a batch to the store, it drops the batch, emits a `{ type: "system", subtype: "mirror_error" }` message, and continues the query. Alert on these if store durability matters. See [Mirror writes are best-effort](/docs/en/agent-sdk/session-storage#mirror-writes-are-best-effort) for the retry and timeout behavior.
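
Because the query keeps running after a dropped batch, alerting has to happen while you consume the stream. A minimal sketch, assuming Python messages expose the subtype as a `subtype` attribute; `alert_on_mirror_error` and the `alert` callback are hypothetical.

```python
from collections.abc import AsyncIterator, Callable


async def alert_on_mirror_error(
    messages: AsyncIterator, alert: Callable[[object], None]
) -> AsyncIterator:
    """Hypothetical wrapper: report dropped batches and pass every message through."""
    async for message in messages:
        # Assumption: the subtype is an attribute; messages without one are skipped.
        if getattr(message, "subtype", None) == "mirror_error":
            alert(message)
        yield message
```

Wrap the `query()` stream with it and point `alert` at your metrics counter or pager.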

### Observability

To see which tools ran, how long they took, and where a session stalled, set the OpenTelemetry environment variables at the container or orchestrator level. Your `query()` calls then export spans, metrics, and log events to your collector.

The example below enables OTLP export for all three signals. `CLAUDE_CODE_ENHANCED_TELEMETRY_BETA` is required only for traces; omit it if you export metrics and logs alone.

```bash title=".env" theme={null}
CLAUDE_CODE_ENABLE_TELEMETRY=1
CLAUDE_CODE_ENHANCED_TELEMETRY_BETA=1
OTEL_TRACES_EXPORTER=otlp
OTEL_METRICS_EXPORTER=otlp
OTEL_LOGS_EXPORTER=otlp
OTEL_EXPORTER_OTLP_PROTOCOL=http/protobuf
OTEL_EXPORTER_OTLP_ENDPOINT=http://collector.example.com:4318
```
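
If a deployment script generates the container environment, it can toggle traces as one unit. The `telemetry_env` helper is hypothetical, and dropping `OTEL_TRACES_EXPORTER` along with the beta flag is an assumption of this sketch.

```python
def telemetry_env(endpoint: str, traces: bool = True) -> dict[str, str]:
    """Hypothetical helper: build the OTLP export variables for a container."""
    env = {
        "CLAUDE_CODE_ENABLE_TELEMETRY": "1",
        "OTEL_METRICS_EXPORTER": "otlp",
        "OTEL_LOGS_EXPORTER": "otlp",
        "OTEL_EXPORTER_OTLP_PROTOCOL": "http/protobuf",
        "OTEL_EXPORTER_OTLP_ENDPOINT": endpoint,
    }
    if traces:
        # The beta flag is needed only for traces; assume the exporter goes with it.
        env["CLAUDE_CODE_ENHANCED_TELEMETRY_BETA"] = "1"
        env["OTEL_TRACES_EXPORTER"] = "otlp"
    return env
```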

Prompt text and tool inputs are not included in exports by default. See [Control sensitive data in exports](/docs/en/agent-sdk/observability#control-sensitive-data-in-exports) for the opt-in flags, and [Observability](/docs/en/agent-sdk/observability) for the full signal catalog.

### Auth and secrets

Three auth concerns matter at hosting time:

* **Anthropic API**: the subprocess reads `ANTHROPIC_API_KEY` from its environment. Supply it from your secret manager, or set `ANTHROPIC_BASE_URL` to route model calls through a proxy that injects the key outside the container. See [Credential management](/docs/en/agent-sdk/secure-deployment#credential-management) for the proxy pattern and [Setup in the SDK quickstart](/docs/en/agent-sdk/quickstart#setup) for supported authentication methods.
* **Inbound**: put authentication at a gateway in front of the agent container. The agent should receive pre-authenticated requests and should not be the component that validates user tokens.
* **Outbound tools**: keep tool credentials out of the agent environment. Route outbound calls through a proxy that injects API keys after the request leaves the container. The agent makes the call; the proxy adds the credential.
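
The proxy-side step can be sketched as a header rewrite keyed on the destination host. This shows only that step, not a complete proxy. `inject_credential`, the shape of the `secrets` mapping, and the list of stripped headers are assumptions.

```python
def inject_credential(
    host: str, headers: dict[str, str], secrets: dict[str, tuple[str, str]]
) -> dict[str, str]:
    """Hypothetical proxy step: swap agent-supplied auth for the real credential."""
    if host not in secrets:
        raise PermissionError(f"no credential configured for {host}")
    name, value = secrets[host]  # assumed shape: (header name, header value)
    # Header names are case-insensitive, so compare them in lowercase.
    stripped = {"authorization", "x-api-key", name.lower()}
    clean = {k: v for k, v in headers.items() if k.lower() not in stripped}
    return {**clean, name: value}
```

Keying on the host means a credential is only ever attached to requests bound for the service it belongs to.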

### Scaling and concurrency

Each session runs in its own subprocess, so concurrency on a host is bounded by how many subprocesses its RAM can hold.

Size each host with this formula, rounding down to a whole number of agents:

```text theme={null}
agents per host = (host RAM - overhead) / (per-session RAM ceiling)
```

To measure the per-session ceiling, run a representative session to your target length under your expected tool load and record its peak resident set size (RSS).
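
As a worked example of the formula, assume a 16 GiB host, 2 GiB of overhead, and a measured ceiling of 1.5 GiB per session. All three numbers and the `agents_per_host` name are hypothetical.

```python
def agents_per_host(host_mib: int, overhead_mib: int, ceiling_mib: int) -> int:
    """Hypothetical helper: whole sessions that fit in the RAM left after overhead."""
    # Floor division drops the partial session; max() guards an undersized host.
    return max(0, (host_mib - overhead_mib) // ceiling_mib)


# Made-up measurements in MiB: (16384 - 2048) / 1536 is about 9.33.
limit = agents_per_host(host_mib=16384, overhead_mib=2048, ceiling_mib=1536)
print(limit)  # prints 9
```

To enforce the result, one option is to hold an `asyncio.Semaphore(limit)` for the lifetime of each session so extra requests queue instead of exhausting memory.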

To scale long-running sessions across hosts, run a pool of containers behind a load balancer and pin each session to one container using consistent hashing on `sessionId`. Requests for a pinned session keep reaching the same container, and therefore the same running subprocess, until the session is evicted or the container restarts.
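
Many load balancers offer consistent hashing as a setting. To show the idea, here is a minimal hash ring with virtual nodes. The `HashRing` class, the SHA-256 choice, and the replica count are assumptions for illustration.

```python
import bisect
import hashlib


def _point(key: str) -> int:
    """Map a key to a stable 64-bit position on the ring."""
    return int.from_bytes(hashlib.sha256(key.encode()).digest()[:8], "big")


class HashRing:
    """Hypothetical router: pins each session ID to one container."""

    def __init__(self, containers: list[str], replicas: int = 100):
        # Several points per container spread sessions more evenly.
        ring = sorted(
            (_point(f"{name}#{i}"), name) for name in containers for i in range(replicas)
        )
        self._points = [point for point, _ in ring]
        self._owners = [name for _, name in ring]

    def route(self, session_id: str) -> str:
        # Take the next point clockwise, wrapping past the end of the ring.
        index = bisect.bisect(self._points, _point(session_id)) % len(self._points)
        return self._owners[index]
```

Removing a container moves only the sessions it owned, whereas a plain `hash % N` scheme would remap most sessions away from their running subprocesses.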

### Cost

Anthropic token cost typically exceeds container infrastructure cost by an order of magnitude or more. A minimally provisioned container costs roughly \$0.05 per hour, while a single long agent session can cost dollars in tokens. See [Cost tracking](/docs/en/agent-sdk/cost-tracking) for per-session token accounting.
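
To check the ratio for your own workload, divide token spend by container time. This sketch uses the \$0.05 hourly figure; the two-hour session, the \$3 of tokens, and the `token_to_container_ratio` name are hypothetical.

```python
def token_to_container_ratio(
    token_usd: float, hours: float, container_usd_per_hour: float = 0.05
) -> float:
    """Hypothetical helper: token spend as a multiple of container spend."""
    return token_usd / (hours * container_usd_per_hour)


# Made-up session: $3.00 of tokens against 2 hours * $0.05 = $0.10 of container time.
ratio = token_to_container_ratio(token_usd=3.00, hours=2)
print(f"{ratio:.0f}x")  # prints 30x
```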

### Multi-tenant isolation

By default, the SDK reads settings and `CLAUDE.md` memory files from the filesystem. In a shared container that serves multiple tenants, those files can leak one tenant's context into another tenant's session.

To isolate tenants inside a shared container, do the following:

* Pass `settingSources: []` in TypeScript or `setting_sources=[]` in Python to skip user, project, and local settings.
* Set `CLAUDE_CODE_DISABLE_AUTO_MEMORY=1` in `env`. [Auto memory](/docs/en/memory#auto-memory) at `~/.claude/projects/<project>/memory/` loads into the system prompt regardless of `settingSources`. See [What settingSources does not control](/docs/en/agent-sdk/claude-code-features#what-settingsources-does-not-control) for the other inputs that load unconditionally.
* Point `CLAUDE_CONFIG_DIR` at a per-tenant directory so tenants do not share the `~/.claude.json` global config. When each config directory serves one working directory and you don't pass a [`SessionStore`](/docs/en/agent-sdk/session-storage), you can also set [`CLAUDE_CODE_PROJECT_DIR_NAME`](/docs/en/sessions#name-the-project-directory-yourself) in `env` to keep the transcript paths under it short. That variable requires TypeScript Agent SDK v0.3.234 or later, or Python Agent SDK v0.2.140 or later.
* Use a per-tenant working directory. Pass `cwd` explicitly on every `query()` call.
* If you pass a `SessionStore`, give each tenant its own storage location, such as a separate key prefix in your adapter.
* Apply per-tenant egress rules at your proxy, such as distinct outbound IPs, credentials, or domain allowlists, so a compromised tenant cannot exfiltrate data via another tenant's outbound policy.

The example below applies the settings, auto memory, config directory, and working directory options together. Construct `tenantDir` and `configDir` so each tenant gets a path no other tenant can read. In TypeScript, `env` replaces the subprocess environment, so spread `...process.env` to keep inherited variables like `PATH` and `ANTHROPIC_API_KEY`. In Python, `env` is merged on top of the inherited environment.

```typescript TypeScript theme={null}
import { query } from "@anthropic-ai/claude-agent-sdk";

declare const prompt: string;
declare const tenantDir: string;
declare const configDir: string;

for await (const message of query({
  prompt,
  options: {
    cwd: tenantDir,
    settingSources: [],
    env: {
      ...process.env,
      CLAUDE_CONFIG_DIR: configDir,
      CLAUDE_CODE_DISABLE_AUTO_MEMORY: "1",
    },
  },
})) {
  // ...
}
```

```python Python theme={null}
from claude_agent_sdk import query, ClaudeAgentOptions
import asyncio

prompt: str = ...
tenant_dir: str = ...
config_dir: str = ...


async def main():
    async for message in query(
        prompt=prompt,
        options=ClaudeAgentOptions(
            cwd=tenant_dir,
            setting_sources=[],
            env={
                "CLAUDE_CONFIG_DIR": config_dir,
                "CLAUDE_CODE_DISABLE_AUTO_MEMORY": "1",
            },
        ),
    ):
        ...


asyncio.run(main())
```
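
One way to construct `tenant_dir` and `config_dir` is to validate the tenant ID before it becomes part of a path. The `tenant_paths` helper, the ID format, and the `work` and `config` subdirectory names are assumptions.

```python
import re
from pathlib import Path

# Assumed ID format. It excludes "/" and ".", so an ID can't escape the root.
TENANT_ID = re.compile(r"[a-z0-9][a-z0-9-]{0,62}")


def tenant_paths(root: Path, tenant_id: str) -> tuple[str, str]:
    """Hypothetical helper: create and return (tenant_dir, config_dir)."""
    if not TENANT_ID.fullmatch(tenant_id):
        raise ValueError(f"invalid tenant ID: {tenant_id!r}")
    base = root / tenant_id
    base.mkdir(mode=0o700, parents=True, exist_ok=True)  # owner-only when created
    tenant_dir, config_dir = base / "work", base / "config"
    for path in (tenant_dir, config_dir):
        path.mkdir(mode=0o700, exist_ok=True)
    return str(tenant_dir), str(config_dir)
```

Mode `0o700` only separates different OS users. If every subprocess runs as the same user, tenants can still read each other's directories unless you add per-tenant users or a sandbox.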

#### When each tenant supplies its own API key

A session can run on one of your credentials instead of the tenant's API key. This can happen when the tenant's key is empty or whitespace-only, or when a credential such as `ANTHROPIC_AUTH_TOKEN` ranks higher in [authentication precedence](/docs/en/authentication#authentication-precedence). To guard against a session using your credentials, do the following:

* Refuse a blank key before you call `query()`.
* Set `ANTHROPIC_API_KEY` to the tenant's key in the `env` option. In TypeScript, set it after the `...process.env` spread.
* Keep your own credentials out of the container, including saved logins and credentials in [managed settings](/docs/en/managed-settings).
* Keep provider variables such as `CLAUDE_CODE_USE_BEDROCK` out of the container too, because they override even a valid tenant key.
* If a proxy adds your key to requests, turn that off for tenant sessions.
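
The environment-related steps can be sketched as a guard that runs before `query()`. `tenant_key_env` is a hypothetical helper, and its blocklist holds only the two variables named here, so treat it as incomplete. It can't detect saved logins, managed settings, or proxy behavior.

```python
from collections.abc import Mapping

# Not exhaustive: extend from the authentication precedence list.
OVERRIDING_VARS = ("ANTHROPIC_AUTH_TOKEN", "CLAUDE_CODE_USE_BEDROCK")


def tenant_key_env(tenant_key: str, inherited: Mapping[str, str]) -> dict[str, str]:
    """Hypothetical guard: return env overrides, or refuse to start the session."""
    if not tenant_key.strip():
        raise ValueError("tenant API key is blank")
    present = [name for name in OVERRIDING_VARS if name in inherited]
    if present:
        # Python merges env on top of the inherited environment, so omitting
        # these from the override would not remove them.
        raise RuntimeError(f"remove from the container environment: {present}")
    return {"ANTHROPIC_API_KEY": tenant_key}
```

Call it as `tenant_key_env(key, os.environ)` and merge the result into the `env` option.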

## Known limitations

Plan around these in your deployment design.

| Limitation | What to do |
| - | - |
| No top-level session timeout | Set `maxTurns` in TypeScript or `max_turns` in Python to bound how many [turns](/docs/en/agent-sdk/agent-loop#turns-and-messages) the agent takes before stopping. |
| Memory growth over long sessions | Cap session length or recycle subprocesses periodically. See [Scaling and concurrency](#scaling-and-concurrency). |
| Large parallel-subagent fanouts can hit rate limits | Break work into smaller batches rather than issuing one wide dispatch. |
| No per-subagent wall-clock deadline | Cap each [subagent](/docs/en/agent-sdk/subagents) with `maxTurns` in its `AgentDefinition`. `CLAUDE_ASYNC_AGENT_STALL_TIMEOUT_MS` sets a stall watchdog that fires when a subagent stops producing output; it isn't a total-runtime deadline. |
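
If you need a wall-clock bound on a whole session, you can impose one from your application. This is a sketch around a hypothetical `collect_with_deadline` helper. It assumes the stream is an async generator, and it does not guarantee that the CLI subprocess exits on cancellation, so verify that for your SDK version.

```python
import asyncio
from collections.abc import AsyncGenerator


async def collect_with_deadline(
    messages: AsyncGenerator, seconds: float
) -> tuple[list, bool]:
    """Hypothetical helper: return (messages received, whether time ran out)."""
    collected = []

    async def drain():
        try:
            async for message in messages:
                collected.append(message)
        finally:
            await messages.aclose()  # assumption: lets the stream run its cleanup

    try:
        await asyncio.wait_for(drain(), timeout=seconds)
    except asyncio.TimeoutError:
        return collected, True  # keep the partial output
    return collected, False
```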

## Troubleshoot deployment failures

Use this section when an agent that works on your machine fails in a deployed service. Each item below names a failure and links the entry that covers it:

* **CLI not found at service start**: in Python, a container or service manager runs your application with a different `PATH` than your shell, so an install that works locally isn't visible to the process. In TypeScript, the image build skipped the SDK's optional dependencies, or `pathToClaudeCodeExecutable` points at a file that doesn't exist in the image. See [Claude Code not found](/docs/en/agent-sdk/troubleshooting#clinotfounderror-claude-code-not-found).
* **CLI present in the image but won't launch**: Claude Code can't start from a binary that doesn't match the container's architecture or libc, or from a file that lost its execute permission in the image build. See [Failed to start Claude Code](/docs/en/agent-sdk/troubleshooting#cliconnectionerror-failed-to-start-claude-code).
* **Claude Code process exits mid-run**: the error your application receives depends on the SDK language and on whether the CLI reported an error result first. The entries under [CLI process exit](/docs/en/agent-sdk/troubleshooting#cli-process-exit) cover each message.
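
A preflight check run inside the image can tell the first two failures apart. `diagnose_cli` is a hypothetical helper that does not reproduce the SDK's own binary lookup, so pass it the path your deployment uses. It assumes the binary accepts `--version`.

```python
import os
import shutil
import subprocess


def diagnose_cli(cli: str = "claude") -> str:
    """Hypothetical preflight: report why a CLI binary can't start, or "ok"."""
    if os.sep not in cli:  # a bare name is resolved against this process's PATH
        found = shutil.which(cli)
        if found is None:
            return f"not found on PATH: {os.environ.get('PATH', '')}"
        cli = found
    if not os.path.isfile(cli):
        return f"missing: {cli}"
    if not os.access(cli, os.X_OK):
        return f"not executable: {cli}"
    try:
        # Launching it surfaces architecture and libc mismatches.
        subprocess.run([cli, "--version"], check=True, capture_output=True, timeout=30)
    except (OSError, subprocess.SubprocessError) as exc:
        return f"failed to launch: {exc}"
    return "ok"
```

Run it as the same user and with the same environment as the service, since a different `PATH` is one of the causes you're checking for.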

## Next steps

* [Hosting cookbook](https://github.com/anthropics/claude-cookbooks/blob/main/claude_agent_sdk/07_Hosting_the_agent.ipynb): notebook walkthrough with [deployable code](https://github.com/anthropics/claude-cookbooks/tree/main/claude_agent_sdk/hosting) for Docker, Modal, and Kubernetes.
* [Session storage](/docs/en/agent-sdk/session-storage): persist transcripts across hosts with a `SessionStore` adapter.
* [Observability](/docs/en/agent-sdk/observability): export OpenTelemetry traces, metrics, and logs to your collector.
* [Secure deployment](/docs/en/agent-sdk/secure-deployment): network controls, credential management, and isolation hardening.
* [Cost tracking](/docs/en/agent-sdk/cost-tracking): per-session token and cost accounting.