# Connect to external tools with MCP
Source: https://code.claude.com/docs/en/agent-sdk/mcp

Configure MCP servers to extend your agent with external tools. Covers transport types, tool search for large tool sets, authentication, and error handling.

The [Model Context Protocol (MCP)](https://modelcontextprotocol.io/docs/getting-started/intro) is an open standard for connecting AI agents to external tools and data sources. With MCP, your agent can query databases, integrate with APIs like Slack and GitHub, and connect to other services without writing custom tool implementations.

MCP servers can run as local processes, connect over HTTP, or execute directly within your SDK application.

> [!NOTE]
>
> This page covers MCP configuration for the Agent SDK. To add MCP servers to the Claude Code CLI so they load in every project, see [MCP installation scopes](/docs/en/mcp#mcp-installation-scopes).

## Quickstart

This example connects to the [Claude Code documentation](https://code.claude.com/docs) MCP server using [HTTP transport](#http%2Fsse-servers) and uses [`allowedTools`](#allow-mcp-tools) with a wildcard to permit all tools from the server.

```typescript TypeScript theme={null}
import { query } from "@anthropic-ai/claude-agent-sdk";

for await (const message of query({
  prompt: "Use the docs MCP server to explain what hooks are in Claude Code",
  options: {
    mcpServers: {
      "claude-code-docs": {
        type: "http",
        url: "https://code.claude.com/docs/mcp"
      }
    },
    allowedTools: ["mcp__claude-code-docs__*"]
  }
})) {
  if (message.type === "result" && message.subtype === "success") {
    console.log(message.result);
  }
}
```

```python Python theme={null}
import asyncio
from claude_agent_sdk import query, ClaudeAgentOptions, ResultMessage


async def main():
    options = ClaudeAgentOptions(
        mcp_servers={
            "claude-code-docs": {
                "type": "http",
                "url": "https://code.claude.com/docs/mcp",
            }
        },
        allowed_tools=["mcp__claude-code-docs__*"],
    )

    async for message in query(
        prompt="Use the docs MCP server to explain what hooks are in Claude Code",
        options=options,
    ):
        if isinstance(message, ResultMessage) and message.subtype == "success":
            print(message.result)


asyncio.run(main())
```

The agent connects to the documentation server, searches for information about hooks, and returns the results.

## Add an MCP server

You can configure MCP servers in code when calling `query()`, or in a `.mcp.json` file loaded via [`settingSources`](#add-a-server-from-a-config-file).

### Add a server in code

Pass MCP servers directly in the `mcpServers` option. The example below starts a local filesystem MCP server. The path in `args` has to exist for the server to start.

Replace `/Users/me/projects` with your session's [working directory](/docs/en/agent-sdk/configuration#set-the-working-directory):

```typescript TypeScript theme={null}
import { query } from "@anthropic-ai/claude-agent-sdk";

for await (const message of query({
  prompt: "List files in my project",
  options: {
    mcpServers: {
      filesystem: {
        command: "npx",
        args: ["-y", "@modelcontextprotocol/server-filesystem", "/Users/me/projects"]
      }
    },
    allowedTools: ["mcp__filesystem__*"]
  }
})) {
  if (message.type === "result" && message.subtype === "success") {
    console.log(message.result);
  }
}
```

```python Python theme={null}
import asyncio
from claude_agent_sdk import query, ClaudeAgentOptions, ResultMessage


async def main():
    options = ClaudeAgentOptions(
        mcp_servers={
            "filesystem": {
                "command": "npx",
                "args": [
                    "-y",
                    "@modelcontextprotocol/server-filesystem",
                    "/Users/me/projects",
                ],
            }
        },
        allowed_tools=["mcp__filesystem__*"],
    )

    async for message in query(prompt="List files in my project", options=options):
        if isinstance(message, ResultMessage) and message.subtype == "success":
            print(message.result)


asyncio.run(main())
```

### Add a server from a config file

Create a `.mcp.json` file at your project root. The file loads when the `project` setting source is enabled, which is the case with default `query()` options. If you set `settingSources` explicitly, include `"project"` so the file loads. Replace `/Users/me/projects` with a directory on your machine:

```json theme={null}
{
  "mcpServers": {
    "filesystem": {
      "command": "npx",
      "args": ["-y", "@modelcontextprotocol/server-filesystem", "/Users/me/projects"]
    }
  }
}
```
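
If you generate this file from a setup script, you can check the directory first, since the filesystem server can't start without it. The sketch below merges the same entry into an existing `.mcp.json`. `write_filesystem_config` is a hypothetical helper, not part of the SDK:

```python
import json
from pathlib import Path


def write_filesystem_config(project_root: Path, served_dir: Path) -> Path:
    """Hypothetical helper: add a filesystem server entry to .mcp.json."""
    if not served_dir.is_dir():
        # The server can't start if the path in args doesn't exist.
        raise NotADirectoryError(f"{served_dir} is not a directory")

    config_path = project_root / ".mcp.json"
    # Keep any servers that are already configured in the file.
    config = json.loads(config_path.read_text()) if config_path.exists() else {}
    config.setdefault("mcpServers", {})["filesystem"] = {
        "command": "npx",
        "args": [
            "-y",
            "@modelcontextprotocol/server-filesystem",
            str(served_dir.resolve()),
        ],
    }
    config_path.write_text(json.dumps(config, indent=2) + "\n")
    return config_path
```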

## Connection timing

Your MCP servers start connecting when the session starts, and the first turn waits for some of them so Claude can use their tools right away.

The following table shows how long the first turn waits for servers from `options.mcpServers`, plugins, and settings files:

| Server | How long the first turn waits |
| :- | :- |
| HTTP or SSE server with a [cached tool list](/docs/en/mcp#server-status-detail) | No wait. The first turn starts with the cached tools |
| Any other server that provides your [`permissionPromptToolName`](/docs/en/agent-sdk/typescript#options) tool | Up to the [`MCP_TIMEOUT`](/docs/en/env-vars) value, 30 seconds by default |
| Any other stdio, HTTP, or SSE server in `options.mcpServers` | Until the server connects or fails. The connection [times out](#connection-timeouts) after `MCP_TIMEOUT` |
| In-process [SDK server](#sdk-mcp-servers) in `options.mcpServers` | Until the server connects and lists its tools. Each connect attempt times out after `MCP_TIMEOUT` |
| Any other server from a plugin or a [settings file](#add-a-server-from-a-config-file) such as `.mcp.json`, when `options.mcpServers` has a stdio, HTTP, or SSE server | Up to `MCP_TIMEOUT` |
| Any other server from a plugin or a settings file, when you turn [tool search](/docs/en/agent-sdk/tool-search#configure-tool-search) off, your model lacks it, or you set `ANTHROPIC_BASE_URL` to a [gateway](/docs/en/mcp#tool-search-through-a-gateway) and leave `ENABLE_TOOL_SEARCH` unset | Up to 2 seconds |
| Any other server from a plugin or a settings file | Up to 2 seconds for a [named server](#named-servers) or one that sets [`alwaysLoad: true`](#make-startup-wait-for-servers), and no wait for other servers |

A server that's still connecting when the first turn starts shows a `pending` status in the [init message](#error-handling). It keeps connecting in the background, and Claude can [use the server's tools](/docs/en/mcp#tool-availability) once it connects.
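
To estimate the wait for your own setup, you can read the table as a sequence of checks. The following is a minimal model, assuming the rows apply top to bottom and the first match wins. `Server`, its fields, and `first_turn_wait_cap_ms` are hypothetical names for illustration, not SDK types:

```python
from dataclasses import dataclass


@dataclass
class Server:
    """Hypothetical description of one configured MCP server."""

    transport: str  # "stdio", "http", "sse", or "sdk"
    in_options: bool  # True if passed in options.mcpServers
    cached_tools: bool = False
    permission_prompt: bool = False  # provides the permissionPromptToolName tool
    named_or_always_load: bool = False


def first_turn_wait_cap_ms(
    server: Server,
    options_has_external: bool,  # options.mcpServers has a stdio, HTTP, or SSE server
    tool_search_active: bool,
    mcp_timeout_ms: int = 30_000,
) -> int:
    """Upper bound on the first-turn wait, assuming the first matching row wins."""
    if server.transport in ("http", "sse") and server.cached_tools:
        return 0
    if server.permission_prompt or server.in_options:
        # For an SDK server, this bound applies per connect attempt.
        return mcp_timeout_ms
    # The remaining rows cover servers from plugins and settings files.
    if options_has_external:
        return mcp_timeout_ms
    if not tool_search_active:
        return 2_000
    return 2_000 if server.named_or_always_load else 0
```

Under this reading, adding one stdio server to `options.mcpServers` raises the bound for your `.mcp.json` servers from at most 2 seconds to `MCP_TIMEOUT`.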

### Named servers

You name a server by listing any of its tools, such as `mcp__github__list_issues` or `mcp__github__*`, in [`allowedTools`](#allow-mcp-tools) or in a `permissions.allow` rule in the `settings` option. An [`mcp_tool` hook](/docs/en/hooks#mcp-tool-hook-fields) also names the server it calls when you configure it on a prompt-submission, tool-use, permission, subagent, task, elicitation, or worktree event. Before v2.1.284, naming a server had no effect on the first-turn wait.
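
As a rough check of which servers your rules name, you can extract the server segment from each entry. This sketch covers only tool rules, not hooks, and assumes server names don't contain `__`. `named_servers` is a hypothetical helper:

```python
def named_servers(rules: list[str]) -> set[str]:
    """Hypothetical helper: return the server names that MCP tool rules mention."""
    names = set()
    for rule in rules:
        # Assumption: the server name itself contains no "__".
        parts = rule.split("__", 2)
        if len(parts) == 3 and parts[0] == "mcp":
            names.add(parts[1])
    return names


print(sorted(named_servers(["mcp__github__list_issues", "mcp__db__*", "Read"])))
# ['db', 'github']
```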

### Set the first-turn wait yourself

To lengthen or shorten the first-turn wait, set the `CLAUDE_CODE_MCP_STARTUP_WAIT_MS` environment variable in the [`env` option](/docs/en/agent-sdk/configuration#set-environment-variables), for example `CLAUDE_CODE_MCP_STARTUP_WAIT_MS: "5000"`. This variable requires Claude Code v2.1.274 or later.

The first turn then waits up to that many milliseconds for stdio, HTTP, and SSE servers that are still connecting, wherever you configured them. Set the variable to `0` to skip that wait.

Three waits apply whatever value you set, including `0`:

* **A `permissionPromptToolName` server**: up to `MCP_TIMEOUT`.
* **An in-process [SDK server](#sdk-mcp-servers)**: up to `MCP_TIMEOUT` per connect attempt.
* **A still-connecting [named server](#named-servers)**: up to 2 seconds or the value you set, whichever is longer, so a value below `2000` doesn't shorten its wait.
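
These exceptions can be sketched as a small function. The `kind` labels and `wait_cap_ms` are hypothetical, and the sketch assumes a named server waits for the larger of your value and 2 seconds:

```python
NAMED_SERVER_FLOOR_MS = 2_000


def wait_cap_ms(kind: str, startup_wait_ms: int, mcp_timeout_ms: int = 30_000) -> int:
    """Hypothetical model of the wait once CLAUDE_CODE_MCP_STARTUP_WAIT_MS is set."""
    if kind in ("permission_prompt", "sdk"):
        # The variable doesn't affect these; SDK servers get this cap per attempt.
        return mcp_timeout_ms
    if kind == "named":
        # Assumption: the 2-second wait acts as a floor under your value.
        return max(startup_wait_ms, NAMED_SERVER_FLOOR_MS)
    return startup_wait_ms


print(wait_cap_ms("named", 0), wait_cap_ms("named", 5_000), wait_cap_ms("other", 0))
# 2000 5000 0
```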

### Make startup wait for servers

Two settings make startup itself wait, before Claude Code sends the init message:

* **[`MCP_CONNECTION_NONBLOCKING`](/docs/en/env-vars) set to `0`**: startup waits for the whole connection batch, up to 5 seconds by default. Set [`MCP_CONNECT_TIMEOUT_MS`](/docs/en/env-vars), in milliseconds, to change that cap. Servers still pending at the cap keep connecting in the background.
* **`alwaysLoad: true` on a server's config**: startup waits up to the same cap for that server's tools, so the first turn has their full schemas, [exempt from tool search deferral](/docs/en/mcp#exempt-a-server-from-deferral). A remote server with a cached tool list supplies them without connecting or holding startup.

The init message reports each server's status as of the moment Claude Code sends it.
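
The sketch below builds values for both settings. The two helper names are hypothetical, and it assumes you pass the variables through the `env` option and place the flagged server config in a settings file such as `.mcp.json`:

```python
from typing import Optional


def blocking_startup_env(cap_ms: Optional[int] = None) -> dict[str, str]:
    """Hypothetical helper: variables that make startup wait for all servers."""
    env = {"MCP_CONNECTION_NONBLOCKING": "0"}
    if cap_ms is not None:
        # Environment values are strings. Omit this to keep the 5-second default.
        env["MCP_CONNECT_TIMEOUT_MS"] = str(cap_ms)
    return env


def always_load(server: dict) -> dict:
    """Hypothetical helper: return a copy of a server config with alwaysLoad set."""
    return {**server, "alwaysLoad": True}
```

Blocking on the whole batch delays startup for every slow server, so `alwaysLoad` may be the narrower choice when the first turn depends on only one of them.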

## Allow MCP tools

MCP tools require explicit permission before Claude can use them. Without permission, Claude can see the tools but can't call them.

### Tool naming convention

MCP tools are named `mcp__<server-name>__<tool-name>`, where `<server-name>` is the name you register the server under, such as its key in `mcpServers`.

Characters in the server name such as `.` and spaces are replaced by `_`. This table shows the full name of a `list_issues` tool for two server keys:

| Key in `mcpServers` | Full tool name |
| :- | :- |
| `github` | `mcp__github__list_issues` |
| `my.server` | `mcp__my_server__list_issues` |

Use the full tool names in `allowedTools` and in [MCP permission rules](/docs/en/permissions#mcp). For a server that a [plugin](/docs/en/agent-sdk/plugins) provides, `<server-name>` takes the [plugin-scoped form](/docs/en/mcp#plugin-provided-mcp-servers) and starts with `plugin_`.
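
If you build `allowedTools` from your server keys, a small function can apply the convention. `mcp_tool_name` is a hypothetical helper. It assumes every character other than letters, digits, `_`, and `-` becomes `_`, which matches the examples on this page but may not be the exact rule, so compare the result with the `tools` array in the init message:

```python
import re


def mcp_tool_name(server_key: str, tool_name: str) -> str:
    """Hypothetical helper: build the full name of an MCP tool."""
    # Assumption: only letters, digits, "_", and "-" are kept as-is.
    server_name = re.sub(r"[^A-Za-z0-9_-]", "_", server_key)
    return f"mcp__{server_name}__{tool_name}"


print(mcp_tool_name("my.server", "list_issues"))
# mcp__my_server__list_issues
```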

### Auto-approve with allowedTools

Use `allowedTools` to auto-approve specific MCP tools:

```typescript TypeScript hidelines={1,-1} theme={null}
const _ = {
  options: {
    mcpServers: {
      // your servers
    },
    allowedTools: [
      "mcp__github__*", // All tools from the github server
      "mcp__db__query", // Only the query tool from db server
      "mcp__slack__send_message" // Only send_message from slack server
    ]
  }
};
```

```python Python theme={null}
from claude_agent_sdk import ClaudeAgentOptions

options = ClaudeAgentOptions(
    mcp_servers={
        # your servers
    },
    allowed_tools=[
        "mcp__github__*",  # All tools from the github server
        "mcp__db__query",  # Only the query tool from db server
        "mcp__slack__send_message",  # Only send_message from slack server
    ],
)
```

Wildcards (`*`) let you allow all tools from a server without listing each one individually.
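
To preview which tools a list of rules covers, you can approximate the match locally. `is_allowed` is a hypothetical helper that handles two rule forms, an exact name and a glob after a literal `mcp__<server>__` prefix. It doesn't model deny rules or permission modes:

```python
from fnmatch import fnmatchcase


def is_allowed(tool_name: str, allowed_tools: list[str]) -> bool:
    """Hypothetical helper: approximate allowedTools matching for MCP tools."""
    for rule in allowed_tools:
        if "*" in rule:
            # Globs count only after a literal mcp__<server>__ prefix, so "mcp__*" approves nothing.
            parts = rule.split("__", 2)
            anchored = len(parts) == 3 and parts[0] == "mcp" and "*" not in parts[1]
            if anchored and fnmatchcase(tool_name, rule):
                return True
        elif rule == tool_name:
            return True
    return False


rules = ["mcp__github__*", "mcp__db__query"]
print(is_allowed("mcp__github__list_issues", rules))  # True
print(is_allowed("mcp__slack__send_message", rules))  # False
```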

> [!NOTE]
>
> **Prefer `allowedTools` over permission modes for MCP access.** `permissionMode: "acceptEdits"` does not auto-approve MCP tools (only file edits and filesystem Bash commands). `permissionMode: "bypassPermissions"` does auto-approve MCP tools but also disables most other safety prompts, which is broader than necessary; see [How permissions are evaluated](/docs/en/agent-sdk/permissions#how-permissions-are-evaluated) for the prompts that remain. A wildcard in `allowedTools` grants access to one MCP server's tools and nothing more. See [Permission modes](/docs/en/agent-sdk/permissions#permission-modes) for a full comparison.

### Discover available tools

To see what tools an MCP server provides, check the server's documentation or inspect the `tools` array in the `system` init message. MCP tool names start with `mcp__`.

Claude Code emits the init message after the [first-turn connection wait](#connection-timing) for servers passed in `options.mcpServers`. The `tools` array lists the `mcp__` tools of each server that has connected by then, plus those of servers with a [cached tool list](#connection-timing). Tools of any other server that hasn't connected are absent; see [Error handling](#error-handling) for reading each server's status.

This filter prints the MCP tool names:

```typescript TypeScript theme={null}
import { query } from "@anthropic-ai/claude-agent-sdk";

const options = {
  mcpServers: {
    // your servers
  },
};

for await (const message of query({ prompt: "...", options })) {
  if (message.type === "system" && message.subtype === "init") {
    const mcpTools = message.tools.filter((name) => name.startsWith("mcp__"));
    console.log("Available MCP tools:", mcpTools);
  }
}
```

```python Python theme={null}
import asyncio
from claude_agent_sdk import query, ClaudeAgentOptions, SystemMessage


async def main():
    options = ClaudeAgentOptions(
        mcp_servers={
            # your servers
        },
    )
    async for message in query(prompt="...", options=options):
        if isinstance(message, SystemMessage) and message.subtype == "init":
            mcp_tools = [t for t in message.data.get("tools", []) if t.startswith("mcp__")]
            print("Available MCP tools:", mcp_tools)


asyncio.run(main())
```

You can also ask Claude to list the tools available from a server.

## Transport types

MCP servers communicate with your agent using different transport protocols. Check the server's documentation to see which transport it supports:

* If the docs give you a **command to run** (like `npx @modelcontextprotocol/server-filesystem`), use stdio
* If the docs give you a **URL**, use HTTP or SSE
* If you're building your own tools in code, use an SDK MCP server
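
The first two rules can be sketched as a function that turns the command or URL from a server's docs into a config entry. `server_config` and its `sse` flag are hypothetical, and the sketch assumes HTTP for a URL unless the docs say SSE:

```python
import shlex


def server_config(hint: str, sse: bool = False) -> dict:
    """Hypothetical helper: map a documented command or URL to a server config."""
    if hint.startswith(("http://", "https://")):
        # Assumption: a URL uses HTTP unless the caller asks for SSE.
        return {"type": "sse" if sse else "http", "url": hint}
    # Anything else is treated as a command line for a stdio server.
    command, *args = shlex.split(hint)
    return {"command": command, "args": args}


print(server_config("npx @modelcontextprotocol/server-filesystem"))
# {'command': 'npx', 'args': ['@modelcontextprotocol/server-filesystem']}
```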

### stdio servers

stdio servers are local processes that communicate via stdin/stdout. Use this transport for MCP servers you run on the same machine. For the `.mcp.json` form, use the fields shown in [Add a server from a config file](#add-a-server-from-a-config-file). In code, pass the command and its arguments. Replace `/Users/me/projects` with a directory on your machine:

```typescript TypeScript hidelines={1,-1} theme={null}
const _ = {
  options: {
    mcpServers: {
      filesystem: {
        command: "npx",
        args: ["-y", "@modelcontextprotocol/server-filesystem", "/Users/me/projects"]
      }
    },
    allowedTools: ["mcp__filesystem__read_file", "mcp__filesystem__list_directory"]
  }
};
```

```python Python theme={null}
from claude_agent_sdk import ClaudeAgentOptions

options = ClaudeAgentOptions(
    mcp_servers={
        "filesystem": {
            "command": "npx",
            "args": [
                "-y",
                "@modelcontextprotocol/server-filesystem",
                "/Users/me/projects",
            ],
        }
    },
    allowed_tools=["mcp__filesystem__read_file", "mcp__filesystem__list_directory"],
)
```

### HTTP/SSE servers

Use HTTP or SSE for cloud-hosted MCP servers and remote APIs. For the `.mcp.json` form, use the same fields as the example at [HTTP headers for remote servers](#http-headers-for-remote-servers), with `"type": "sse"` for an SSE server. In code, pass the server's URL:

```typescript TypeScript hidelines={1,-1} theme={null}
const _ = {
  options: {
    mcpServers: {
      "remote-api": {
        type: "sse",
        url: "https://api.example.com/mcp/sse",
        headers: {
          Authorization: `Bearer ${process.env.API_TOKEN}`
        }
      }
    },
    allowedTools: ["mcp__remote-api__*"]
  }
};
```

```python Python theme={null}
import os
from claude_agent_sdk import ClaudeAgentOptions

options = ClaudeAgentOptions(
    mcp_servers={
        "remote-api": {
            "type": "sse",
            "url": "https://api.example.com/mcp/sse",
            "headers": {"Authorization": f"Bearer {os.environ['API_TOKEN']}"},
        }
    },
    allowed_tools=["mcp__remote-api__*"],
)
```

For the streamable HTTP transport, use `"type": "http"` instead. In `.mcp.json` and other JSON config files, `"streamable-http"` is accepted as an alias for `"http"`. The SDKs' `McpHttpServerConfig` type declares only `"http"`, so use `"http"` for servers you pass in code.
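
If you read server entries from a JSON file and pass them in code yourself, you may want to rewrite the alias first. `servers_for_code` is a hypothetical helper, and it leaves `${VAR}` placeholders unexpanded:

```python
import json


def servers_for_code(config_text: str) -> dict:
    """Hypothetical helper: rewrite the streamable-http alias to http."""
    servers = json.loads(config_text)["mcpServers"]
    return {
        # Copy the entry only when its type needs rewriting.
        name: ({**cfg, "type": "http"} if cfg.get("type") == "streamable-http" else cfg)
        for name, cfg in servers.items()
    }
```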

### SDK MCP servers

Define custom tools directly in your application code instead of running a separate server process. See the [custom tools guide](/docs/en/agent-sdk/custom-tools) for implementation details.
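
The following minimal sketch registers one in-process tool. The `calculator` server, the `add` tool, and both function names are hypothetical. It assumes the Python SDK's `tool` and `create_sdk_mcp_server` helpers take the arguments shown, so check the guide for the current signatures:

```python
from typing import Any


async def add_numbers(args: dict[str, Any]) -> dict[str, Any]:
    """Hypothetical tool handler: return the sum as a text content block."""
    total = args["a"] + args["b"]
    return {"content": [{"type": "text", "text": str(total)}]}


def build_options():
    # Imported here so the handler can be tested without the SDK installed.
    from claude_agent_sdk import ClaudeAgentOptions, create_sdk_mcp_server, tool

    # Assumption: tool() takes a name, a description, and an input schema.
    add_tool = tool("add", "Add two numbers", {"a": float, "b": float})(add_numbers)
    server = create_sdk_mcp_server(name="calculator", version="1.0.0", tools=[add_tool])
    return ClaudeAgentOptions(
        mcp_servers={"calculator": server},
        allowed_tools=["mcp__calculator__add"],
    )
```

The tool follows the same `mcp__<server-name>__<tool-name>` convention as tools from external servers.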

An SDK MCP server registered by an [`initialize` control request](/docs/en/agent-sdk/typescript#sdkcontrolinitializeresponse) begins connecting as soon as Claude Code processes the request.

## MCP tool search

When you configure many MCP tools, their definitions can consume a significant portion of your context window. Tool search avoids this by withholding tool definitions from context and loading only the ones Claude needs for each turn.

Tool search is enabled by default. See [Tool search](/docs/en/agent-sdk/tool-search) for configuration options, best practices, and using tool search with custom SDK tools.

## Authentication

Most MCP servers require authentication to access external services. Pass credentials in the server configuration: use environment variables for stdio servers and HTTP headers for remote servers.

### Pass credentials via environment variables

Use the `env` field to pass API keys, tokens, and other credentials to the MCP server:

> **In code**
>
> ```typescript TypeScript hidelines={1,-1} theme={null}
> const _ = {
>   options: {
>     mcpServers: {
>       "api-server": {
>         command: "npx",
>         args: ["-y", "<MCP_SERVER_PACKAGE>"],
>         env: {
>           API_KEY: process.env.API_KEY
>         }
>       }
>     },
>     allowedTools: ["mcp__api-server__*"]
>   }
> };
> ```
>
> ```python Python theme={null}
> import os
> from claude_agent_sdk import ClaudeAgentOptions
>
> options = ClaudeAgentOptions(
>     mcp_servers={
>         "api-server": {
>             "command": "npx",
>             "args": ["-y", "<MCP_SERVER_PACKAGE>"],
>             "env": {"API_KEY": os.environ["API_KEY"]},
>         }
>     },
>     allowed_tools=["mcp__api-server__*"],
> )
> ```

> **.mcp.json**
>
> ```json theme={null}
> {
>   "mcpServers": {
>     "api-server": {
>       "command": "npx",
>       "args": ["-y", "<MCP_SERVER_PACKAGE>"],
>       "env": {
>         "API_KEY": "${API_KEY}"
>       }
>     }
>   }
> }
> ```
>
> The `${API_KEY}` syntax expands environment variables at runtime.
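
An unset variable leaves the server without its credential, so it can help to check placeholders before starting the agent. `missing_env_vars` is a hypothetical helper that assumes the plain `${NAME}` form and ignores any other expansion syntax:

```python
import re
from collections.abc import Mapping

# Assumption: placeholders use the plain ${NAME} form only.
PLACEHOLDER = re.compile(r"\$\{([A-Za-z_][A-Za-z0-9_]*)\}")


def missing_env_vars(config_text: str, environ: Mapping[str, str]) -> list[str]:
    """Hypothetical helper: list placeholders that have no environment variable."""
    names = set(PLACEHOLDER.findall(config_text))
    return sorted(name for name in names if name not in environ)


print(missing_env_vars('{"env": {"API_KEY": "${API_KEY}"}}', {}))
# ['API_KEY']
```

In practice, you would pass the contents of `.mcp.json` and `os.environ`.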

### HTTP headers for remote servers

For HTTP and SSE servers, pass authentication headers directly in the server configuration:

> **In code**
>
> ```typescript TypeScript hidelines={1,-1} theme={null}
> const _ = {
>   options: {
>     mcpServers: {
>       "secure-api": {
>         type: "http",
>         url: "https://api.example.com/mcp",
>         headers: {
>           Authorization: `Bearer ${process.env.API_TOKEN}`
>         }
>       }
>     },
>     allowedTools: ["mcp__secure-api__*"]
>   }
> };
> ```
>
> ```python Python theme={null}
> import os
> from claude_agent_sdk import ClaudeAgentOptions
>
> options = ClaudeAgentOptions(
>     mcp_servers={
>         "secure-api": {
>             "type": "http",
>             "url": "https://api.example.com/mcp",
>             "headers": {"Authorization": f"Bearer {os.environ['API_TOKEN']}"},
>         }
>     },
>     allowed_tools=["mcp__secure-api__*"],
> )
> ```

> **.mcp.json**
>
> ```json theme={null}
> {
>   "mcpServers": {
>     "secure-api": {
>       "type": "http",
>       "url": "https://api.example.com/mcp",
>       "headers": {
>         "Authorization": "Bearer ${API_TOKEN}"
>       }
>     }
>   }
> }
> ```
>
> The `${API_TOKEN}` syntax expands environment variables at runtime.

For a complete working example of a remote server authenticated with headers, see [List issues from a repository](#list-issues-from-a-repository).

### OAuth2 authentication

The [MCP specification supports OAuth 2.1](https://modelcontextprotocol.io/specification/2025-03-26/basic/authorization) for authorization. The SDK doesn't open a browser or run an interactive OAuth flow. When a configured server returns an authorization challenge and Claude Code has no token to send, the SDK reports the server as `needs-auth` or `failed`:

* **`needs-auth`**: Claude Code found no sign-in it can use for the server. Pass a token in `headers`, or [sign in from an interactive Claude Code session](/docs/en/mcp#authenticate-with-remote-mcp-servers) on the same machine before the run.
* **`failed`**, with an `error` in its [`McpServerStatus`](/docs/en/agent-sdk/typescript#mcpserverstatus) entry that starts with `Couldn't read the stored credentials` or `A request to MCP server`: Claude Code couldn't read its credential store. For what to do, see [Couldn't read the stored credentials for MCP server](/docs/en/errors#couldnt-read-the-stored-credentials-for-mcp-server). Before Claude Code v2.1.307, the status was `needs-auth` instead when a Mac's login keychain was locked.

In either case, the agent run continues without that server's tools. The `mcp_servers` array of the [system init message](/docs/en/agent-sdk/typescript#sdksystemmessage) may still show `pending` for that server when it's emitted. To confirm whether a server needs credentials, poll `mcpServerStatus()` in the TypeScript SDK or [`get_mcp_status()`](/docs/en/agent-sdk/python#methods) in Python.
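
A minimal polling loop might look like the following. `wait_until_settled` is hypothetical, and `fetch_statuses` is an assumed adapter you write around `get_mcp_status()` that returns a mapping of server name to status:

```python
import asyncio
from collections.abc import Awaitable, Callable


async def wait_until_settled(
    fetch_statuses: Callable[[], Awaitable[dict[str, str]]],  # assumed adapter
    name: str,
    attempts: int = 10,
    delay_s: float = 1.0,
) -> str:
    """Hypothetical helper: poll until a server leaves the pending status."""
    status = "pending"
    for _ in range(attempts):
        # Treat a server that isn't listed yet as still pending.
        status = (await fetch_statuses()).get(name, "pending")
        if status != "pending":
            return status
        await asyncio.sleep(delay_s)
    return status
```

The attempt limit keeps the loop from blocking indefinitely on a server that stays `pending`.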

To supply credentials, complete the OAuth flow in your own application and pass the resulting access token in the server's `headers`:

```typescript TypeScript theme={null}
// After completing OAuth flow in your app.
// Implement getAccessTokenFromOAuthFlow for your OAuth provider.
const accessToken = await getAccessTokenFromOAuthFlow();

const options = {
  mcpServers: {
    "oauth-api": {
      type: "http",
      url: "https://api.example.com/mcp",
      headers: {
        Authorization: `Bearer ${accessToken}`
      }
    }
  },
  allowedTools: ["mcp__oauth-api__*"]
};
```

```python Python theme={null}
# After completing OAuth flow in your app.
# Implement get_access_token_from_oauth_flow for your OAuth provider.
access_token = await get_access_token_from_oauth_flow()

options = ClaudeAgentOptions(
    mcp_servers={
        "oauth-api": {
            "type": "http",
            "url": "https://api.example.com/mcp",
            "headers": {"Authorization": f"Bearer {access_token}"},
        }
    },
    allowed_tools=["mcp__oauth-api__*"],
)
```

## Examples

### List issues from a repository

This example connects to the remote [GitHub MCP server](https://github.com/github/github-mcp-server) to list recent issues. The example includes debug logging to verify the MCP connection and tool calls.

Before running, create a [GitHub personal access token](https://github.com/settings/personal-access-tokens) with read access to the repositories you want to query and set it as an environment variable:

```bash theme={null}
export GITHUB_TOKEN=YOUR_GITHUB_PAT
```

```typescript TypeScript theme={null}
import { query } from "@anthropic-ai/claude-agent-sdk";

for await (const message of query({
  prompt: "List the 3 most recent issues in anthropics/claude-code",
  options: {
    mcpServers: {
      github: {
        type: "http",
        url: "https://api.githubcopilot.com/mcp/",
        headers: {
          Authorization: `Bearer ${process.env.GITHUB_TOKEN}`
        }
      }
    },
    allowedTools: ["mcp__github__list_issues"]
  }
})) {
  // Verify MCP server connected successfully
  if (message.type === "system" && message.subtype === "init") {
    console.log("MCP servers:", message.mcp_servers);
  }

  // Log when Claude calls an MCP tool
  if (message.type === "assistant") {
    for (const block of message.message.content) {
      if (block.type === "tool_use" && block.name.startsWith("mcp__")) {
        console.log("MCP tool called:", block.name);
      }
    }
  }

  // Print the final result
  if (message.type === "result" && message.subtype === "success") {
    console.log(message.result);
  }
}
```

```python Python theme={null}
import asyncio
import os
from claude_agent_sdk import (
    query,
    ClaudeAgentOptions,
    ResultMessage,
    SystemMessage,
    AssistantMessage,
)


async def main():
    options = ClaudeAgentOptions(
        mcp_servers={
            "github": {
                "type": "http",
                "url": "https://api.githubcopilot.com/mcp/",
                "headers": {"Authorization": f"Bearer {os.environ['GITHUB_TOKEN']}"},
            }
        },
        allowed_tools=["mcp__github__list_issues"],
    )

    async for message in query(
        prompt="List the 3 most recent issues in anthropics/claude-code",
        options=options,
    ):
        # Verify MCP server connected successfully
        if isinstance(message, SystemMessage) and message.subtype == "init":
            print("MCP servers:", message.data.get("mcp_servers"))

        # Log when Claude calls an MCP tool
        if isinstance(message, AssistantMessage):
            for block in message.content:
                if hasattr(block, "name") and block.name.startswith("mcp__"):
                    print("MCP tool called:", block.name)

        # Print the final result
        if isinstance(message, ResultMessage) and message.subtype == "success":
            print(message.result)


asyncio.run(main())
```

In the `MCP servers:` line, a `status` of `connected` for `github` confirms the token works. If Claude Code has a [cached tool list](#connection-timing) for the server, the status can read `pending` instead. If the status is `failed` or `needs-auth`, see [Error handling](#error-handling) before trusting the result, since Claude can fall back to built-in tools when the server is unavailable.

### Query a database

This example uses [DBHub](https://github.com/bytebase/dbhub) to query a Postgres database. The agent automatically discovers the database schema, writes the SQL query, and returns the results.

DBHub's `execute_sql` tool runs whatever SQL the agent emits, including writes, unless you restrict it. Setting `readonly = true` in the [DBHub configuration file](https://dbhub.ai/config/toml) makes DBHub reject `INSERT`, `UPDATE`, `DELETE`, and DDL statements, so the example cannot modify your data even if the agent emits a write. DBHub resolves `${DATABASE_URL}` from the process environment when it loads the config, so the connection string stays out of the file. Create this `dbhub.toml` next to your script:

```toml dbhub.toml theme={null}
[[sources]]
id = "production"
dsn = "${DATABASE_URL}"

[[tools]]
name = "execute_sql"
source = "production"
readonly = true
```

The script then points DBHub at the config file instead of passing a connection string directly. Before running, set the `DATABASE_URL` environment variable to your connection string. Replace the placeholder values with your own database details:

```bash theme={null}
export DATABASE_URL=postgresql://user:password@localhost:5432/mydb
```

```typescript TypeScript theme={null}
import { query } from "@anthropic-ai/claude-agent-sdk";

for await (const message of query({
  // Natural language query - Claude writes the SQL
  prompt: "How many users signed up last week? Break it down by day.",
  options: {
    mcpServers: {
      postgres: {
        command: "npx",
        // dbhub.toml sets readonly = true, so execute_sql rejects writes
        args: ["-y", "@bytebase/dbhub", "--config", "dbhub.toml"]
      }
    },
    allowedTools: ["mcp__postgres__execute_sql"]
  }
})) {
  if (message.type === "result" && message.subtype === "success") {
    console.log(message.result);
  }
}
```

```python Python theme={null}
import asyncio
from claude_agent_sdk import query, ClaudeAgentOptions, ResultMessage


async def main():
    options = ClaudeAgentOptions(
        mcp_servers={
            "postgres": {
                "command": "npx",
                # dbhub.toml sets readonly = true, so execute_sql rejects writes
                "args": [
                    "-y",
                    "@bytebase/dbhub",
                    "--config",
                    "dbhub.toml",
                ],
            }
        },
        allowed_tools=["mcp__postgres__execute_sql"],
    )

    # Natural language query - Claude writes the SQL
    async for message in query(
        prompt="How many users signed up last week? Break it down by day.",
        options=options,
    ):
        if isinstance(message, ResultMessage) and message.subtype == "success":
            print(message.result)


asyncio.run(main())
```

## Error handling

MCP servers can fail to connect for various reasons: the server process might not be installed, credentials might be invalid, or a remote server might be unreachable.

Claude Code emits a `system` message with subtype `init` at the start of each query. This message includes the connection status for each MCP server. The `status` field can be `"pending"`, `"connected"`, `"failed"`, `"needs-auth"`, or `"disabled"`. Claude Code emits the init message after the [first-turn connection wait](#connection-timing) for servers passed in `options.mcpServers`, so any of those servers that connected within the wait shows `"connected"`.

In the init message, don't treat `"pending"` as a failure on its own. It can mean any of these:

* The server hasn't connected yet. See [how long Claude Code waits for it before the first turn](#connection-timing)
* The server's tool list was [served from the cache](#connection-timing)
* The connection deadline expired. Such a server reports `"pending"` or `"failed"` depending on timing

Check for `"failed"` or `"needs-auth"` to detect servers that won't be usable:

```typescript TypeScript theme={null}
import { query } from "@anthropic-ai/claude-agent-sdk";

try {
  for await (const message of query({
    prompt: "Process data",
    options: {
      mcpServers: {
        // Replace dataServer with your server configuration
        "data-processor": dataServer
      }
    }
  })) {
    if (message.type === "system" && message.subtype === "init") {
      const unavailableServers = message.mcp_servers.filter(
        (s) => s.status === "failed" || s.status === "needs-auth"
      );

      if (unavailableServers.length > 0) {
        console.warn("Unavailable MCP servers:", unavailableServers);
      }
    }

    if (message.type === "result" && message.subtype === "error_during_execution") {
      console.error("Execution failed");
    }
  }
} catch (error) {
  // A single-shot query() throws after yielding an error result. If the
  // failure was an error result, the error subtype branch above has
  // already run; a failure to start or reach the Claude Code process
  // yields no result message. MCP servers that fail to connect don't
  // throw: use the status check above, and note that servers still
  // "pending" at init need a later status check.
  console.log(`Session ended with an error: ${error}`);
}
```

```python Python theme={null}
import asyncio
from claude_agent_sdk import query, ClaudeAgentOptions, SystemMessage, ResultMessage


async def main():
    # Replace data_server with your server configuration
    options = ClaudeAgentOptions(mcp_servers={"data-processor": data_server})

    try:
        async for message in query(prompt="Process data", options=options):
            if isinstance(message, SystemMessage) and message.subtype == "init":
                unavailable_servers = [
                    s
                    for s in message.data.get("mcp_servers", [])
                    if s.get("status") in ("failed", "needs-auth")
                ]

                if unavailable_servers:
                    print(f"Unavailable MCP servers: {unavailable_servers}")

            if (
                isinstance(message, ResultMessage)
                and message.subtype == "error_during_execution"
            ):
                print("Execution failed")
    except Exception as error:
        # A single-shot query() raises after yielding an error result. If the
        # failure was an error result, the error subtype branch above has
        # already run; a failure to start or reach the Claude Code process
        # yields no result message. MCP servers that fail to connect don't
        # raise: use the status check above, and note that servers still
        # "pending" at init need a later status check.
        print(f"Session ended with an error: {error}")


asyncio.run(main())
```

A remote server's status can also change after it reports `"connected"`. Claude Code moves the server back to `"pending"` while [reconnecting](/docs/en/mcp#automatic-reconnection). A later `mcpServerStatus()` call in TypeScript, or [`ClaudeSDKClient.get_mcp_status()`](/docs/en/agent-sdk/python#methods) in Python, can then report `"pending"` for a server you saw connected earlier, with no configuration change on your side.

After five reconnection attempts fail, the server reports `"failed"`, or `"needs-auth"` when it needs authorizing again. A `"failed"` HTTP or SSE server can still return to `"connected"` without a call from you, because Claude Code keeps [retrying in the background](/docs/en/mcp#mid-session-drops-of-a-remote-server) after a transient error. To retry manually, call [`reconnectMcpServer()`](/docs/en/agent-sdk/typescript#methods) in TypeScript or [`ClaudeSDKClient.reconnect_mcp_server()`](/docs/en/agent-sdk/python#methods) in Python.
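
A status check and a manual retry can be combined in a small polling loop. The following is a minimal sketch, assuming `client` is a connected `ClaudeSDKClient`, that `get_mcp_status()` returns a dictionary with an `mcpServers` list of `name` and `status` entries, and that `reconnect_mcp_server()` takes the server name. Confirm those shapes against the SDK reference. The `wait_until_settled` helper and its parameters are hypothetical.

```python Python theme={null}
import asyncio


async def wait_until_settled(client, name, attempts=10, interval=1.0):
    """Hypothetical helper: poll until a server leaves "pending", retrying once on "failed"."""
    status = "pending"
    retried = False
    for _ in range(attempts):
        # Assumption: the response looks like {"mcpServers": [{"name": ..., "status": ...}]}
        response = await client.get_mcp_status()
        statuses = {s["name"]: s["status"] for s in response.get("mcpServers", [])}
        status = statuses.get(name, "pending")

        if status == "failed" and not retried:
            # Request one manual reconnect, then keep polling
            retried = True
            await client.reconnect_mcp_server(name)
        elif status != "pending":
            # Any other settled status, including a second "failed"
            return status

        await asyncio.sleep(interval)
    return status
```

The sketch returns `"needs-auth"` without retrying, since that status calls for authorizing the server again rather than reconnecting.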

## Troubleshooting

### Server shows "failed" status

Inside the loop that iterates over `query()` messages, check the `init` message to see which servers failed to connect:

```typescript TypeScript theme={null}
if (message.type === "system" && message.subtype === "init") {
  for (const server of message.mcp_servers) {
    if (server.status === "failed") {
      console.error(`Server ${server.name} failed to connect`);
    }
  }
}
```

```python Python theme={null}
if isinstance(message, SystemMessage) and message.subtype == "init":
    for server in message.data.get("mcp_servers", []):
        if server.get("status") == "failed":
            print(f"Server {server['name']} failed to connect")
```

A `"pending"` status doesn't mean the server failed. See [Error handling](#error-handling) for the cases it covers at init. To get updated statuses later in the session, call the query's `mcpServerStatus()` method in the TypeScript SDK, or [`ClaudeSDKClient.get_mcp_status()`](/docs/en/agent-sdk/python#methods) in Python.

Common causes of a `"failed"` status:

* **Missing environment variables**: Ensure required tokens and credentials are set. For stdio servers, check that the `env` field matches what the server expects.
* **Server not installed**: For `npx` commands, verify that the package exists and that Node.js is on your `PATH`.
* **Invalid connection string**: For database servers, verify that the connection string is correctly formatted and that the database is accessible.
* **Network issues**: For remote HTTP/SSE servers, check that the URL is reachable and that any firewalls allow the connection.
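
For stdio servers, the first two causes can often be caught before the agent starts. This is a minimal preflight sketch, assuming the configuration is a dictionary with `command` and `env` keys. The `preflight_stdio_server` helper, the package name, and the `API_TOKEN` variable are hypothetical.

```python Python theme={null}
import os
import shutil


def preflight_stdio_server(config, required_env):
    """Hypothetical helper: return a list of likely startup problems."""
    problems = []

    # shutil.which returns None when the executable can't be found
    if shutil.which(config["command"]) is None:
        problems.append(f"Command not found: {config['command']}")

    # Only the config's own env field is inspected; empty values count as missing
    env = config.get("env", {})
    for key in required_env:
        if not env.get(key):
            problems.append(f"Missing env value: {key}")

    return problems


# Hypothetical server configuration and variable name
server = {
    "command": "npx",
    "args": ["-y", "example-mcp-server"],
    "env": {"API_TOKEN": os.environ.get("API_TOKEN", "")},
}

for problem in preflight_stdio_server(server, ["API_TOKEN"]):
    print(problem)
```

The check confirms that `npx` itself can be found, but not that the package it launches exists.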

### Tools not being called

If Claude can see a server's tools but doesn't call them, check that you've granted permission with `allowedTools` in TypeScript or `allowed_tools` in Python:

```typescript TypeScript hidelines={1,-1} theme={null}
const _ = {
  options: {
    mcpServers: {
      // your servers
    },
    allowedTools: ["mcp__servername__*"] // Auto-approve calls from this server
  }
};
```

```python Python theme={null}
from claude_agent_sdk import ClaudeAgentOptions

options = ClaudeAgentOptions(
    mcp_servers={
        # your servers
    },
    allowed_tools=["mcp__servername__*"],  # Auto-approve calls from this server
)
```
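
The `servername` part of the pattern corresponds to the key you gave the server, so a typo in either place leaves its tools unapproved. One way to keep the two in sync is to derive the patterns from the keys. This sketch reuses the server from the quickstart and replaces `.` and spaces in server names with `_`, as tool names do.

```python Python theme={null}
mcp_servers = {
    "claude-code-docs": {
        "type": "http",
        "url": "https://code.claude.com/docs/mcp",
    }
}

# Characters such as "." and spaces in a key become "_" in the mcp__<server>__<tool> name
allowed_tools = [
    f"mcp__{name.replace('.', '_').replace(' ', '_')}__*" for name in mcp_servers
]

print(allowed_tools)  # ['mcp__claude-code-docs__*']
```

Pass both values to `ClaudeAgentOptions`. A wildcard approves every tool on the server, so list individual tool names instead when only some calls should be auto-approved.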

### A tool is missing from an SDK MCP server

In the TypeScript SDK, if a tool's input schema can't be converted to JSON Schema, a server created with [`createSdkMcpServer()`](/docs/en/agent-sdk/typescript#createsdkmcpserver) omits that tool from its tool list, and the SDK emits a warning. Under Node.js, this is a process warning with the code `CLAUDE_SDK_MCP_TOOL_SCHEMA_UNCONVERTIBLE`, and it starts with this text:

```text theme={null}
Tool "<name>" on SDK MCP server "<server>" was left out of the server's tool list, because its input schema cannot be converted to JSON Schema
```

The rest of the warning gives the conversion error's message when it has one, then says what to check and change.

Before TypeScript Agent SDK v0.3.286, one unconvertible schema made the server's whole tool listing fail without this warning, so none of that server's tools reached Claude.
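
Node.js prints process warnings to stderr by default, so a script can scan captured output for omitted tools, for example as a CI check. This is a minimal sketch that matches only the opening text of the warning. The `find_omitted_tools` helper and the tool and server names in the sample line are hypothetical.

```python Python theme={null}
import re

# Matches the opening text of the warning and captures the tool and server names
OMITTED_TOOL = re.compile(
    r'Tool "([^"]+)" on SDK MCP server "([^"]+)" was left out of the server\'s tool list'
)


def find_omitted_tools(stderr_text):
    """Hypothetical helper: return (tool, server) pairs found in captured stderr."""
    return OMITTED_TOOL.findall(stderr_text)


# Hypothetical names in the documented message format
sample = (
    'Tool "lookup" on SDK MCP server "inventory" was left out of the '
    "server's tool list, because its input schema cannot be converted to JSON Schema"
)

print(find_omitted_tools(sample))  # [('lookup', 'inventory')]
```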

### Connection timeouts

Connections to stdio, HTTP, and SSE servers in `options.mcpServers` time out after 30 seconds by default. To give a slow server longer to start, raise the limit with the [`MCP_TIMEOUT`](/docs/en/env-vars) environment variable, which takes a value in milliseconds. Also consider:

* Using a lighter-weight server if available
* Pre-warming the server before starting your agent
* Checking server logs for slow initialization causes

To change how long a tool call can run, set the [`MCP_TOOL_TIMEOUT`](/docs/en/env-vars) environment variable, in milliseconds. In TypeScript, you can also set the tool-call limit for a single [SDK MCP server](#sdk-mcp-servers) by passing [`timeout` to `createSdkMcpServer()`](/docs/en/agent-sdk/typescript#createsdkmcpserver).
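
The two timeouts cover different phases: `MCP_TIMEOUT` applies to connecting, and `MCP_TOOL_TIMEOUT` applies to each tool call. This sketch builds both values from seconds, assuming both variables take milliseconds. The `to_ms` helper and the 60-second and 120-second limits are illustrative choices, not recommended values.

```python Python theme={null}
def to_ms(seconds):
    """Hypothetical helper: environment variable values must be strings."""
    return str(int(seconds * 1000))


# Illustrative limits; tune them for your servers
mcp_env = {
    "MCP_TIMEOUT": to_ms(60),  # time allowed to connect
    "MCP_TOOL_TIMEOUT": to_ms(120),  # time allowed per tool call
}

print(mcp_env)  # {'MCP_TIMEOUT': '60000', 'MCP_TOOL_TIMEOUT': '120000'}
```

Export these variables in the shell that launches your application or, assuming the option forwards them to the Claude Code process, pass the dictionary as `ClaudeAgentOptions(env=mcp_env)`.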

### Tool output exceeds maximum allowed tokens

The SDK applies the same MCP output limits as Claude Code. When a successful tool result with no image content is larger than 25,000 tokens, Claude Code saves the output to a file and replaces the tool result with an error message that names the file path, so the agent can read the output back in portions.

To change the token limit, set the [`MAX_MCP_OUTPUT_TOKENS`](/docs/en/env-vars) environment variable. Unless the tool declares `anthropic/maxResultSizeChars`, a successful text result longer than 50,000 characters is saved to a file regardless of the token limit. See [MCP output limits and warnings](/docs/en/mcp#mcp-output-limits-and-warnings) for the full behavior, including how a server declares that annotation.
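
Because the token and character limits apply independently, raising one may not keep a result inline. The following sketch models the rule for the simplest case only: a successful text result from a tool that doesn't declare `anthropic/maxResultSizeChars`. The `saved_to_file` helper and the sample counts are hypothetical, and this is a simplified model rather than Claude Code's implementation.

```python Python theme={null}
DEFAULT_MAX_TOKENS = 25_000
MAX_CHARS = 50_000


def saved_to_file(token_count, char_count, env):
    """Hypothetical model: True when either limit is exceeded."""
    max_tokens = int(env.get("MAX_MCP_OUTPUT_TOKENS", DEFAULT_MAX_TOKENS))
    return token_count > max_tokens or char_count > MAX_CHARS


raised = {"MAX_MCP_OUTPUT_TOKENS": "40000"}

print(saved_to_file(30_000, 45_000, {}))  # True: over the default token limit
print(saved_to_file(30_000, 45_000, raised))  # False: under both limits
print(saved_to_file(30_000, 60_000, raised))  # True: over the character limit
```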

## Related resources

* **[Custom tools guide](/docs/en/agent-sdk/custom-tools)**: Build your own MCP server that runs in-process with your SDK application
* **[Permissions](/docs/en/agent-sdk/permissions)**: Pre-approve MCP tools with `allowedTools` and deny them with `disallowedTools`
* **[TypeScript SDK reference](/docs/en/agent-sdk/typescript)**: Full API reference including MCP configuration options
* **[Python SDK reference](/docs/en/agent-sdk/python)**: Full API reference including MCP configuration options
* **[MCP server directory](https://github.com/modelcontextprotocol/servers)**: Browse available MCP servers for databases, APIs, and more