# Migrate to Claude Agent SDK
Source: https://code.claude.com/docs/en/agent-sdk/migration-guide

A guide to migrating from the Claude Code TypeScript and Python SDKs to the Claude Agent SDK.

## Overview

The Claude Code SDK has been renamed to the **Claude Agent SDK** and its documentation has been reorganized. This change reflects the SDK's broader capabilities for building AI agents beyond coding tasks.

Migrating from the OpenAI Agents SDK instead? The [OpenAI Agents SDK migration recipe](https://platform.claude.com/cookbook/claude-agent-sdk-04-migrating-from-openai-agents-sdk) maps each primitive onto the Claude Agent SDK through a single worked example.

## What's Changed

| Aspect | Old | New |
| :- | :- | :- |
| **Package Name (TS/JS)** | `@anthropic-ai/claude-code` | `@anthropic-ai/claude-agent-sdk` |
| **Package Name (Python)** | `claude-code-sdk` | `claude-agent-sdk` |
| **Documentation Location** | Claude Code docs | Claude Code docs → dedicated [Agent SDK](/docs/en/agent-sdk/overview) section |

## Migration Steps

### Migrate a TypeScript or JavaScript project

**1. Uninstall the old package:**

```bash
npm uninstall @anthropic-ai/claude-code
```

**2. Install the new package:**

```bash
npm install @anthropic-ai/claude-agent-sdk
```

**3. Update your imports:**

Change all imports from `@anthropic-ai/claude-code` to `@anthropic-ai/claude-agent-sdk`:

```typescript
// Before
import { query, tool, createSdkMcpServer } from "@anthropic-ai/claude-code";

// After
import { query, tool, createSdkMcpServer } from "@anthropic-ai/claude-agent-sdk";
```
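
In a larger codebase, the import change can be scripted. The following is a minimal sketch, assuming the old package name always appears as a complete quoted string. The helpers `rewrite_specifiers` and `migrate_tree` and the list of file extensions are hypothetical, not part of the SDK.

```python
import re
from pathlib import Path

OLD = "@anthropic-ai/claude-code"
NEW = "@anthropic-ai/claude-agent-sdk"

# Assumption: these extensions cover the project's source files.
EXTENSIONS = {".ts", ".tsx", ".js", ".mjs"}

# Match the old name only when it fills a whole single- or double-quoted string.
SPECIFIER = re.compile(r"""(["'])""" + re.escape(OLD) + r"\1")


def rewrite_specifiers(source: str) -> str:
    """Hypothetical helper: swap the package name, keeping the quote style."""
    return SPECIFIER.sub(lambda m: f"{m.group(1)}{NEW}{m.group(1)}", source)


def migrate_tree(root: str) -> list:
    """Hypothetical helper: rewrite matching files and return the changed paths."""
    changed = []
    for path in sorted(Path(root).rglob("*")):
        if path.suffix not in EXTENSIONS or "node_modules" in path.parts:
            continue
        if not path.is_file():
            continue
        before = path.read_text(encoding="utf-8")
        after = rewrite_specifiers(before)
        if after != before:
            path.write_text(after, encoding="utf-8")
            changed.append(path)
    return changed
```

Calling `migrate_tree("src")` edits files in place, so review the resulting diff. The pattern also rewrites matching quoted strings that are not imports.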

**4. Update package.json:**

If your `package.json` still lists `@anthropic-ai/claude-code`, replace it with `@anthropic-ai/claude-agent-sdk` and update the version range, for example from `"^0.0.42"` to `"^0.3.0"`.
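
One way to automate this edit is sketched here, assuming the package appears only under `dependencies` or `devDependencies` and the file uses two-space indentation. The helper `migrate_package_json` is hypothetical, and the default range is simply the example value `"^0.3.0"`.

```python
import json

OLD = "@anthropic-ai/claude-code"
NEW = "@anthropic-ai/claude-agent-sdk"


def migrate_package_json(text: str, version_range: str = "^0.3.0") -> str:
    """Hypothetical helper: replace the old dependency entry with the new one."""
    manifest = json.loads(text)
    # Assumption: no other dependency sections mention the package.
    for section in ("dependencies", "devDependencies"):
        deps = manifest.get(section, {})
        if OLD in deps:
            del deps[OLD]
            # Keep an existing entry if npm install already added one here.
            deps.setdefault(NEW, version_range)
    return json.dumps(manifest, indent=2) + "\n"
```

After editing `package.json` directly, run `npm install` so the lockfile matches.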

**5. Review [breaking changes](#breaking-changes):**

Update any code that the breaking changes affect to complete the migration.

### Migrate a Python project

**1. Uninstall the old package:**

```bash
pip uninstall -y claude-code-sdk
```

If the old package isn't installed, pip prints `WARNING: Skipping claude-code-sdk as it is not installed.` This warning is harmless, and you can continue to the next step.

**2. Install the new package:**

```bash
pip install claude-agent-sdk
```

If `claude-code-sdk` is listed in your `requirements.txt` or `pyproject.toml`, replace it with `claude-agent-sdk`.
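
For `requirements.txt`, the replacement might look like this minimal sketch, assuming one requirement per line. The helper `migrate_requirements` is hypothetical. It drops the old version pin on the assumption that a pin for the old package may not be valid for the new one.

```python
import re

# Match the old name with "-", "_", or "." separators, but not longer names.
OLD_REQUIREMENT = re.compile(r"\s*claude[-_.]code[-_.]sdk(?![\w.-])", re.IGNORECASE)


def migrate_requirements(text: str) -> str:
    """Hypothetical helper: swap the old requirement line for the new package."""
    lines = []
    for line in text.splitlines():
        if OLD_REQUIREMENT.match(line):
            # The whole line is replaced, including any pin, extras, or markers.
            lines.append("claude-agent-sdk")
        else:
            lines.append(line)
    return "\n".join(lines) + "\n"
```

Add a new pin afterward if your project requires fixed versions.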

**3. Update your imports:**

Change all imports from `claude_code_sdk` to `claude_agent_sdk`. The options type is also renamed, from `ClaudeCodeOptions` to `ClaudeAgentOptions`:

```python
# Before
from claude_code_sdk import query, ClaudeCodeOptions

# After
from claude_agent_sdk import query, ClaudeAgentOptions
```

**4. Review [breaking changes](#breaking-changes):**

Update any code that the breaking changes affect to complete the migration.

## Breaking Changes

> [!WARNING]
>
> To improve isolation and make configuration more explicit, Claude Agent SDK v0.1.0 introduces breaking changes for users migrating from the Claude Code SDK.

### Python: ClaudeCodeOptions renamed to ClaudeAgentOptions

**What changed:** The Python SDK type `ClaudeCodeOptions` has been renamed to `ClaudeAgentOptions`.

**Migration:**

```python
# BEFORE (claude-code-sdk)
from claude_code_sdk import query, ClaudeCodeOptions

options = ClaudeCodeOptions(model="claude-opus-4-7", permission_mode="acceptEdits")

# AFTER (claude-agent-sdk)
from claude_agent_sdk import query, ClaudeAgentOptions

options = ClaudeAgentOptions(model="claude-opus-4-7", permission_mode="acceptEdits")
```
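
Because both the module and the type are plain renames, a text substitution can handle them together. This is a minimal sketch, assuming neither name is reused for something unrelated in your code. The helper `migrate_python_source` is hypothetical.

```python
import re

RENAMES = {
    "claude_code_sdk": "claude_agent_sdk",
    "ClaudeCodeOptions": "ClaudeAgentOptions",
}

# Word boundaries leave longer identifiers such as MyClaudeCodeOptions untouched.
PATTERN = re.compile(r"\b(" + "|".join(RENAMES) + r")\b")


def migrate_python_source(source: str) -> str:
    """Hypothetical helper: apply both renames in a single pass."""
    return PATTERN.sub(lambda m: RENAMES[m.group(1)], source)


print(migrate_python_source("from claude_code_sdk import query, ClaudeCodeOptions"))
# from claude_agent_sdk import query, ClaudeAgentOptions
```

The substitution also applies inside comments and strings, so review the diff before committing.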

### System prompt no longer default

**What changed:** The SDK no longer uses Claude Code's system prompt by default. Unless you set one explicitly, it uses a minimal system prompt.

**Migration:**

```typescript TypeScript theme={null}
import { query } from "@anthropic-ai/claude-agent-sdk";

// BEFORE (v0.0.x) - Used Claude Code's system prompt by default
const before = query({ prompt: "Hello" });

// AFTER (v0.1.0) - Uses minimal system prompt by default
// To get the old behavior, explicitly request Claude Code's preset:
const presetResult = query({
  prompt: "Hello",
  options: {
    systemPrompt: { type: "preset", preset: "claude_code" }
  }
});

// Or use a custom system prompt:
const customResult = query({
  prompt: "Hello",
  options: {
    systemPrompt: "You are a helpful coding assistant"
  }
});
```

```python
import asyncio

from claude_agent_sdk import query, ClaudeAgentOptions


async def main():
    # BEFORE (v0.0.x): this call used Claude Code's system prompt by default
    # AFTER (v0.1.0): the same call uses a minimal system prompt
    async for message in query(prompt="Hello"):
        print(message)

    # To get the old behavior, explicitly request Claude Code's preset:
    async for message in query(
        prompt="Hello",
        options=ClaudeAgentOptions(
            system_prompt={"type": "preset", "preset": "claude_code"}  # Use the preset
        ),
    ):
        print(message)

    # Or use a custom system prompt:
    async for message in query(
        prompt="Hello",
        options=ClaudeAgentOptions(system_prompt="You are a helpful coding assistant"),
    ):
        print(message)


asyncio.run(main())
```
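
If many call sites relied on the old default, it may help to make the choice in one place. The following is a minimal sketch; `system_prompt_kwargs` and its parameters are hypothetical, while the preset value is the one used in this guide.

```python
from typing import Optional


def system_prompt_kwargs(custom: Optional[str] = None, use_preset: bool = True) -> dict:
    """Hypothetical helper: build keyword arguments for ClaudeAgentOptions."""
    if custom is not None:
        # A custom prompt takes precedence over the preset.
        return {"system_prompt": custom}
    if use_preset:
        # Restores the v0.0.x behavior.
        return {"system_prompt": {"type": "preset", "preset": "claude_code"}}
    # Omitting the option leaves the SDK's minimal default in place.
    return {}
```

Call sites could then use `ClaudeAgentOptions(**system_prompt_kwargs())` and move away from the preset one at a time.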

### Settings sources default

In v0.1.0, the default briefly changed to load no filesystem settings. That change was reverted, so no migration action is needed.

**Current behavior:** Omitting `settingSources` on `query()` loads user, project, and local filesystem settings, matching the CLI. This includes `~/.claude/settings.json`, `.claude/settings.json`, `.claude/settings.local.json`, CLAUDE.md files, and custom commands.
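
To get a rough idea of which of these files exist on a given machine, you could check the paths directly. This is a minimal sketch, not the SDK's lookup logic: `existing_settings_files` is hypothetical, it resolves the relative paths against the working directory (`cwd`) you pass in, and it ignores custom commands and CLAUDE.md files in other locations.

```python
from pathlib import Path
from typing import Optional


def existing_settings_files(cwd: Path, home: Optional[Path] = None) -> list:
    """Hypothetical helper: list the candidate settings files that exist."""
    home = home or Path.home()
    candidates = [
        home / ".claude" / "settings.json",  # user settings
        cwd / ".claude" / "settings.json",  # project settings
        cwd / ".claude" / "settings.local.json",  # local settings
        cwd / "CLAUDE.md",  # only the file in the working directory
    ]
    return [path for path in candidates if path.is_file()]
```

For example, `existing_settings_files(Path.cwd())` reports the candidates for the current directory.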

To run without filesystem settings, pass `settingSources: []` in TypeScript or `setting_sources=[]` in Python. See [Control filesystem settings with settingSources](/docs/en/agent-sdk/claude-code-features#control-filesystem-settings-with-settingsources) for what each source loads.

Isolation matters most in CI/CD pipelines, deployed applications, test environments, and multi-tenant systems, where local customizations should not leak in.
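
One possible pattern is to isolate automated runs while keeping the default behavior for local development. This is a minimal sketch, assuming your pipeline sets a `CI` environment variable to `true` or `1`. The helper `settings_kwargs` is hypothetical.

```python
from typing import Mapping


def settings_kwargs(env: Mapping[str, str]) -> dict:
    """Hypothetical helper: build keyword arguments for ClaudeAgentOptions."""
    # Assumption: the pipeline signals itself through a CI variable.
    if env.get("CI", "").lower() in {"1", "true"}:
        # An empty list skips user, project, and local filesystem settings.
        return {"setting_sources": []}
    # Omitting the option keeps the default, which matches the CLI.
    return {}
```

A call site could then use `ClaudeAgentOptions(**settings_kwargs(os.environ))`. Passing the environment as an argument keeps the helper easy to test.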

> [!NOTE]
>
> Python SDK 0.1.59 and earlier treated an empty list the same as omitting the option, so upgrade before relying on `setting_sources=[]`. See [What settingSources does not control](/docs/en/agent-sdk/claude-code-features#what-settingsources-does-not-control) for inputs that are read even when `settingSources` is `[]`.
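
Because older versions ignore the empty list, a startup check can catch the problem early. The following is a minimal sketch, assuming version strings begin with `major.minor.patch`. Both helper names are hypothetical.

```python
import re
from importlib import metadata

# Last version that treated setting_sources=[] the same as omitting the option.
LAST_AFFECTED = (0, 1, 59)


def empty_list_isolates(version: str) -> bool:
    """Hypothetical helper: True if this version honors setting_sources=[]."""
    # Assumption: the string starts with major.minor.patch.
    match = re.match(r"(\d+)\.(\d+)\.(\d+)", version)
    if match is None:
        raise ValueError(f"Unrecognized version: {version}")
    return tuple(int(part) for part in match.groups()) > LAST_AFFECTED


def require_isolation_support() -> None:
    """Hypothetical helper: fail fast if the installed SDK is too old."""
    installed = metadata.version("claude-agent-sdk")
    if not empty_list_isolates(installed):
        raise RuntimeError(f"claude-agent-sdk {installed} ignores setting_sources=[]")
```

Comparing integer tuples rather than strings avoids ordering mistakes such as treating `0.1.6` as newer than `0.1.59`.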

## Next Steps

* Explore the [Agent SDK Overview](/docs/en/agent-sdk/overview) to learn about available features
* See the [TypeScript SDK Reference](/docs/en/agent-sdk/typescript) for TypeScript API documentation
* See the [Python SDK Reference](/docs/en/agent-sdk/python) for Python API documentation
* Learn about [Custom Tools](/docs/en/agent-sdk/custom-tools) and [MCP Integration](/docs/en/agent-sdk/mcp)