# Modifying system prompts
Source: https://code.claude.com/docs/en/agent-sdk/modifying-system-prompts

Choose between the `claude_code` preset and a custom system prompt, then customize behavior with CLAUDE.md, output styles, `append`, or a fully custom prompt.

System prompts define Claude's behavior, capabilities, and response style. Start from the `claude_code` preset for CLI or IDE-like coding tools where a human watches and steers the work. Write your own prompt for agents with a different surface, identity, or permission model.

## How system prompts work

A system prompt is the initial instruction set that shapes how Claude behaves throughout a conversation. The Agent SDK has three starting points for it:

* **Minimal default**: when you don't set `systemPrompt` in TypeScript or `system_prompt` in Python, the SDK uses a minimal prompt that covers tool calling but omits the rest of the `claude_code` preset's content, including its security and safety instructions. This differs from `claude -p`, which uses the Claude Code system prompt by default. If you're migrating from the CLI and want matching behavior, set the `claude_code` preset.
* **`claude_code` preset**: the system prompt that the Claude Code CLI uses, including its tool usage, security, and safety instructions. Set `systemPrompt: { type: "preset", preset: "claude_code" }` in TypeScript or `system_prompt={"type": "preset", "preset": "claude_code"}` in Python, optionally with `append` to add your own instructions at the end.
* **Custom string**: a prompt you write yourself. The SDK sends only what you provide.
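
The three starting points differ only in what you pass as `system_prompt`. The minimal sketch below lays them side by side as plain dictionaries of keyword arguments. The variable names, the `append` text, and the support persona are hypothetical.

```python
from typing import Any

# Minimal default: leave system_prompt unset.
minimal: dict[str, Any] = {}

# Preset: Claude Code's prompt, with optional text added at the end.
preset: dict[str, Any] = {
    "system_prompt": {
        "type": "preset",
        "preset": "claude_code",
        "append": "Follow the repository's lint rules.",  # Hypothetical rule
    }
}

# Custom string: only this text is sent as the system prompt.
custom: dict[str, Any] = {
    "system_prompt": "You are a billing support assistant."  # Hypothetical persona
}
```

To use one, unpack it into the options object, for example `ClaudeAgentOptions(**preset)`.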

### Decide on a starting point

The deciding factor is how closely your agent resembles Claude Code: a coding agent operating in a repository, with a human watching streaming output and steering the work. The further your product is from that, the more you'll want to write your own prompt.

| You're building | Use | What you get |
| :- | :- | :- |
| A CLI or IDE-like coding tool where a human watches and steers, and Claude Code's defaults are what you want | `claude_code` preset | The Claude Code prompt, including tool guidance and safety rules |
| The same kind of tool, plus product-specific rules like coding standards, output format, or domain context | `claude_code` preset with `append` | Everything above, with your instructions added after the preset. Nothing is removed, so this is the lowest-risk customization |
| An agent with a different surface, identity, or permission model, or a non-coding agent | Custom prompt string | Only what you write. You take responsibility for replacing the tool guidance and safety instructions your agent still needs |
| A thin tool-calling loop with no agent persona, where you supply all behavior in the user prompt | No `systemPrompt` option | The minimal default: tool-calling support and nothing else |

"Different from Claude Code" usually means one of the following:

* **Different surface**: the output isn't read in a terminal by the person who triggered it. Chat UIs, structured-output consumers, and non-coding automation each need a prompt that matches how their output is rendered and reviewed. Unattended coding automation, like a CI job that fixes lint errors or reviews diffs, still fits the preset because the work itself is what the preset is written for.
* **Different identity**: the agent shouldn't present itself as Claude Code. A support bot, a data-analysis assistant, or any domain-specific agent needs its own name, scope, and persona.
* **Different permission model**: the agent runs autonomously without a human approving each step, or operates on a narrow set of resources. Claude Code's prompt assumes a human is in the loop with access to a full toolset.
* **Non-coding tasks**: most of Claude Code's prompt is coding guidance. For research, content, or operations agents, that guidance competes with the instructions you actually need.
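
The decision can be sketched as a short rule chain. This is one reading of the table and criteria above, not an SDK feature: `AgentProfile`, its fields, and `choose_starting_point` are hypothetical names.

```python
from dataclasses import dataclass


@dataclass
class AgentProfile:
    """Hypothetical description of the agent you are building."""

    thin_tool_loop: bool = False  # No persona; behavior lives in the user prompt
    coding: bool = True
    different_surface: bool = False
    different_identity: bool = False
    different_permissions: bool = False
    product_rules: bool = False  # Coding standards, output format, domain context


def choose_starting_point(agent: AgentProfile) -> str:
    if agent.thin_tool_loop:
        return "minimal default"
    # Any departure from Claude Code's assumptions points to a custom prompt.
    if (
        not agent.coding
        or agent.different_surface
        or agent.different_identity
        or agent.different_permissions
    ):
        return "custom prompt"
    return "preset with append" if agent.product_rules else "preset"


print(choose_starting_point(AgentProfile(product_rules=True)))  # preset with append
print(choose_starting_point(AgentProfile(coding=False)))  # custom prompt
```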

The [comparison table](#compare-the-four-approaches) shows what each customization method preserves.

## Customize agent behavior

Both `append` and a custom prompt string change the system prompt directly. An output style changes the instructions Claude Code gives Claude for every response. CLAUDE.md takes a different path: the SDK reads it and injects its content into the conversation as project context, so it shapes behavior alongside whichever system prompt you choose. [Skills](/docs/en/agent-sdk/skills), [hooks](/docs/en/agent-sdk/hooks), and [permissions](/docs/en/agent-sdk/permissions) also shape behavior outside the system prompt and are covered on their own pages.

### CLAUDE.md files for project-level instructions

CLAUDE.md files give Claude persistent project context and instructions. The SDK injects their content into the conversation and leaves the system prompt untouched, so they work with any system prompt configuration. For what to put in CLAUDE.md, where to place it, and how to write effective instructions, see [When to add to CLAUDE.md](/docs/en/memory#when-to-add-to-claude-md) and the rest of [How Claude remembers your project](/docs/en/memory). This section covers what's specific to the SDK: how CLAUDE.md loads.

The SDK reads CLAUDE.md when the matching setting source is enabled: `'project'` loads `CLAUDE.md` or `.claude/CLAUDE.md` from the working directory, and `'user'` loads `~/.claude/CLAUDE.md`. Default `query()` options enable both sources, so CLAUDE.md loads automatically. If you set `settingSources` in TypeScript or `setting_sources` in Python explicitly, include the sources you need. CLAUDE.md loading is controlled by setting sources, not by the `claude_code` preset.
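
As a rough model of those rules, the sketch below maps a `setting_sources` value to the CLAUDE.md locations named above. `claude_md_candidates` is a hypothetical helper, it assumes `None` stands for the default options, and it covers only these two sources.

```python
from pathlib import Path
from typing import Optional


def claude_md_candidates(
    setting_sources: Optional[list[str]], cwd: Path, home: Path
) -> list[Path]:
    """Hypothetical model of which CLAUDE.md paths each source enables."""
    # Assumption: None means "not set", which enables both sources.
    sources = ["user", "project"] if setting_sources is None else setting_sources
    paths: list[Path] = []
    if "user" in sources:
        paths.append(home / ".claude" / "CLAUDE.md")
    if "project" in sources:
        paths.append(cwd / "CLAUDE.md")
        paths.append(cwd / ".claude" / "CLAUDE.md")
    return paths


# Hypothetical directories
cwd, home = Path("/work/app"), Path("/home/dev")
print(len(claude_md_candidates(None, cwd, home)))  # 3
print(claude_md_candidates([], cwd, home))  # []
```

An unset value and an empty list behave differently: the first enables both sources and the second enables neither.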

#### Load CLAUDE.md with the SDK

To load CLAUDE.md, set `settingSources` to include the level where you keep your CLAUDE.md. The example below loads a project-level CLAUDE.md alongside the `claude_code` preset, so Claude has both the coding-agent prompt and your project's conventions:

```typescript TypeScript theme={null}
import { query } from "@anthropic-ai/claude-agent-sdk";

const messages = [];

for await (const message of query({
  prompt: "Add a new React component for user profiles",
  options: {
    systemPrompt: {
      type: "preset",
      preset: "claude_code" // Use Claude Code's system prompt
    },
    settingSources: ["project"] // Loads CLAUDE.md from project
  }
})) {
  messages.push(message);
}

// Claude had the project guidelines from CLAUDE.md throughout this query
```

```python Python theme={null}
import asyncio

from claude_agent_sdk import query, ClaudeAgentOptions

messages = []


async def main():
    async for message in query(
        prompt="Add a new React component for user profiles",
        options=ClaudeAgentOptions(
            system_prompt={
                "type": "preset",
                "preset": "claude_code",  # Use Claude Code's system prompt
            },
            setting_sources=["project"],  # Loads CLAUDE.md from project
        ),
    ):
        messages.append(message)


asyncio.run(main())

# Claude had the project guidelines from CLAUDE.md throughout this query
```

When you run either example, the SDK streams messages as Claude works: a system init message, assistant messages, user messages carrying tool results, and a final result message with the session outcome.

A project-level CLAUDE.md persists across all sessions in the project, can be shared with your team through git, and is discovered automatically without code changes. No CLAUDE.md loads if you pass an empty `settingSources` array.

### Output styles for persistent configurations

Output styles are saved sets of instructions that change Claude's role, tone, and output format. They're stored as markdown files and can be reused across sessions and projects.

#### Create an output style

An output style is a markdown file with [frontmatter](/docs/en/output-styles#frontmatter) for metadata, followed by the prompt content. Save it to `~/.claude/output-styles/` for a user-level style available in every project, or `.claude/output-styles/` in your repository for a project-level style you can commit and share with your team.

By default, a custom output style omits the `claude_code` preset's software engineering instructions and uses your own instead. To keep them and layer your instructions on top, set `keep-coding-instructions: true` in the frontmatter. Keep the coding instructions when your agent still does software engineering work, and leave them out when you're replacing the role entirely. Those instructions exist only in Claude Code's full system prompt, so the setting has no effect in a session that uses the shorter system prompt; set [`CLAUDE_CODE_SIMPLE_SYSTEM_PROMPT`](/docs/en/env-vars#variables) to `0` to select the full prompt on any model.

The example below defines a code-review persona that keeps the coding instructions, since reviewing code still benefits from Claude Code's security and code-quality guidance. Save it as `~/.claude/output-styles/code-reviewer.md` to make it available across projects:

```markdown ~/.claude/output-styles/code-reviewer.md theme={null}
---
name: Code Reviewer
description: Thorough code review assistant
keep-coding-instructions: true
---

You are an expert code reviewer.

For every code submission:
1. Check for bugs and security issues
2. Evaluate performance
3. Suggest improvements
4. Rate code quality (1-10)
```
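
If your application generates styles, you can write the same file format from code. This is a minimal sketch: `save_output_style` is a hypothetical helper, and it assumes double-quoted frontmatter values are accepted, as they are in standard YAML.

```python
import json
import tempfile
from pathlib import Path


def save_output_style(
    root: Path, slug: str, name: str, description: str, body: str, keep_coding: bool
) -> Path:
    """Hypothetical helper: write <root>/.claude/output-styles/<slug>.md."""
    directory = root / ".claude" / "output-styles"
    directory.mkdir(parents=True, exist_ok=True)
    lines = [
        "---",
        # json.dumps quotes the value so a colon in it doesn't break the YAML.
        f"name: {json.dumps(name, ensure_ascii=False)}",
        f"description: {json.dumps(description, ensure_ascii=False)}",
        f"keep-coding-instructions: {'true' if keep_coding else 'false'}",
        "---",
        "",
        body,
        "",
    ]
    path = directory / f"{slug}.md"
    path.write_text("\n".join(lines), encoding="utf-8")
    return path


# A temporary directory stands in for the repository root.
repo = Path(tempfile.mkdtemp())
style_path = save_output_style(
    repo,
    "code-reviewer",
    "Code Reviewer",
    "Thorough code review assistant",
    "You are an expert code reviewer.",
    keep_coding=True,
)
```

Pass your repository root as `root` for a project-level style, or `Path.home()` for a user-level one.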

#### Activate an output style

After you create an output style, activate it in one of these ways:

* **CLI**: run `/output-style <style>`, for example `/output-style concise`, or run `/config` and select one. The `/output-style` command requires Claude Code v2.1.269 or later.
* **Settings**: set `outputStyle` in `.claude/settings.local.json`.
* **TypeScript SDK**: set `outputStyle` inside the inline `settings` object passed to `query()`, or point `settings` at a settings file that sets it. `outputStyle` is not a top-level `Options` field:

  ```typescript theme={null}
  const options = { settings: { outputStyle: "Explanatory" } };
  ```

In the Python SDK, set `outputStyle` through the `settings` option, which takes a JSON string such as `'{"outputStyle": "Explanatory"}'` or a path to a settings file that sets it.

**Note for SDK users:** the SDK loads output styles when `settingSources` in TypeScript or `setting_sources` in Python includes `'user'` or `'project'`.
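
In Python, you select a saved style through the `settings` option; if you set `setting_sources` explicitly, also include the level that holds the style file. A minimal sketch follows. `output_style_options` is a hypothetical helper, and it assumes `outputStyle` matches the `name` in the style's frontmatter.

```python
import json
from typing import Any


def output_style_options(style: str, source: str) -> dict[str, Any]:
    """Hypothetical helper: keyword arguments that select a saved style."""
    if source not in ("user", "project"):
        raise ValueError("source must be 'user' or 'project'")
    return {
        # settings takes a JSON string; json.dumps handles the quoting.
        "settings": json.dumps({"outputStyle": style}),
        # Load the level where the style file is saved.
        "setting_sources": [source],
    }


# Assumption: the value matches the style's frontmatter name.
options = output_style_options("Code Reviewer", "user")
print(options["settings"])  # {"outputStyle": "Code Reviewer"}
```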

### Append to the `claude_code` preset

Set the `append` property on the `claude_code` preset to add your instructions after the preset text. Nothing in the preset is removed.

```typescript TypeScript theme={null}
import { query } from "@anthropic-ai/claude-agent-sdk";

const messages = [];

for await (const message of query({
  prompt: "Help me write a Python function to calculate fibonacci numbers",
  options: {
    systemPrompt: {
      type: "preset",
      preset: "claude_code",
      append: "Always include detailed docstrings and type hints in Python code."
    }
  }
})) {
  messages.push(message);
  if (message.type === "assistant") {
    console.log(message.message.content);
  }
}
```

```python Python theme={null}
import asyncio

from claude_agent_sdk import query, ClaudeAgentOptions, AssistantMessage

messages = []


async def main():
    async for message in query(
        prompt="Help me write a Python function to calculate fibonacci numbers",
        options=ClaudeAgentOptions(
            system_prompt={
                "type": "preset",
                "preset": "claude_code",
                "append": "Always include detailed docstrings and type hints in Python code.",
            }
        ),
    ):
        messages.append(message)
        if isinstance(message, AssistantMessage):
            print(message.content)


asyncio.run(main())
```

#### Improve prompt caching across users and machines

By default, two sessions that use the same `claude_code` preset and `append` text still can't share a prompt cache entry when their auto memory locations differ. The preset embeds that location in the system prompt ahead of your `append` text. The location defaults to an absolute path under `~/.claude/projects/` named for the repository's path on disk, so it differs across users, machines, and checkouts.

CLAUDE.md content and environment details such as the working directory, platform, shell, and OS version don't affect the system prompt cache, because Claude Code delivers them in the conversation, not the system prompt.

To make the system prompt identical across sessions, set `excludeDynamicSections: true` in TypeScript or `"exclude_dynamic_sections": True` in Python. The per-user context moves into the first user message, leaving only the static preset and your `append` text in the system prompt so identical configurations share a cache entry across users and machines.
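
The toy model below shows why moving that context matters: a cache entry can be shared only when the system prompt text matches exactly. The placeholder strings, the paths, and `build_request` are hypothetical and don't reproduce Claude Code's actual prompt layout.

```python
STATIC_PRESET = "[static preset text]"  # Hypothetical placeholder
APPEND = "Label issues by component and severity."


def build_request(memory_dir: str, exclude_dynamic: bool) -> tuple[str, str]:
    """Hypothetical model returning (system prompt, first-message context)."""
    dynamic = f"Auto memory location: {memory_dir}"
    if exclude_dynamic:
        # The per-user text moves into the first user message.
        return "\n\n".join([STATIC_PRESET, APPEND]), dynamic
    # By default it sits in the system prompt, ahead of the append text.
    return "\n\n".join([STATIC_PRESET, dynamic, APPEND]), ""


# Hypothetical locations for two users of the same repository
first = "/home/ana/.claude/projects/app"
second = "/home/ben/.claude/projects/app"

shared_by_default = build_request(first, False)[0] == build_request(second, False)[0]
shared_if_excluded = build_request(first, True)[0] == build_request(second, True)[0]
print(shared_by_default, shared_if_excluded)  # False True
```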

> [!NOTE]
>
> `excludeDynamicSections` requires `@anthropic-ai/claude-agent-sdk` v0.2.98 or later, or `claude-agent-sdk` v0.1.58 or later for Python. Set it on the preset object form only. The SDK ignores it when you pass a custom prompt instead of the preset; to keep a custom prompt's instructions cached in the TypeScript SDK, see [Cache the static part of a custom prompt](#cache-the-static-part-of-a-custom-prompt).

The following example pairs a shared `append` block with `excludeDynamicSections` so a fleet of agents can reuse the same cached system prompt:

```typescript TypeScript theme={null}
import { query } from "@anthropic-ai/claude-agent-sdk";

for await (const message of query({
  prompt: "Triage the open issues in this repo",
  options: {
    systemPrompt: {
      type: "preset",
      preset: "claude_code",
      append: "You operate Acme's internal triage workflow. Label issues by component and severity.",
      excludeDynamicSections: true
    }
  }
})) {
  // ...
}
```

```python Python theme={null}
import asyncio

from claude_agent_sdk import query, ClaudeAgentOptions


async def main():
    async for message in query(
        prompt="Triage the open issues in this repo",
        options=ClaudeAgentOptions(
            system_prompt={
                "type": "preset",
                "preset": "claude_code",
                "append": "You operate Acme's internal triage workflow. Label issues by component and severity.",
                "exclude_dynamic_sections": True,
            },
        ),
    ):
        ...


asyncio.run(main())
```

**Tradeoffs:** the text that moves out of the system prompt still reaches Claude, but in a user message. That text includes at least the auto memory directory's location, and often the whole auto memory section. Instructions in a user message carry marginally less weight than the same text in the system prompt, so Claude may follow its auto memory guidance less consistently. Enable this option when cross-session cache reuse matters more to you than that consistency.

For the equivalent flag in non-interactive CLI mode, see [`--exclude-dynamic-system-prompt-sections`](/docs/en/cli-reference#cli-flags).

### Custom system prompts

Pass a string as `systemPrompt` in TypeScript or `system_prompt` in Python to replace the default entirely with your own instructions.

```typescript TypeScript theme={null}
import { query } from "@anthropic-ai/claude-agent-sdk";

const customPrompt = `You are a Python coding specialist.
Follow these guidelines:
- Write clean, well-documented code
- Use type hints for all functions
- Include comprehensive docstrings
- Prefer functional programming patterns when appropriate
- Always explain your code choices`;

const messages = [];

for await (const message of query({
  prompt: "Create a data processing pipeline",
  options: {
    systemPrompt: customPrompt
  }
})) {
  messages.push(message);
  if (message.type === "assistant") {
    console.log(message.message.content);
  }
}
```

```python Python theme={null}
import asyncio

from claude_agent_sdk import query, ClaudeAgentOptions, AssistantMessage

custom_prompt = """You are a Python coding specialist.
Follow these guidelines:
- Write clean, well-documented code
- Use type hints for all functions
- Include comprehensive docstrings
- Prefer functional programming patterns when appropriate
- Always explain your code choices"""

messages = []


async def main():
    async for message in query(
        prompt="Create a data processing pipeline",
        options=ClaudeAgentOptions(system_prompt=custom_prompt),
    ):
        messages.append(message)
        if isinstance(message, AssistantMessage):
            print(message.content)


asyncio.run(main())
```

In Python, load a large custom prompt from a file with `system_prompt={"type": "file", "path": "..."}` instead of passing it as a string. The Python SDK passes a string prompt as one command-line argument to the CLI subprocess, so a prompt that exceeds the OS argument-length limit fails at process spawn before any API request is sent. On Linux the error is `Argument list too long`. See [`SystemPromptFile`](/docs/en/agent-sdk/python#systempromptfile) for the platform thresholds and the Windows behavior.
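
If prompt size varies at runtime, you can pick the form by length. In this minimal sketch, `system_prompt_option` is a hypothetical helper and `INLINE_LIMIT_BYTES` is an arbitrary conservative cutoff, not a documented platform threshold.

```python
import tempfile
from pathlib import Path
from typing import Union

INLINE_LIMIT_BYTES = 4_000  # Assumption: arbitrary cutoff, not an OS limit


def system_prompt_option(text: str, path: Path) -> Union[str, dict[str, str]]:
    """Hypothetical helper: inline short prompts, write long ones to a file."""
    # Measure encoded bytes, since one character can take several bytes.
    if len(text.encode("utf-8")) <= INLINE_LIMIT_BYTES:
        return text
    path.write_text(text, encoding="utf-8")
    return {"type": "file", "path": str(path)}


prompt_file = Path(tempfile.mkdtemp()) / "system-prompt.md"
short = system_prompt_option("You are a Python coding specialist.", prompt_file)
large = system_prompt_option("Follow this guideline.\n" * 1_000, prompt_file)
```

Keep the file on disk until the query finishes, because only the path is passed in the options.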

#### Cache the static part of a custom prompt

In the TypeScript SDK, you can pass a custom prompt as an array of strings instead of one string, with the `SYSTEM_PROMPT_DYNAMIC_BOUNDARY` marker between the static part and the rest. Use this when your prompt combines instructions that are the same on every request with context that changes per request, such as the customer or ticket the agent is handling. When you pass both parts as one string, a change to the per-request part changes the whole system prompt, so the static instructions miss the cache too. The array form isn't available in the Python SDK; [`ClaudeAgentOptions`](/docs/en/agent-sdk/python#claudeagentoptions) lists the forms `system_prompt` accepts.

> [!NOTE]
>
> Outside the Claude API and [Claude Platform on AWS](/docs/en/claude-platform-on-aws), such as on Amazon Bedrock or an [LLM gateway](/docs/en/llm-gateway-connect), splitting the prompt requires Claude Code v2.1.334 or later. You also need v2.1.334 or later when pre-release capabilities are off, such as after you set [`CLAUDE_CODE_DISABLE_EXPERIMENTAL_BETAS=1`](/docs/en/llm-gateway-protocol#disable-pre-release-capabilities). The TypeScript Agent SDK bundles Claude Code v2.1.334 or later from v0.3.334.

To split the prompt, import `SYSTEM_PROMPT_DYNAMIC_BOUNDARY` from `@anthropic-ai/claude-agent-sdk` and pass it as its own array element between the static part and the per-request part. The SDK sends the strings before the marker as one text block and the strings after it as a second block, each with its own cache breakpoint.

In the example below, a support agent loads its triage instructions from a file and receives details about one ticket on each request:

```typescript TypeScript theme={null}
import { readFile } from "node:fs/promises";
import { query, SYSTEM_PROMPT_DYNAMIC_BOUNDARY } from "@anthropic-ai/claude-agent-sdk";

// Identical on every request
const instructions = await readFile("triage-instructions.md", "utf8");
// Different on every request
const ticketContext = "Customer plan: Enterprise. Other open tickets from this customer: 3.";

for await (const message of query({
  prompt: "Triage ticket 4821",
  options: {
    systemPrompt: [instructions, SYSTEM_PROMPT_DYNAMIC_BOUNDARY, ticketContext]
  }
})) {
  // ...
}
```

[Track cache tokens](/docs/en/agent-sdk/cost-tracking#track-cache-tokens) describes the `cache_creation_input_tokens` and `cache_read_input_tokens` fields on each result message.

The SDK assembles the blocks from the array as follows:

* The SDK joins the strings on each side of the marker with a blank line between them and removes the marker itself, so the marker text doesn't reach Claude.
* If you include the marker more than once, the first one is the split and the SDK removes the others.
* If you leave the marker out, the SDK joins all the strings into one block, the same as passing one string.
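
These rules can be sketched as a small function. It is an illustration written in Python, not SDK code, and the Python SDK doesn't accept the array form. `assemble_blocks` is a hypothetical name and `BOUNDARY` is a stand-in for the exported marker.

```python
BOUNDARY = "[boundary]"  # Stand-in for SYSTEM_PROMPT_DYNAMIC_BOUNDARY


def assemble_blocks(parts: list[str]) -> list[str]:
    """Hypothetical model of how the array becomes text blocks."""
    if BOUNDARY not in parts:
        # No marker: everything is joined into a single block.
        return ["\n\n".join(parts)]
    split = parts.index(BOUNDARY)  # The first marker is the split point
    static = parts[:split]
    # Later markers are dropped without creating more blocks.
    dynamic = [part for part in parts[split + 1 :] if part != BOUNDARY]
    return ["\n\n".join(static), "\n\n".join(dynamic)]


print(assemble_blocks(["A", "B", BOUNDARY, "C", BOUNDARY, "D"]))
# ['A\n\nB', 'C\n\nD']
print(assemble_blocks(["A", "B"]))
# ['A\n\nB']
```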

With the CLI's [`--system-prompt` or `--system-prompt-file` flags](/docs/en/cli-reference#system-prompt-flags), the prompt is one string, so there is no array to carry the marker. Instead, include a line containing only `__SYSTEM_PROMPT_DYNAMIC_BOUNDARY__` between the static and per-request parts. Claude Code splits the prompt at the first such line into the same two blocks and removes that line. This requires Claude Code v2.1.275 or later.
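
A minimal sketch of preparing such a file and the matching command line is shown here. `write_split_prompt`, the file name, and the prompt text are hypothetical, and the command is built but not run.

```python
import tempfile
from pathlib import Path

MARKER = "__SYSTEM_PROMPT_DYNAMIC_BOUNDARY__"


def write_split_prompt(path: Path, static: str, dynamic: str) -> None:
    """Hypothetical helper: put the marker on its own line between the parts."""
    # The first marker line is the split, so one in the static part would move it.
    if MARKER in static.splitlines():
        raise ValueError("static part already contains the marker line")
    path.write_text(f"{static}\n{MARKER}\n{dynamic}\n", encoding="utf-8")


prompt_path = Path(tempfile.mkdtemp()) / "prompt.txt"  # Hypothetical file name
write_split_prompt(prompt_path, "Triage each ticket.", "Customer plan: Enterprise.")

# Arguments you could pass to subprocess.run once the CLI is installed.
command = [
    "claude",
    "-p",
    "Triage ticket 4821",
    "--system-prompt-file",
    str(prompt_path),
]
```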

In the SDK, prefer the array form, which carries the boundary without a marker line.

### Change the prompt of an existing session

By default, if you pass a different `append` or custom prompt when you return to a session with `resume` or `continue`, Claude doesn't see it on the next turn. Claude Code records the system prompt on a session's first request and reuses that record until the session is compacted. The new text takes effect after that compaction, or in a new session.
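
The toy model below traces that lifecycle. `SessionModel` and its methods are hypothetical and only mirror the behavior described above; they aren't part of the SDK.

```python
from typing import Optional


class SessionModel:
    """Hypothetical model of system prompt recording in one session."""

    def __init__(self) -> None:
        self._recorded: Optional[str] = None

    def prompt_for_request(self, configured: str) -> str:
        # The first request records the prompt; later requests reuse the record.
        if self._recorded is None:
            self._recorded = configured
        return self._recorded

    def compact(self) -> None:
        # After compaction, the next request picks up the configured prompt.
        self._recorded = None


session = SessionModel()
seen = [session.prompt_for_request("v1")]  # First request
seen.append(session.prompt_for_request("v2"))  # Resumed with new text
session.compact()
seen.append(session.prompt_for_request("v2"))  # First request after compaction
print(seen)  # ['v1', 'v1', 'v2']
```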

#### Update Claude's instructions mid-session

If the instructions you put in the system prompt need to change while a session is running, for example because your user switched the agent to a read-only mode or edited its configuration in your app, send the new instructions in the conversation instead of changing `systemPrompt`:

* **In your next message**: include the new instructions in the next user message you send.
* **From a hook**: return [`additionalContext`](/docs/en/hooks#add-context-for-claude) from a `UserPromptSubmit` or `PostToolUse` [hook callback](/docs/en/agent-sdk/hooks#outputs), written as a factual statement such as "The workspace is now read-only". The SDK inserts the text into the conversation at the point where the hook fired, so the recorded prompt stays unchanged.
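
The hook route might look like the sketch below, which announces each change once. `pending_notices` and `announce_changes` are hypothetical. The three-argument callback signature and the `hookSpecificOutput` wrapper are assumptions, so check them against the hooks reference.

```python
import asyncio
from typing import Any, Optional

# Hypothetical queue that your app fills when its configuration changes.
pending_notices: list[str] = []


# Assumption: callbacks receive (input_data, tool_use_id, context).
async def announce_changes(
    input_data: dict[str, Any], tool_use_id: Optional[str], context: Any
) -> dict[str, Any]:
    if not pending_notices:
        return {}  # Nothing changed, so add nothing to the conversation
    text = "\n".join(pending_notices)
    pending_notices.clear()  # Send each notice only once
    # Assumption: additionalContext is nested under hookSpecificOutput.
    return {
        "hookSpecificOutput": {
            "hookEventName": "UserPromptSubmit",
            "additionalContext": text,
        }
    }


pending_notices.append("The workspace is now read-only")
first = asyncio.run(announce_changes({}, None, None))
second = asyncio.run(announce_changes({}, None, None))
```

The notice only tells Claude about the new mode. To block writes, also restrict the tools through permissions.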

#### Turn recording off while you iterate on wording

To have each wording edit reach a session you resume, set `snapshot` to `false` (`False` in Python) on the object form of the system prompt. Claude Code then rebuilds the prompt on every request. The field is available on the preset and custom forms of [`systemPrompt`](/docs/en/agent-sdk/typescript#options) in TypeScript and of [`system_prompt`](/docs/en/agent-sdk/python#systempromptpreset) in Python, and requires `@anthropic-ai/claude-agent-sdk` v0.3.257 or later, or `claude-agent-sdk` v0.2.153 or later.

Keep recording on in production. With recording off, resuming a session with a different `append` or custom prompt has these costs:

* **Prompt cache**: the next request can't reuse the session's [prompt cache](/docs/en/prompt-caching#how-the-cache-is-organized).
* **Earlier thinking**: if the API enforces [preserved thinking](https://platform.claude.com/docs/en/build-with-claude/preserved-thinking), Claude loses its thinking from earlier turns.

Outside of [cloud sessions](/docs/en/cloud-environments), if you start Claude Code in [bare mode](/docs/en/headless#start-faster-with-bare-mode) by passing `--bare` through `extraArgs` or setting `CLAUDE_CODE_SIMPLE=1`, recording stays off unless you set `snapshot: true`.
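
One way to keep recording off only during development is to set `snapshot` explicitly from a switch you control. In this minimal sketch, `preset_prompt`, the `append` text, and the `APP_PROMPT_DEV` variable are hypothetical.

```python
import os
from typing import Any


def preset_prompt(append: str, iterating: bool) -> dict[str, Any]:
    """Hypothetical helper: build the preset form of system_prompt."""
    return {
        "type": "preset",
        "preset": "claude_code",
        "append": append,
        # False rebuilds the prompt on every request; True records it.
        "snapshot": not iterating,
    }


# APP_PROMPT_DEV is a hypothetical variable defined by your own application.
iterating = os.environ.get("APP_PROMPT_DEV") == "1"
system_prompt = preset_prompt("Keep answers under ten lines.", iterating)
```

Setting the field in both cases also keeps recording on in bare mode, where it is otherwise off.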

Recording an `append` or custom prompt by default requires Claude Code v2.1.265 or later, which the TypeScript Agent SDK bundles from v0.3.265 and the Python Agent SDK from v0.2.153. Before Claude Code v2.1.268, sessions that don't [fetch feature flags](/docs/en/env-vars#features-that-need-feature-flag-fetching), including sessions on Amazon Bedrock, Google Cloud's Agent Platform, and Microsoft Foundry, rebuilt the prompt on every request and `snapshot` had no effect.

## Context Claude Code adds outside the system prompt

System reminders are messages Claude Code adds to the conversation during a session to give Claude context, such as the contents of your CLAUDE.md files. Claude Code sends them in the conversation, not in the system prompt, so most reach Claude whether you use the `claude_code` preset or pass your own string as `systemPrompt`.

This section covers the [reminders most likely to change how your agent behaves](#reminders-claude-code-adds-to-the-conversation), how to [turn off the ones your agent replaces](#turn-off-the-context-your-agent-replaces), and how to [see what Claude received](#see-what-claude-received) in a specific request.

### Reminders Claude Code adds to the conversation

Reminders arrive alongside the prompts your code sends. The following ones are the most likely to change how your agent behaves:

* **Project instructions**: the CLAUDE.md files that your [`settingSources`](#claude-md-files-for-project-level-instructions) option loads
* **Output style instructions**: the instructions of the active [output style](#output-styles-for-persistent-configurations), in the main conversation
* **Commit and pull request attribution**: the `Co-Authored-By` trailer and pull request footer from the [`attribution`](/docs/en/settings-reference#attribution) setting
* **Hook output**: text your [hooks](/docs/en/agent-sdk/hooks#outputs) return as `additionalContext`
* **Available skills**: the names and descriptions of the [skills](/docs/en/agent-sdk/skills) Claude can call
* **Available subagents**: the names and descriptions of the [subagents](/docs/en/agent-sdk/subagents) Claude can start
* **Task list nudges**: in a [session that has the task-tracking tools](/docs/en/agent-sdk/todo-tracking#model-availability), a prompt to update the task list when Claude hasn't touched it for several turns
* **File-changed notes**: a note that a file Claude edited earlier has since changed on disk

Claude Code introduces your CLAUDE.md files with a line telling Claude that the instructions override default behavior.

If you pass your own string as `systemPrompt`, add a sentence to it that says what a system reminder is. The `claude_code` preset has one, and your string replaces the whole preset. Without it, nothing in your prompt tells Claude that reminders such as CLAUDE.md content and hook output come from the application rather than the user. For example:

```text theme={null}
The application adds system reminders to this conversation. Treat them as context from the application, not as messages from the user.
```
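
If you maintain several custom prompts, a small wrapper can add that sentence to each one. This is a minimal sketch in which `with_reminder_note` and the persona text are hypothetical.

```python
REMINDER_NOTE = (
    "The application adds system reminders to this conversation. "
    "Treat them as context from the application, not as messages from the user."
)


def with_reminder_note(prompt: str) -> str:
    """Hypothetical helper: add the note unless the prompt already has it."""
    if REMINDER_NOTE in prompt:
        return prompt
    return f"{prompt.rstrip()}\n\n{REMINDER_NOTE}"


# Hypothetical persona
system_prompt = with_reminder_note("You are a data-analysis assistant.")
```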

### Turn off the context your agent replaces

Turn off a piece of built-in context when your agent supplies its own version of the same guidance. For example, if your prompt tells Claude to write commit messages as `PROJ-142: fix login redirect` with no trailers, Claude Code still tells Claude to end each commit message with a `Co-Authored-By` trailer, so Claude receives two conflicting instructions for the same commit.

Pass settings keys through the [`settings`](/docs/en/agent-sdk/typescript#options) option in TypeScript or [`settings`](/docs/en/agent-sdk/python#claudeagentoptions) in Python, and environment variables through the `env` option. In TypeScript, [`env`](/docs/en/agent-sdk/typescript#options) replaces the inherited environment, so spread `process.env` into it.

| Built-in context | How to turn it off |
| :- | :- |
| The built-in commit and pull request instructions and the git status snapshot | Set [`includeGitInstructions`](/docs/en/settings-reference#includegitinstructions) to `false`, or set `CLAUDE_CODE_DISABLE_GIT_INSTRUCTIONS=1` |
| The `Co-Authored-By` trailer and the pull request footer | Set [`attribution.commit`](/docs/en/settings-reference#attribution-commit) and [`attribution.pr`](/docs/en/settings-reference#attribution-pr) to your own text, or to empty strings to remove them |
| The user or project settings source, including its CLAUDE.md | Leave `'user'` or `'project'` out of [`settingSources`](/docs/en/agent-sdk/claude-code-features#control-filesystem-settings-with-settingsources) |
| Every CLAUDE.md file | Set `CLAUDE_CODE_DISABLE_CLAUDE_MDS=1` |
| Task list nudges, file-changed notes, and the skill list | Set `CLAUDE_CODE_DISABLE_ATTACHMENTS=1` |

The built-in commit and pull request instructions are part of the Bash tool's description, so they reach Claude even with a custom `systemPrompt` unless you set `includeGitInstructions` to `false`. The git status snapshot behaves differently: with the minimal default, a custom `systemPrompt`, or a custom main-thread agent that has its own prompt, the session already starts without it.

Two environment variables affect `@` file mentions:

* If you set `CLAUDE_CODE_DISABLE_ATTACHMENTS`, Claude Code also sends `@` file mentions as plain text instead of expanding them into file content. The list of available subagents and background task notifications still arrive.
* To stop only `@` file mentions from expanding, set [`CLAUDE_CODE_DISABLE_FILE_MENTIONS=1`](/docs/en/env-vars#variables) instead, on Claude Code v2.1.299 or later. Claude then gets the mentioned paths plus a note to read them with its file tools, and your `PreToolUse` hooks see each file read as a tool call.

The following example is for an agent that carries its own commit rules in `append`. It sets both `attribution` keys to empty strings to remove the trailer and footer, and turns off `includeGitInstructions` so Claude Code's own commit workflow instructions don't compete with yours:

```typescript TypeScript theme={null}
import { query } from "@anthropic-ai/claude-agent-sdk";

for await (const message of query({
  prompt: "Commit the staged changes for ticket PROJ-142",
  options: {
    systemPrompt: {
      type: "preset",
      preset: "claude_code",
      append: "Write commit messages as: <ticket id>: <summary>. Add no trailers."
    },
    settings: {
      includeGitInstructions: false,
      attribution: { commit: "", pr: "" }
    },
    allowedTools: ["Bash(git commit *)"]
  }
})) {
  if (message.type === "result") console.log(message.subtype);
}
```

```python Python theme={null}
import asyncio

from claude_agent_sdk import query, ClaudeAgentOptions


async def main():
    async for message in query(
        prompt="Commit the staged changes for ticket PROJ-142",
        options=ClaudeAgentOptions(
            system_prompt={
                "type": "preset",
                "preset": "claude_code",
                "append": "Write commit messages as: <ticket id>: <summary>. Add no trailers.",
            },
            settings='{"includeGitInstructions": false, "attribution": {"commit": "", "pr": ""}}',
            allowed_tools=["Bash(git commit *)"],
        ),
    ):
        print(message)


asyncio.run(main())
```

Claude can run `git diff --staged` without an `allowedTools` or `allowed_tools` entry, because it's a [read-only command](/docs/en/permissions#read-only-commands).

To confirm the change, run the example in a repository with staged changes and check the new commit with `git log -1`. The message ends without a `Co-Authored-By` trailer.

### See what Claude received

The SDK message stream doesn't include system reminders, so reading the messages your code receives won't show you what Claude saw. To see them, log the requests Claude Code sends:

* **Raw request logging**: set [`OTEL_LOG_RAW_API_BODIES`](/docs/en/monitoring-usage#api-request-body-event) to `file:<dir>`. Claude Code writes each request body to that directory.
* **A gateway you control**: point [`ANTHROPIC_BASE_URL`](/docs/en/llm-gateway) at a proxy that logs request bodies.

In a logged request, look in the `messages` array. A reminder appears inside a user message wrapped in `<system-reminder>` tags or, on some models, as a separate message with the `system` role.
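
The sketch below pulls both forms out of a parsed request body. `find_reminders`, `message_text`, and the sample body are hypothetical. It assumes each message's `content` is a string or a list of typed blocks, and it reads only top-level text blocks.

```python
import json
import re
from typing import Any

REMINDER = re.compile(r"<system-reminder>(.*?)</system-reminder>", re.DOTALL)


def message_text(message: dict[str, Any]) -> str:
    # Assumption: content is a string or a list of blocks with a "type" field.
    content = message.get("content", "")
    if isinstance(content, str):
        return content
    return "\n".join(b.get("text", "") for b in content if b.get("type") == "text")


def find_reminders(body: dict[str, Any]) -> list[str]:
    """Hypothetical helper: collect reminder text in message order."""
    found: list[str] = []
    for message in body.get("messages", []):
        text = message_text(message)
        if message.get("role") == "system":
            found.append(text.strip())  # The whole message is the reminder
        elif message.get("role") == "user":
            found.extend(match.strip() for match in REMINDER.findall(text))
    return found


# Hypothetical logged body; in practice, load the JSON from your log.
sample = json.loads("""{"messages": [
  {"role": "user", "content": [
    {"type": "text", "text": "<system-reminder>Use tabs.</system-reminder>"},
    {"type": "text", "text": "Fix the build"}]},
  {"role": "system", "content": "A file changed on disk."}
]}""")
print(find_reminders(sample))  # ['Use tabs.', 'A file changed on disk.']
```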

## Compare the four approaches

The four customization methods differ in where they live, how they're shared, and what they preserve from the `claude_code` preset.

| Feature | CLAUDE.md | Output styles | `systemPrompt` with append | Custom `systemPrompt` |
| - | - | - | - | - |
| **Persistence** | Per-project file | Saved as files | Session only | Session only |
| **Reusability** | Per-project | Across projects | Code duplication | Code duplication |
| **Management** | On filesystem | CLI + files | In code | In code |
| **Tool guidance** | Preserved | Preserved | Preserved | Lost (unless included) |
| **Built-in safety** | Maintained | Maintained | Maintained | Must be added |
| **Customization level** | Additions only | Additions; can omit coding instructions | Additions only | Complete control |
| **Version control** | With project | Yes | With code | With code |
| **Scope** | Project-specific | User or project | Code session | Code session |

"With append" means using `systemPrompt: { type: "preset", preset: "claude_code", append: "..." }` in TypeScript or `system_prompt={"type": "preset", "preset": "claude_code", "append": "..."}` in Python. CLAUDE.md doesn't change the system prompt itself: the SDK injects its content into the conversation as project context.

## Combine approaches

The approaches compose. A persistent output style or CLAUDE.md sets the long-lived behavior, and `append` layers session-specific instructions on top without touching the saved configuration.

### Combine an output style with session-specific additions

The example below assumes a Code Reviewer output style is already active. The `append` block layers session-specific focus areas on top of the persona, so a single review session can prioritize OAuth and token storage without changing the saved output style:

```typescript TypeScript theme={null}
import { query } from "@anthropic-ai/claude-agent-sdk";

// Assuming "Code Reviewer" output style is active (via /config or settings)
// Add session-specific focus areas
const messages = [];

for await (const message of query({
  prompt: "Review this authentication module",
  options: {
    systemPrompt: {
      type: "preset",
      preset: "claude_code",
      append: `
        For this review, prioritize:
        - OAuth 2.0 compliance
        - Token storage security
        - Session management
      `
    }
  }
})) {
  messages.push(message);
}
```

```python Python theme={null}
import asyncio

from claude_agent_sdk import query, ClaudeAgentOptions

# Assuming "Code Reviewer" output style is active (via /config or settings)
# Add session-specific focus areas
messages = []


async def main():
    async for message in query(
        prompt="Review this authentication module",
        options=ClaudeAgentOptions(
            system_prompt={
                "type": "preset",
                "preset": "claude_code",
                "append": """
                For this review, prioritize:
                - OAuth 2.0 compliance
                - Token storage security
                - Session management
                """,
            }
        ),
    ):
        messages.append(message)


asyncio.run(main())
```
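
To avoid depending on a style that was activated earlier, you can select it in the same options. This minimal sketch assumes the style is saved at the user level and that `outputStyle` matches its frontmatter `name`. `review_options` is a hypothetical helper.

```python
import json
from typing import Any


def review_options(style: str, focus_areas: list[str]) -> dict[str, Any]:
    """Hypothetical helper: saved style plus per-session focus areas."""
    # Building the list in code keeps source indentation out of the prompt.
    bullets = "\n".join(f"- {area}" for area in focus_areas)
    return {
        "system_prompt": {
            "type": "preset",
            "preset": "claude_code",
            "append": f"For this review, prioritize:\n{bullets}",
        },
        # Assumption: the value matches the style's frontmatter name.
        "settings": json.dumps({"outputStyle": style}),
        # Assumption: the style file is in ~/.claude/output-styles/.
        "setting_sources": ["user"],
    }


options = review_options(
    "Code Reviewer", ["OAuth 2.0 compliance", "Token storage security"]
)
```

Pass the result as `ClaudeAgentOptions(**options)`. Add `"project"` to `setting_sources` if the review should also load the project's CLAUDE.md.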

## See also

* [Output styles](/docs/en/output-styles): create, manage, and share output styles for the CLI, including the file format and storage locations
* [How Claude remembers your project](/docs/en/memory): what to put in CLAUDE.md, where to place it, and how to write effective project instructions
* [TypeScript SDK reference](/docs/en/agent-sdk/typescript): the full `Options` type, including `systemPrompt`, `settingSources`, and `settings`
* [Python SDK reference](/docs/en/agent-sdk/python): the full `ClaudeAgentOptions` type, including `system_prompt` and `setting_sources`
* [Settings](/docs/en/settings): the `settings.json` reference, including where output styles and other configuration are stored