# Observability with OpenTelemetry
Source: https://code.claude.com/docs/en/agent-sdk/observability

Export traces, metrics, and events from the Agent SDK to your observability backend using OpenTelemetry.

When you run agents in production, you need visibility into what they did:

* which tools they called
* how long each model request took
* how many tokens were spent
* where failures occurred

The Agent SDK can export this data as OpenTelemetry traces, metrics, and log events to any backend that accepts the OpenTelemetry Protocol (OTLP), whether a hosted observability platform or a self-hosted collector.

To read token usage and cost directly from the SDK response stream instead of exporting to a backend, see [Track cost and usage](/docs/en/agent-sdk/cost-tracking).

> [!NOTE]
>
> For the Claude API or Managed Agents, see [OpenTelemetry for the Claude API](https://platform.claude.com/docs/en/manage-claude/opentelemetry).

## How telemetry flows from the SDK

The Agent SDK runs the Claude Code CLI as a child process and communicates with it over a local pipe. The CLI has OpenTelemetry instrumentation built in: it records spans around each model request and tool execution, emits metrics for token and cost counters, and emits structured log events for prompts and tool results. The SDK does not produce telemetry of its own. Instead, it passes configuration through to the CLI process, and the CLI exports directly to your collector.

Configuration is passed as environment variables. By default, the child process inherits your application's environment, so you can configure telemetry in either of two places:

* **Process environment:** set the variables in your shell, container, or orchestrator before your application starts. Every `query()` call picks them up automatically with no code change. This is the recommended approach for production deployments.
* **Per-call options:** set the variables in `ClaudeAgentOptions.env` (Python) or `options.env` (TypeScript). Use this when different agents in the same process need different telemetry settings. In Python, `env` is merged on top of the inherited environment. In TypeScript, `env` replaces the inherited environment entirely, so include `...process.env` in the object you pass.
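
The merge-versus-replace difference is easy to miss, so here is a minimal model of it. The two function names and the sample values are hypothetical. The functions only imitate the behavior described above, and they ignore any variables the SDK adds on its own.

```python
from typing import Optional

Env = dict[str, str]


def python_child_env(inherited: Env, env: Optional[Env] = None) -> Env:
    """Hypothetical model: Python merges env on top of the inherited environment."""
    return {**inherited, **(env or {})}


def typescript_child_env(inherited: Env, env: Optional[Env] = None) -> Env:
    """Hypothetical model: TypeScript uses env as-is whenever it is provided."""
    return dict(inherited if env is None else env)


# Sample values, for illustration only.
inherited = {"PATH": "/usr/bin", "OTEL_METRICS_EXPORTER": "otlp"}
per_call = {"CLAUDE_CODE_ENABLE_TELEMETRY": "1"}

print(sorted(python_child_env(inherited, per_call)))
# ['CLAUDE_CODE_ENABLE_TELEMETRY', 'OTEL_METRICS_EXPORTER', 'PATH']

print(sorted(typescript_child_env(inherited, per_call)))
# ['CLAUDE_CODE_ENABLE_TELEMETRY']
```

In the second case the child loses `PATH`, which is what spreading `...process.env` into the TypeScript object prevents.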

The CLI exports three independent OpenTelemetry signals. Each has its own enable switch and its own exporter, so you can turn on only the ones you need.

| Signal | What it contains | Enable with |
| - | - | - |
| Metrics | Counters for tokens, cost, sessions, lines of code, and tool decisions | `OTEL_METRICS_EXPORTER` |
| Log events | Structured records for each prompt, API request, API error, and tool result | `OTEL_LOGS_EXPORTER` |
| Traces | Spans for each interaction, model request, tool call, and hook (beta) | `OTEL_TRACES_EXPORTER` plus `CLAUDE_CODE_ENHANCED_TELEMETRY_BETA=1` |

For metric names, event names, and attributes, see the Claude Code [Monitoring](/docs/en/monitoring-usage) reference. The Agent SDK emits the same data because it runs the same CLI. Span names are listed in [Read agent traces](#read-agent-traces) below.
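
As a minimal sketch, the table above maps to a small helper that turns on only the signals you ask for. The `telemetry_env` function and its parameters are hypothetical. The variable names come from this page, including `CLAUDE_CODE_ENABLE_TELEMETRY`, which the next section covers.

```python
def telemetry_env(
    *, metrics: bool = False, logs: bool = False, traces: bool = False
) -> dict[str, str]:
    """Hypothetical helper: return the variables that enable the chosen signals."""
    if not (metrics or logs or traces):
        return {}  # Nothing requested, so set nothing.

    env = {"CLAUDE_CODE_ENABLE_TELEMETRY": "1"}
    if metrics:
        env["OTEL_METRICS_EXPORTER"] = "otlp"
    if logs:
        env["OTEL_LOGS_EXPORTER"] = "otlp"
    if traces:
        env["OTEL_TRACES_EXPORTER"] = "otlp"
        # Traces are in beta and need this extra switch.
        env["CLAUDE_CODE_ENHANCED_TELEMETRY_BETA"] = "1"
    return env


print(telemetry_env(metrics=True))
# {'CLAUDE_CODE_ENABLE_TELEMETRY': '1', 'OTEL_METRICS_EXPORTER': 'otlp'}
```

The helper only adds variables. Because Python merges `env` over the inherited environment, an exporter already set in your process environment stays in effect.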

## Enable telemetry export

To export telemetry to your collector, set `CLAUDE_CODE_ENABLE_TELEMETRY=1` and choose at least one exporter.

The following example collects the variables in a dictionary (Python) or object (TypeScript) and passes them through the `env` option. The agent runs a single task, and the CLI exports spans, metrics, and events to the collector at `collector.example.com` while the loop consumes the response stream:

```python Python theme={null}
import asyncio
from claude_agent_sdk import query, ClaudeAgentOptions

OTEL_ENV = {
    "CLAUDE_CODE_ENABLE_TELEMETRY": "1",
    # Required for traces, which are in beta. Metrics and log events do not need this.
    "CLAUDE_CODE_ENHANCED_TELEMETRY_BETA": "1",
    # Choose an exporter per signal. Use otlp for the SDK; see the Note below.
    "OTEL_TRACES_EXPORTER": "otlp",
    "OTEL_METRICS_EXPORTER": "otlp",
    "OTEL_LOGS_EXPORTER": "otlp",
    # Standard OTLP transport configuration.
    "OTEL_EXPORTER_OTLP_PROTOCOL": "http/protobuf",
    "OTEL_EXPORTER_OTLP_ENDPOINT": "https://collector.example.com:4318",
    "OTEL_EXPORTER_OTLP_HEADERS": "Authorization=Bearer your-token",
}


async def main():
    options = ClaudeAgentOptions(env=OTEL_ENV)
    async for message in query(
        prompt="List the files in this directory", options=options
    ):
        print(message)


asyncio.run(main())
```

```typescript TypeScript theme={null}
import { query } from "@anthropic-ai/claude-agent-sdk";

const otelEnv = {
  CLAUDE_CODE_ENABLE_TELEMETRY: "1",
  // Required for traces, which are in beta. Metrics and log events do not need this.
  CLAUDE_CODE_ENHANCED_TELEMETRY_BETA: "1",
  // Choose an exporter per signal. Use otlp for the SDK; see the Note below.
  OTEL_TRACES_EXPORTER: "otlp",
  OTEL_METRICS_EXPORTER: "otlp",
  OTEL_LOGS_EXPORTER: "otlp",
  // Standard OTLP transport configuration.
  OTEL_EXPORTER_OTLP_PROTOCOL: "http/protobuf",
  OTEL_EXPORTER_OTLP_ENDPOINT: "https://collector.example.com:4318",
  OTEL_EXPORTER_OTLP_HEADERS: "Authorization=Bearer your-token",
};

for await (const message of query({
  prompt: "List the files in this directory",
  // env replaces the inherited environment in TypeScript, so spread
  // process.env first to keep PATH, ANTHROPIC_API_KEY, and other variables.
  options: { env: { ...process.env, ...otelEnv } },
})) {
  console.log(message);
}
```

Because the child process inherits your application's environment by default, you can achieve the same result by exporting these variables in a Dockerfile, Kubernetes manifest, or shell profile and omitting `options.env` entirely.

To confirm that export is working, check your collector's logs for incoming spans, metrics, and log events after the task completes. By default, your application sees no error when the endpoint is unreachable or rejects the data: the agent still runs, and the CLI discards the telemetry. To see exporter errors, set [`CLAUDE_CODE_OTEL_DIAG_STDERR=1`](/docs/en/env-vars) alongside the exporter variables. Read the errors through the SDK's `stderr` callback (Python) or `stderr` option (TypeScript).
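
A minimal sketch of such a callback, assuming it receives CLI standard error output as strings. The logger name, `DIAG_ENV`, and `log_cli_stderr` are hypothetical. It forwards every non-blank line rather than matching on message text, since this page does not define a format for the diagnostics.

```python
import logging

# Hypothetical logger name; use whatever fits your logging setup.
logger = logging.getLogger("agent.cli")

# Ask the CLI to report exporter errors on standard error.
DIAG_ENV = {"CLAUDE_CODE_OTEL_DIAG_STDERR": "1"}


def log_cli_stderr(line: str) -> None:
    """Hypothetical callback: forward non-blank CLI stderr output to logging."""
    text = line.strip()
    if text:
        logger.warning("cli stderr: %s", text)
```

With the `OTEL_ENV` dictionary from the example above, you would wire it in as `ClaudeAgentOptions(env={**OTEL_ENV, **DIAG_ENV}, stderr=log_cli_stderr)`.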

> [!NOTE]
>
> The `console` exporter writes telemetry to standard output, which the SDK uses
> as its message channel. Do not set `console` as an exporter value when running
> through the SDK. To inspect telemetry locally, point
> `OTEL_EXPORTER_OTLP_ENDPOINT` at a local OpenTelemetry Collector instead.
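
If a `console` value could reach your process from a shared shell profile or container image, a startup check can catch it early. This is a sketch: `reject_console_exporters` is a hypothetical helper, and it assumes each variable may hold a comma-separated list of exporters.

```python
from collections.abc import Mapping

EXPORTER_VARS = (
    "OTEL_METRICS_EXPORTER",
    "OTEL_LOGS_EXPORTER",
    "OTEL_TRACES_EXPORTER",
)


def reject_console_exporters(env: Mapping[str, str]) -> None:
    """Hypothetical guard: raise if any signal would export to standard output."""
    for name in EXPORTER_VARS:
        # Assumption: the value may list several exporters, such as "otlp,console".
        exporters = {part.strip() for part in env.get(name, "").split(",")}
        if "console" in exporters:
            raise ValueError(f"{name} must not include 'console' under the SDK")
```

Run it against the environment the child process will actually see. In Python, that is roughly `{**os.environ, **OTEL_ENV}`.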

### Flush telemetry from short-lived calls

The CLI batches telemetry and exports it on an interval. On a clean process exit it attempts to flush pending data, but the flush is bounded by a short timeout, so spans can still be dropped if the collector is slow to respond. If your process is killed before the CLI shuts down, anything still in the batch buffer is lost. Lowering the export intervals reduces the loss in both cases, because less data is waiting in the buffer at exit.

By default, metrics export every 60 seconds, and traces and logs export every 5 seconds. The following example shortens all three intervals to 1 second (the values are in milliseconds) so that data reaches the collector while a short task is still running:

```python Python theme={null}
OTEL_ENV = {
    # ... exporter configuration from the previous example ...
    # Export intervals, in milliseconds.
    "OTEL_METRIC_EXPORT_INTERVAL": "1000",
    "OTEL_LOGS_EXPORT_INTERVAL": "1000",
    "OTEL_TRACES_EXPORT_INTERVAL": "1000",
}
```

```typescript TypeScript theme={null}
const otelEnv = {
  // ... exporter configuration from the previous example ...
  // Export intervals, in milliseconds.
  OTEL_METRIC_EXPORT_INTERVAL: "1000",
  OTEL_LOGS_EXPORT_INTERVAL: "1000",
  OTEL_TRACES_EXPORT_INTERVAL: "1000",
};
```
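
To see why the interval matters, consider a simplified model of a killed process. It assumes exports happen instantly at each multiple of the interval and ignores network latency and any size-triggered export. The function and timestamps are hypothetical and do not describe the CLI's internal batching.

```python
def lost_on_kill(emitted_ms: list[int], kill_ms: int, interval_ms: int) -> list[int]:
    """Hypothetical model: return timestamps of records still buffered at kill time."""
    # Most recent export tick at or before the kill.
    last_export_ms = (kill_ms // interval_ms) * interval_ms
    # A record emitted exactly on the tick is conservatively counted as lost.
    return [t for t in emitted_ms if last_export_ms <= t <= kill_ms]


emitted = [500, 4_200, 10_400, 12_300]  # Illustrative emit times.
kill = 12_500                           # Process killed 12.5 s into the run.

print(lost_on_kill(emitted, kill, 60_000))  # [500, 4200, 10400, 12300]
print(lost_on_kill(emitted, kill, 5_000))   # [10400, 12300]
print(lost_on_kill(emitted, kill, 1_000))   # [12300]
```

Under this model, a run killed before the first 60-second tick loses everything on that interval. A shorter interval caps the loss at roughly one interval of data, at the cost of more export requests.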

## Read agent traces

With `CLAUDE_CODE_ENHANCED_TELEMETRY_BETA=1` set, each step of the agent loop becomes a span you can inspect in your tracing backend:

* **`claude_code.interaction`:** wraps a single turn of the agent loop, from receiving a prompt to producing a response.
* **`claude_code.llm_request`:** wraps each call to the Claude API, with model name, latency, and token counts as attributes.
* **`claude_code.tool`:** wraps each tool invocation, with child spans for the permission wait (`claude_code.tool.blocked_on_user`) and the execution itself (`claude_code.tool.execution`).
* **`claude_code.hook`:** wraps the [hooks](/docs/en/agent-sdk/hooks) that run for one of the [logged hook events](/docs/en/monitoring-usage#hook-execution-start-event), such as `PreToolUse`. Requires detailed beta tracing (`ENABLE_BETA_TRACING_DETAILED=1` and `BETA_TRACING_ENDPOINT`). Setting these two variables also [changes where your logs and traces go](/docs/en/env-vars#variables).

The `llm_request`, `tool`, and `hook` spans are children of the enclosing `claude_code.interaction` span. When the agent spawns a subagent through the Agent tool, the subagent's `llm_request` and `tool` spans nest under that tool call's `claude_code.tool.execution` span, so the full delegation chain appears as one trace.
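
The nesting can be sketched by rebuilding a tree from parent links. The span names come from the list above, while the IDs, the tuple layout, and `render_tree` are hypothetical stand-ins for what your backend returns.

```python
from collections import defaultdict

# Hypothetical records: (span_id, parent_span_id, name).
spans = [
    ("s1", None, "claude_code.interaction"),
    ("s2", "s1", "claude_code.llm_request"),
    ("s3", "s1", "claude_code.tool"),  # The Agent tool call.
    ("s4", "s3", "claude_code.tool.blocked_on_user"),
    ("s5", "s3", "claude_code.tool.execution"),
    ("s6", "s5", "claude_code.llm_request"),  # Subagent model request.
    ("s7", "s5", "claude_code.tool"),  # Subagent tool call.
]


def render_tree(spans):
    """Return one indented line per span, with children under their parent."""
    known = {span_id for span_id, _, _ in spans}
    children = defaultdict(list)
    for span_id, parent, name in spans:
        # Spans whose parent is not in the list are treated as roots.
        children[parent if parent in known else None].append((span_id, name))

    lines = []

    def walk(parent, depth):
        for span_id, name in children[parent]:
            lines.append("  " * depth + name)
            walk(span_id, depth + 1)

    walk(None, 0)
    return lines


print("\n".join(render_tree(spans)))
# claude_code.interaction
#   claude_code.llm_request
#   claude_code.tool
#     claude_code.tool.blocked_on_user
#     claude_code.tool.execution
#       claude_code.llm_request
#       claude_code.tool
```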

Spans carry a `session.id` attribute by default. To see several `query()` calls against the same [session](/docs/en/agent-sdk/sessions) as one timeline, filter on that attribute in your backend. Claude Code omits the attribute if you set `OTEL_METRICS_INCLUDE_SESSION_ID` to a falsy value. On Claude Code v2.1.300 or later, the main session's spans include the session ID in [`gen_ai.conversation.id`](/docs/en/monitoring-usage#span-attributes) even with that variable off.
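
If you post-process exported spans yourself, the same grouping can be sketched as follows. The two attribute names come from the paragraph above. The record layout (`start_ns`, `attributes`) and `session_timelines` are assumptions for illustration.

```python
from collections import defaultdict


def session_timelines(spans):
    """Hypothetical helper: group spans by session and order each group by start time."""
    groups = defaultdict(list)
    for span in spans:
        attrs = span["attributes"]
        # Prefer session.id, then fall back to gen_ai.conversation.id.
        key = attrs.get("session.id") or attrs.get("gen_ai.conversation.id")
        if key is not None:  # Spans with neither attribute are skipped.
            groups[key].append(span)
    return {
        key: sorted(group, key=lambda s: s["start_ns"])
        for key, group in groups.items()
    }


# Illustrative records in an assumed layout.
spans = [
    {"start_ns": 30, "attributes": {"session.id": "abc"}},
    {"start_ns": 10, "attributes": {"gen_ai.conversation.id": "abc"}},
    {"start_ns": 20, "attributes": {}},
]
print([s["start_ns"] for s in session_timelines(spans)["abc"]])  # [10, 30]
```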

> [!NOTE]
>
> Tracing is in beta. Span names and attributes may change between releases. See
> [Traces (beta)](/docs/en/monitoring-usage#traces-beta) in the Monitoring reference
> for the trace exporter configuration variables.

## Link traces to your application

The SDK automatically propagates W3C trace context into the CLI subprocess. When you call `query()` while an OpenTelemetry span is active in your application, the SDK injects `TRACEPARENT` and `TRACESTATE` into the child process environment, and the CLI reads them so its `claude_code.interaction` span becomes a child of your span. The agent run then appears inside your application's trace instead of as a disconnected root.

OTLP event log records emitted during the run carry the same trace context: with `TRACEPARENT` set, each record's `trace_id` and `span_id` match your application's trace, so you can join [events](/docs/en/monitoring-usage#events) to spans in your backend. Before v2.1.212, event records emitted outside an active span didn't carry `trace_id` or `span_id`.
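
A minimal sketch of that join, keyed on the `(trace_id, span_id)` pair. The dictionary layout, the span name `handle_request`, the short IDs, and `join_events_to_spans` are hypothetical. Most backends offer this join in their own query language.

```python
def join_events_to_spans(events, spans):
    """Hypothetical helper: pair each event with the span that shares its IDs."""
    index = {(s["trace_id"], s["span_id"]): s for s in spans}
    matched, unmatched = [], []
    for event in events:
        # .get() tolerates records with no trace context, as older versions can emit.
        span = index.get((event.get("trace_id"), event.get("span_id")))
        if span is None:
            unmatched.append(event)
        else:
            matched.append((event, span))
    return matched, unmatched


# Illustrative data; real IDs are longer hexadecimal strings.
spans = [{"trace_id": "t1", "span_id": "s1", "name": "handle_request"}]
events = [
    {"name": "claude_code.tool_result", "trace_id": "t1", "span_id": "s1"},
    {"name": "claude_code.user_prompt"},  # No trace context attached.
]
matched, unmatched = join_events_to_spans(events, spans)
print(len(matched), len(unmatched))  # 1 1
```

Keeping the unmatched list, instead of dropping those records, shows you how much of the event stream lacks trace context.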

When trace-context propagation is enabled, the CLI also forwards `TRACEPARENT` to every Bash and PowerShell command it runs. If a command launched through the Bash tool emits its own OpenTelemetry spans and uses `TRACEPARENT` as their parent context, those spans nest under the `claude_code.tool.execution` span that wraps the command.
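
To show what such a command receives, here is a sketch that reads the variable using the W3C `traceparent` layout (`version-traceid-parentid-flags`). It handles only version `00`, and `parse_traceparent` is a hypothetical helper. Instrumented code would normally hand the value to its OpenTelemetry propagator instead.

```python
import os
import re

# W3C version 00: 32 hex trace ID, 16 hex parent span ID, 2 hex flags.
PATTERN = re.compile(r"00-([0-9a-f]{32})-([0-9a-f]{16})-([0-9a-f]{2})")


def parse_traceparent(value):
    """Hypothetical helper: return (trace_id, parent_span_id, sampled), or None."""
    match = PATTERN.fullmatch(value or "")
    if match is None:
        return None
    trace_id, parent_id, flags = match.groups()
    # All-zero IDs are invalid under the W3C specification.
    if int(trace_id, 16) == 0 or int(parent_id, 16) == 0:
        return None
    # The lowest flag bit is the sampled flag.
    return trace_id, parent_id, bool(int(flags, 16) & 1)


# Inside a command launched by the agent; None when the variable is unset or invalid.
parent_context = parse_traceparent(os.environ.get("TRACEPARENT"))
```

A span the command creates should reuse `trace_id` and set `parent_span_id` as its parent.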

The SDK skips auto-injection when you set `TRACEPARENT` explicitly in `options.env`, so you can pin a specific parent context if needed. Interactive CLI sessions ignore inbound `TRACEPARENT` entirely; only Agent SDK and `claude -p` runs honor it. See [Traces (beta)](/docs/en/monitoring-usage#traces-beta) in the Monitoring reference for the full list of spans and attributes.
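
Pinning can help when the parent span is no longer active, for example in a worker that picks up a queued job. This sketch assumes you stored the trace and span IDs as integers when you queued the job. The `format_traceparent` helper is hypothetical, and the IDs are the sample values from the W3C Trace Context specification.

```python
def format_traceparent(trace_id: int, span_id: int, sampled: bool = True) -> str:
    """Hypothetical helper: build a W3C version 00 traceparent value."""
    # IDs must be non-zero and fit in 128 bits (trace) and 64 bits (span).
    if not (0 < trace_id < 2**128 and 0 < span_id < 2**64):
        raise ValueError("trace_id or span_id is out of range")
    return f"00-{trace_id:032x}-{span_id:016x}-{int(sampled):02x}"


# Assumption: these IDs were saved alongside the queued job.
pinned_env = {
    "TRACEPARENT": format_traceparent(
        0x4BF92F3577B34DA6A3CE929D0E0E4736, 0x00F067AA0BA902B7
    )
}
print(pinned_env["TRACEPARENT"])
# 00-4bf92f3577b34da6a3ce929d0e0e4736-00f067aa0ba902b7-01
```

Merge `pinned_env` with your exporter configuration and pass the result as `env`.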

## Tag telemetry from your agent

By default, the CLI reports `service.name` as `claude-code`. If you run several agents, or run the SDK alongside other services that export to the same collector, override the service name and add resource attributes so you can filter by agent in your backend.

The following example renames the service and attaches deployment metadata. These values are applied as OpenTelemetry resource attributes on every span, metric, and event the agent emits:

```python Python theme={null}
from claude_agent_sdk import ClaudeAgentOptions

options = ClaudeAgentOptions(
    env={
        # ... exporter configuration from the Enable telemetry export example ...
        "OTEL_SERVICE_NAME": "support-triage-agent",
        "OTEL_RESOURCE_ATTRIBUTES": "service.version=1.4.0,deployment.environment=production",
    },
)
```

```typescript TypeScript theme={null}
const options = {
  env: {
    ...process.env,
    // ... exporter configuration from the Enable telemetry export example ...
    OTEL_SERVICE_NAME: "support-triage-agent",
    OTEL_RESOURCE_ATTRIBUTES:
      "service.version=1.4.0,deployment.environment=production",
  },
};
```

## Attribute actions to your end users

The CLI attaches [identity attributes](/docs/en/monitoring-usage#standard-attributes) to every event based on the credential it uses to call Anthropic. When you build an application that serves many end users from one deployment, these attributes identify your service's credential, not the end user on whose behalf the agent acted.

To make tool calls and MCP activity attributable to your application's end users, inject end-user identity as resource attributes on each `query()` call. Percent-encode values before interpolating them, since `OTEL_RESOURCE_ATTRIBUTES` [reserves commas, spaces, and equals signs](/docs/en/monitoring-usage#multi-team-organization-support). The following example attaches the requesting user and tenant to every span and event from one request. It assumes a `request` object from your web framework carrying the user and tenant IDs:

```python Python theme={null}
from urllib.parse import quote

from claude_agent_sdk import ClaudeAgentOptions

options = ClaudeAgentOptions(
    env={
        # ... exporter configuration from the Enable telemetry export example ...
        # request is the incoming request object from your web framework.
        "OTEL_RESOURCE_ATTRIBUTES": f"enduser.id={quote(request.user_id)},tenant.id={quote(request.tenant_id)}",
    },
)
```

```typescript TypeScript theme={null}
const options = {
  env: {
    ...process.env,
    // ... exporter configuration from the Enable telemetry export example ...
    // request is the incoming request object from your web framework.
    OTEL_RESOURCE_ATTRIBUTES: `enduser.id=${encodeURIComponent(request.userId)},tenant.id=${encodeURIComponent(request.tenantId)}`,
  },
};
```
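
`OTEL_RESOURCE_ATTRIBUTES` is a single variable, so a per-call value replaces any value set elsewhere, such as the deployment metadata from the previous section. One way to keep both is to merge them before encoding. In this sketch, `resource_attributes`, `DEPLOYMENT`, and the sample IDs are hypothetical.

```python
from urllib.parse import quote

# Deployment metadata shared by every request.
DEPLOYMENT = {"service.version": "1.4.0", "deployment.environment": "production"}


def resource_attributes(attrs: dict[str, str]) -> str:
    """Hypothetical helper: encode attributes as comma-separated key=value pairs."""
    # safe="" also encodes "/", which quote() leaves untouched by default.
    return ",".join(f"{key}={quote(value, safe='')}" for key, value in attrs.items())


# Illustrative IDs; the user ID contains all three reserved characters.
value = resource_attributes({**DEPLOYMENT, "enduser.id": "a,b=c d", "tenant.id": "acme"})
print(value)
# service.version=1.4.0,deployment.environment=production,enduser.id=a%2Cb%3Dc%20d,tenant.id=acme
```

Encoding also stops a crafted user ID such as `x,tenant.id=other` from injecting an extra attribute.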

After you attach end-user identity, these events become a per-user audit trail you can forward to a Security Information and Event Management (SIEM) platform:

* `tool_decision` and `tool_result`: allowed and denied tool calls and their results, apart from [some refused calls](/docs/en/monitoring-usage#tool-decision-event)
* `mcp_server_connection`: MCP server connections and connection failures
* `permission_mode_changed`: permission mode changes from `setPermissionMode()` (TypeScript) or `set_permission_mode()` (Python)

These events export as log records named with a `claude_code.` prefix, such as `claude_code.tool_decision`. See [Audit security events](/docs/en/monitoring-usage#audit-security-events) in the Monitoring reference for security-relevant events and the attributes each one carries.
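
As a sketch of the selection step, the following keeps only those four events and groups them by end user. The event names and `enduser.id` come from this section. The record layout (`name`, `resource`), the `unknown` bucket, and `audit_trail` are assumptions, and in practice you might express this filter in your collector or SIEM configuration.

```python
from collections import defaultdict

AUDIT_EVENTS = {
    "claude_code.tool_decision",
    "claude_code.tool_result",
    "claude_code.mcp_server_connection",
    "claude_code.permission_mode_changed",
}


def audit_trail(records):
    """Hypothetical helper: map each end user to their audit event names, in input order."""
    trail = defaultdict(list)
    for record in records:
        if record["name"] in AUDIT_EVENTS:
            # Keep events with no end-user attribute visible instead of dropping them.
            user = record["resource"].get("enduser.id", "unknown")
            trail[user].append(record["name"])
    return dict(trail)


# Illustrative records in an assumed layout.
records = [
    {"name": "claude_code.tool_decision", "resource": {"enduser.id": "u1"}},
    {"name": "claude_code.user_prompt", "resource": {"enduser.id": "u1"}},
    {"name": "claude_code.mcp_server_connection", "resource": {}},
]
print(audit_trail(records))
# {'u1': ['claude_code.tool_decision'], 'unknown': ['claude_code.mcp_server_connection']}
```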

## Control sensitive data in exports

Telemetry is structural by default. Durations, model names, and tool names are recorded on every span; token counts are recorded when the underlying API request returns usage data, so spans for failed or aborted requests may omit them. The content your agent reads and writes is not recorded by default. These opt-in variables add content to the exported data:

| Variable | Adds |
| - | - |
| `OTEL_LOG_USER_PROMPTS=1` | Prompt text on `claude_code.user_prompt` events and on the `claude_code.interaction` span |
| `OTEL_LOG_TOOL_DETAILS=1` | Tool input arguments such as file paths, shell commands, and search patterns on `claude_code.tool_result` events, and real agent, skill, plugin, and MCP server names on the [cost and token metrics](/docs/en/monitoring-usage#cost-counter). Also adds [`classifier_category`](/docs/en/monitoring-usage#tool-decision-event) on `claude_code.tool_decision` events, which holds the policy or built-in rule that the auto mode classifier named when it blocked a call |
| `OTEL_LOG_TOOL_CONTENT=1` | A [`tool.output` span event](/docs/en/monitoring-usage#tool-output-span-event) on `claude_code.tool`, which can contain file contents, Bash output, and results from MCP tools, WebFetch, and WebSearch. Each attribute is truncated at 60 KB by default, configurable via `CLAUDE_CODE_OTEL_CONTENT_MAX_LENGTH`. Requires [tracing](#read-agent-traces) to be enabled. Span attributes carry tool content under [their own gates](/docs/en/monitoring-usage#new-context-gates) |
| `OTEL_LOG_RAW_API_BODIES` | Full Anthropic Messages API request and response JSON as `claude_code.api_request_body` and `claude_code.api_response_body` log events. Set to `1` for inline bodies truncated at [60 KB by default](/docs/en/monitoring-usage#common-configuration-variables), or `file:<dir>` for untruncated bodies on disk with a `body_ref` path in the event. Bodies can include the entire conversation history, with extended-thinking content redacted. Enabling this implies consent to everything the three variables above would reveal |

Leave these unset unless your observability pipeline is approved to store the data your agent handles. To also hide third-party plugin and skill names in [`plugin.name` and `skill.name`](/docs/en/monitoring-usage#cost-counter), set `OTEL_LOG_TOOL_DETAILS=0`. See [Security and privacy](/docs/en/monitoring-usage#security-and-privacy) in the Monitoring reference for attributes and redaction behavior.
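
Because the child process can inherit these variables from your environment, a pre-flight check can confirm that none are on. This is a minimal sketch with hypothetical function names. It conservatively assumes any value other than unset, empty, or `0` enables the variable, which may be stricter than the CLI's own parsing.

```python
import os
from collections.abc import Mapping

CONTENT_VARS = (
    "OTEL_LOG_USER_PROMPTS",
    "OTEL_LOG_TOOL_DETAILS",
    "OTEL_LOG_TOOL_CONTENT",
    "OTEL_LOG_RAW_API_BODIES",
)


def content_flags(env: Mapping[str, str]) -> list[str]:
    """Hypothetical helper: list the content-revealing variables that look enabled."""
    # Assumption: only unset, empty, or "0" counts as off, so "file:<dir>" is flagged.
    return [name for name in CONTENT_VARS if env.get(name, "").strip() not in ("", "0")]


def require_structural_only(per_call_env: Mapping[str, str]) -> None:
    """Hypothetical guard: raise if the merged environment would export content."""
    # Mirrors the Python SDK, which merges env over the inherited environment.
    enabled = content_flags({**os.environ, **per_call_env})
    if enabled:
        raise RuntimeError(f"content export is enabled by: {', '.join(enabled)}")
```

Call `require_structural_only` with the same dictionary you pass as `env`, before calling `query()`.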

## Related documentation

These guides cover adjacent topics for monitoring and deploying agents:

* [Track cost and usage](/docs/en/agent-sdk/cost-tracking): read token and cost data from the message stream without an external backend.
* [Hosting the Agent SDK](/docs/en/agent-sdk/hosting): deploy agents in containers where you can set OpenTelemetry variables at the environment level.
* [Monitoring](/docs/en/monitoring-usage): look up the CLI's environment variables, metrics, and events.