# Agent SDK overview
Source: https://code.claude.com/docs/en/agent-sdk/overview

Build production AI agents with Claude Code as a library

An agent is an application that completes a task by planning its own steps and calling tools that read files, run commands, or edit code. The Agent SDK gives you the same tools, [agent loop](/docs/en/agent-sdk/agent-loop), and context management that power Claude Code, programmable in Python and TypeScript.
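
The plan-then-call-tools cycle is easier to see in miniature. The following is a toy sketch of the general pattern, not the SDK's implementation: `ToolCall`, `run_agent`, `scripted_model`, and the `read_file` tool are hypothetical names, and a scripted function stands in for Claude so the example runs offline.

```python
from dataclasses import dataclass
from typing import Callable, Union


@dataclass
class ToolCall:
    """Hypothetical type: a request from the model to run one tool."""
    name: str
    argument: str


History = list[tuple[str, str]]  # (role, content) pairs
Model = Callable[[History], Union[ToolCall, str]]


def run_agent(
    task: str,
    model: Model,
    tools: dict[str, Callable[[str], str]],
    max_turns: int = 10,
) -> str:
    """Ask the model for a step, run the tool it names, and repeat until done."""
    history: History = [("user", task)]
    for _ in range(max_turns):
        step = model(history)
        if isinstance(step, str):
            return step  # A plain-text reply means the task is finished.
        output = tools[step.name](step.argument)
        # Record the call and its output so the next step can build on them.
        history.append(("tool_call", f"{step.name}({step.argument})"))
        history.append(("tool_result", output))
    raise RuntimeError("turn limit reached before the task finished")


FILES = {"notes.txt": "alpha\nbeta\ngamma"}  # In-memory stand-in for a disk


def scripted_model(history: History) -> Union[ToolCall, str]:
    """Assumption: a fixed script in place of Claude. Read a file, then answer."""
    role, content = history[-1]
    if role == "user":
        return ToolCall("read_file", "notes.txt")
    return f"notes.txt has {len(content.splitlines())} lines"


answer = run_agent(
    "Count the lines in notes.txt",
    scripted_model,
    {"read_file": lambda path: FILES[path]},
)
print(answer)  # notes.txt has 3 lines
```

With the Agent SDK, this loop and the tools come built in, so your code supplies the task and the configuration rather than the loop.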

## Compare the Agent SDK to other Claude tools

The Agent SDK, the CLI, the Client SDK, and Managed Agents differ in who runs the agent, what comes built in, and how you reach it.

| You want to | Use | What you get |
| - | - | - |
| Embed Claude Code's agent in your own Python or TypeScript application, in a process you operate | **Agent SDK** | A library that runs the Claude Code binary, with Claude Code's [capabilities](#capabilities), such as built-in tools, permissions, sessions, and hooks. |
| Do interactive development or run one-off tasks from a terminal | [**Claude Code CLI**](/docs/en/overview) | The terminal interface, built for daily interactive use. |
| Call the Claude API directly from your own code | [**Client SDK**](https://platform.claude.com/docs/en/cli-sdks-libraries/overview) | Direct access to the Claude API from any of the client SDK languages. You write the tool loop yourself, or let the client SDK's beta [tool runner](https://platform.claude.com/docs/en/agents-and-tools/tool-use/tool-runner) drive it. |
| Have Anthropic host the agent, configured through the Claude API | [**Managed Agents**](https://platform.claude.com/docs/en/managed-agents/overview) | A hosted agent harness that runs the agent loop, with sessions in an Anthropic-managed cloud sandbox or a [self-hosted sandbox](https://platform.claude.com/docs/en/managed-agents/self-hosted-sandboxes) on your own infrastructure. Use it from the [SDK for your language](https://platform.claude.com/docs/en/managed-agents/quickstart#install-the-sdk), the `ant` CLI, or the REST API. |

To drive the same agent loop from a language other than Python or TypeScript, [run the CLI as a subprocess](/docs/en/headless) with the `-p` flag and `--output-format json`.
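
The subprocess pattern has three parts: build the command, run it, and parse the JSON it prints. This minimal sketch uses Python for brevity, and the same steps port to any language with a process API and a JSON parser. It assumes the CLI is on your `PATH` as `claude` and that the JSON output includes `result` and `is_error` fields; the helper names are hypothetical.

```python
import json
import subprocess
import sys


def build_command(prompt: str) -> list[str]:
    """Hypothetical helper: argument list for one non-interactive run."""
    # Passing a list avoids shell quoting problems in the prompt.
    return ["claude", "-p", prompt, "--output-format", "json"]


def parse_result(stdout: str) -> str:
    """Hypothetical helper: extract the final text from the JSON output."""
    payload = json.loads(stdout)
    # Assumption: the payload has "is_error" and "result" fields.
    if payload.get("is_error"):
        raise RuntimeError(f"agent run failed: {payload.get('result')}")
    return payload["result"]


def ask(prompt: str) -> str:
    """Run the CLI once; check=True raises on a non-zero exit status."""
    completed = subprocess.run(
        build_command(prompt), capture_output=True, text=True, check=True
    )
    return parse_result(completed.stdout)


# Usage: python ask.py "Summarize this repository"
if __name__ == "__main__" and len(sys.argv) > 1:
    print(ask(sys.argv[1]))
```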

## Capabilities

These Claude Code capabilities are available in the SDK:

| Capability | What it does | Learn more |
| - | - | - |
| Built-in tools | Read, write, and edit files, run commands, and search the web | [Tools reference](/docs/en/tools-reference) |
| Hooks | Run custom code at key points in the agent lifecycle | [Hooks](/docs/en/agent-sdk/hooks) |
| Subagents | Spawn specialized agents for focused subtasks | [Subagents](/docs/en/agent-sdk/subagents) |
| MCP | Connect external tools and data sources via the Model Context Protocol | [MCP](/docs/en/agent-sdk/mcp) |
| Permissions | Control which tools run automatically and which need approval | [Permissions](/docs/en/agent-sdk/permissions) |
| Sessions | Maintain context across exchanges, and resume or fork a session later | [Sessions](/docs/en/agent-sdk/sessions) |
| Skills, commands, and memory | Load automatically from your project's `.claude/` and from `~/.claude/`, as in Claude Code | [Skills](/docs/en/agent-sdk/skills), [Commands](/docs/en/agent-sdk/skills#commands-in-agent-sdk-sessions), [Memory](/docs/en/agent-sdk/modifying-system-prompts#claude-md-files-for-project-level-instructions), [Configuration loading](/docs/en/agent-sdk/claude-code-features) |
| Plugins | Package skills, agents, hooks, and MCP servers, and load them by local path | [Plugins](/docs/en/agent-sdk/plugins) |
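
These capabilities combine in one configuration. The sketch below pairs built-in tools and permissions with a hook that inspects shell commands before they run. It assumes the Python package `claude_agent_sdk` exposes `ClaudeAgentOptions`, `ClaudeSDKClient`, and `HookMatcher`, and that a `PreToolUse` hook denies a call by returning the dictionary shown; confirm both against the Hooks page. The function names are hypothetical.

```python
import asyncio
import sys
from typing import Any, Optional


async def deny_recursive_delete(
    input_data: dict[str, Any], tool_use_id: Optional[str], context: Any
) -> dict[str, Any]:
    """Hypothetical PreToolUse hook: refuse commands that contain 'rm -rf'."""
    command = input_data.get("tool_input", {}).get("command", "")
    if "rm -rf" in command:
        # Assumption: this is the output shape that denies a tool call.
        return {
            "hookSpecificOutput": {
                "hookEventName": "PreToolUse",
                "permissionDecision": "deny",
                "permissionDecisionReason": "Recursive deletes are blocked.",
            }
        }
    return {}  # No decision: normal permission rules apply.


async def main(prompt: str) -> None:
    # Imported here so the hook can be unit tested without the SDK installed.
    from claude_agent_sdk import ClaudeAgentOptions, ClaudeSDKClient, HookMatcher

    options = ClaudeAgentOptions(
        allowed_tools=["Read", "Grep", "Bash"],  # Run without an approval prompt
        hooks={
            "PreToolUse": [
                HookMatcher(matcher="Bash", hooks=[deny_recursive_delete])
            ]
        },
    )
    async with ClaudeSDKClient(options=options) as client:
        await client.query(prompt)
        async for message in client.receive_response():
            print(message)


# Usage: python guarded_agent.py "List the largest files in this project"
if __name__ == "__main__" and len(sys.argv) > 1:
    asyncio.run(main(sys.argv[1]))
```

A substring check like this one illustrates the mechanism but is easy to bypass (for example, with `rm -fr`), so it is not a security boundary on its own.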

## Get started

Follow the [Quickstart](/docs/en/agent-sdk/quickstart) to install the SDK, set your API key, and build a first agent that finds and fixes bugs in existing code.
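
As a rough preview, a bug-fixing agent might look like the sketch below. It assumes the SDK is installed with `pip install claude-agent-sdk`, that the key is read from the `ANTHROPIC_API_KEY` environment variable, and that the package exposes `query`, `ClaudeAgentOptions`, and `ResultMessage`. The helper names and prompt wording are hypothetical, and the Quickstart's own code may differ.

```python
import asyncio
import os
import sys
from typing import Mapping


def has_api_key(env: Mapping[str, str]) -> bool:
    """Hypothetical check; assumes API key auth through ANTHROPIC_API_KEY."""
    return bool(env.get("ANTHROPIC_API_KEY", "").strip())


def build_prompt(path: str) -> str:
    """Hypothetical task description for the file to repair."""
    return f"Review {path} for bugs that would cause crashes, and fix them."


async def fix_bugs(path: str) -> None:
    # Imported here so the helpers can be tested without the SDK installed.
    from claude_agent_sdk import ClaudeAgentOptions, ResultMessage, query

    options = ClaudeAgentOptions(
        allowed_tools=["Read", "Edit", "Glob"],
        permission_mode="acceptEdits",  # Apply file edits without prompting
    )
    # query() streams messages while the agent loop runs.
    async for message in query(prompt=build_prompt(path), options=options):
        if isinstance(message, ResultMessage):
            print(message.result)


# Usage: python fix_bugs.py path/to/file.py
if __name__ == "__main__" and len(sys.argv) > 1:
    if not has_api_key(os.environ):
        sys.exit("Set ANTHROPIC_API_KEY before running this script.")
    asyncio.run(fix_bugs(sys.argv[1]))
```

Because this configuration edits files without asking, run it on code that is under version control so you can review the diff.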

> [!NOTE]
>
> Unless previously approved, Anthropic does not allow third-party developers to offer claude.ai login or rate limits for their products, including agents built on the Claude Agent SDK. Use the API key authentication methods described in the [Quickstart](/docs/en/agent-sdk/quickstart) instead.

## Changelog

View the full changelog for SDK updates, bug fixes, and new features:

* **TypeScript SDK**: [view CHANGELOG.md](https://github.com/anthropics/claude-agent-sdk-typescript/blob/main/CHANGELOG.md)
* **Python SDK**: [view CHANGELOG.md](https://github.com/anthropics/claude-agent-sdk-python/blob/main/CHANGELOG.md)

## Report bugs

If you encounter bugs or issues with the Agent SDK:

* **TypeScript SDK**: [report issues on GitHub](https://github.com/anthropics/claude-agent-sdk-typescript/issues)
* **Python SDK**: [report issues on GitHub](https://github.com/anthropics/claude-agent-sdk-python/issues)

## Branding guidelines

For partners integrating the Claude Agent SDK, Claude branding is optional. If you reference Claude in your product, follow these rules:

**Allowed:**

* "Claude Agent", preferred for dropdown menus
* "Claude", when within a menu already labeled "Agents"
* "{YourAgentName} Powered by Claude", if you have an existing agent name

**Not permitted:**

* "Claude Code" or "Claude Code Agent"
* Claude Code-branded ASCII art or visual elements that mimic Claude Code

Your product should maintain its own branding and not appear to be Claude Code or any Anthropic product. For questions about branding compliance, contact the Anthropic [sales team](https://www.anthropic.com/contact-sales).

## License and terms

Use of the Claude Agent SDK is governed by [Anthropic's Commercial Terms of Service](https://www.anthropic.com/legal/commercial-terms), including when you use it to power products and services that you make available to your own customers and end users, except to the extent a specific component or dependency is covered by a different license as indicated in that component's LICENSE file.

## Next steps

These resources cover deeper technical detail and example projects for building with the Agent SDK.

* [Quickstart](/docs/en/agent-sdk/quickstart): build a first agent that finds and fixes bugs
* [Migration guide](/docs/en/agent-sdk/migration-guide): migrate from the Claude Code SDK packages to the Agent SDK
* [Agent loop](/docs/en/agent-sdk/agent-loop): how Claude plans, calls tools, and decides when a task is done
* [Example agents](https://github.com/anthropics/claude-agent-sdk-demos): demo apps for local development
* [TypeScript SDK](/docs/en/agent-sdk/typescript): full TypeScript API reference and examples
* [Python SDK](/docs/en/agent-sdk/python): full Python API reference and examples
* [Agent harness design](https://claude.com/blog/a-harness-for-every-task-dynamic-workflows-in-claude-code): how the Claude Code team uses dynamic workflows to orchestrate many subagents at once