# Configure permissions
Source: https://code.claude.com/docs/en/agent-sdk/permissions

Control how your agent uses tools with permission modes, hooks, and declarative allow/deny rules.

The Claude Agent SDK provides permission controls to manage how Claude uses tools. Use permission modes and rules to define what's allowed automatically, and the [`canUseTool` callback](/docs/en/agent-sdk/user-input) to handle calls that still need approval.

## How permissions are evaluated

When Claude requests a tool, Claude Code checks the call against the following steps, in order. Each step can decide the call, send it to your `canUseTool` callback, or pass it to the next step:

**1. Hooks**

Claude Code runs your [hooks](/docs/en/agent-sdk/hooks). A hook can deny the call outright or pass it on. A hook that returns `allow` doesn't skip the deny-rule and ask-rule steps, which are evaluated regardless of the hook result.

A `PreToolUse` hook that returns `allow` also can't approve an `rm` or `rmdir` command whose target Claude Code recognizes as a [critical path](/docs/en/permission-modes#critical-paths), such as `rm -rf ~`. For what that `allow` does in plan mode, see [Hook approvals in plan mode](/docs/en/permissions#hook-approvals-in-plan-mode).

**2. Deny rules**

If a deny rule from `disallowed_tools` or from a [settings file the SDK loads](#rules-in-settings-files) matches, the call is denied and [`canUseTool`](/docs/en/agent-sdk/user-input) isn't called. The call is denied this way even in [`bypassPermissions`](#bypass-permissions-mode-bypasspermissions) mode and when a hook returned `allow`.

**3. Ask rules**

Claude Code checks `ask` rules from [settings.json](/docs/en/settings-reference#permission-settings). If an ask rule applies, the call falls through to your [`canUseTool` callback](/docs/en/agent-sdk/user-input) for confirmation, even in `bypassPermissions` mode. With sandboxing on, see [when a bare `Bash` ask rule applies](/docs/en/permissions#how-permissions-interact-with-sandboxing).

Tools that require user interaction behave the same way. `AskUserQuestion` and MCP tools whose server sets [`_meta["anthropic/requiresUserInteraction"]`](/docs/en/mcp#require-approval-for-a-specific-tool) fall through to the callback, even when an allow rule matches. In `dontAsk` mode, calls to both kinds of tool are denied instead, because that mode turns each prompt into a denial. The MCP annotation requires Claude Code v2.1.199 or later.

[claude.ai connector](/docs/en/mcp#organization-controls-on-connector-tools) tools your organization has set to `ask` also leave the flow at this step. Every call to such a tool falls through to the callback, even in `bypassPermissions` mode and even when an allow rule matches. The callback receives the reason `Your organization requires approval for this tool`. In `dontAsk` mode, the call is denied instead, because that mode never prompts.

In the TypeScript SDK, if you set a custom tool's `permission_policy` to [`always_ask`](/docs/en/agent-sdk/custom-tools#require-approval-for-specific-tools), no allow rule approves its calls, not even an `allowedTools` entry. In `dontAsk` mode Claude Code denies those calls, and in `auto`, `plan`, or `bypassPermissions` mode it [can approve them](/docs/en/agent-sdk/typescript#permission-modes-that-can-approve-an-always_ask-call) before your callback runs.

**4. Permission mode**

Claude Code applies the active [permission mode](#permission-modes):

* In [`bypassPermissions` mode](#bypass-permissions-mode-bypasspermissions), Claude Code approves each call that reaches this step unless it's one of the [actions no mode auto-approves](/docs/en/permission-modes#actions-no-mode-auto-approves).
* In `acceptEdits` mode, Claude Code approves the file operations listed under [Accept edits mode](#accept-edits-mode-acceptedits).
* In `plan` mode, some calls reach your callback, and others can go to auto mode's classifier instead. For more information, see [Plan mode](#plan-mode-plan).
* In `default` and `dontAsk` mode, the call goes on to the allow rules.
* For `auto` mode, see [Auto mode](#auto-mode-auto).

**5. Allow rules**

Claude Code checks `allow` rules from `allowed_tools` and settings.json. Most calls that match a rule are approved. Exceptions include the calls under [Handle calls that an allow rule doesn't approve](#calls-an-allow-rule-never-approves). Calls that don't need a rule, such as a file read inside your working directories or a [read-only Bash command](/docs/en/permissions#read-only-commands), are approved at this step too.

**6. canUseTool callback**

If no earlier step resolves the request, Claude Code calls your [`canUseTool` callback](/docs/en/agent-sdk/user-input) for a decision. In `dontAsk` mode, this step is skipped and the call is denied, though a [mod](/docs/en/plugins/mods/overview) you installed can still approve [some such calls](/docs/en/permissions#precedence-among-rules-hooks-and-mods).

In the TypeScript SDK, if you set [`permissionPrompts: 'none'`](/docs/en/agent-sdk/typescript#options), your callback isn't called at this step. A [`PermissionRequest` hook](/docs/en/hooks#permissionrequest) still gets a chance to decide, and if it doesn't, Claude Code denies the call. The option requires Claude Code v2.1.259 or later.

![Diagram of the six-step permission evaluation flow matching the steps above: a tool request passes through hooks, deny rules, ask rules, permission mode, allow rules, and canUseTool. Hooks, deny rules, and canUseTool can route down to Blocked; permission mode bypass, allow rules, and canUseTool can route up to Execute; ask rules route to canUseTool.](https://mintcdn.com/claude-code/gL7ZNMqlDOLl_1GR/images/agent-sdk/permissions-flow.svg?fit=max\&auto=format\&n=gL7ZNMqlDOLl_1GR\&q=85\&s=7e32b1985e8021ea3e20c937421ff212)
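
The order of the six steps can be modeled as a chain of early returns. This is a minimal sketch, not Claude Code's implementation: `Policy` and `evaluate` are hypothetical names, rules match on bare tool names only, and `plan` mode, `auto` mode, hook approvals, mods, path scope, and the actions no mode auto-approves are left out. In `dontAsk` mode it denies a call that an ask rule matches, since that mode turns each prompt into a denial.

```python
from dataclasses import dataclass, field

FILE_EDIT_TOOLS = {"Edit", "Write", "NotebookEdit"}


@dataclass
class Policy:
    """Hypothetical holder for what each step reads (not an SDK type)."""

    mode: str = "default"
    hook_denies: set = field(default_factory=set)
    deny: set = field(default_factory=set)
    ask: set = field(default_factory=set)
    allow: set = field(default_factory=set)


def evaluate(tool, policy, needs_approval=True):
    """Return "allow", "deny", or "callback" for one tool call."""
    # dontAsk turns each prompt into a denial, including ask rules.
    prompt = "deny" if policy.mode == "dontAsk" else "callback"

    if tool in policy.hook_denies:  # 1. Hooks can deny; a hook allow doesn't skip steps 2 and 3
        return "deny"
    if tool in policy.deny:  # 2. Deny rules hold in every mode
        return "deny"
    if tool in policy.ask:  # 3. Ask rules prompt even in bypassPermissions
        return prompt
    if policy.mode == "bypassPermissions":  # 4. Permission mode
        return "allow"
    if policy.mode == "acceptEdits" and tool in FILE_EDIT_TOOLS:
        return "allow"
    if tool in policy.allow or not needs_approval:  # 5. Allow rules
        return "allow"
    return prompt  # 6. canUseTool callback


bypass = Policy(mode="bypassPermissions", deny={"Bash"}, ask={"WebFetch"})
print(evaluate("Bash", bypass))  # deny
print(evaluate("WebFetch", bypass))  # callback
print(evaluate("Edit", bypass))  # allow
```

Because deny and ask rules are checked before the mode, `bypassPermissions` can't override them.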

> [!NOTE]
>
> If you load a plugin that contains a [mod](/docs/en/plugins/mods/overview), see [where a mod's decisions fit among rules and hooks](/docs/en/permissions#precedence-among-rules-hooks-and-mods).

### `CLAUDE_SDK_CAN_USE_TOOL_SHADOWED` warning

If your TypeScript app prints a `CLAUDE_SDK_CAN_USE_TOOL_SHADOWED` warning, some tool calls can be approved without reaching your `canUseTool` callback. If your callback already receives every call you want to check, leave your configuration as it is.

To find which option approves those calls, read the warning's text:

* **`permissionMode: 'bypassPermissions'`**: the warning starts with `canUseTool will not be invoked: permissionMode 'bypassPermissions'`. To check the approved calls, put your callback's checks in a [`PreToolUse` hook](/docs/en/agent-sdk/hooks), which runs for those calls too.
* **An `allowedTools` entry that is only a tool name, such as `"Read"`**: the warning lists each such entry after `canUseTool will not be invoked for:`.

  To clear the warning, remove each listed entry from `allowedTools`. In [`default` mode](#permission-modes), calls that need approval then reach your callback, unless another [allow rule](#allow-and-deny-rules) matches them.
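
The cleanup is plain list filtering in any language. This sketch picks out the entries that have no parenthesized scope, such as `"Read"`; `bare_entries` is a hypothetical helper, and the warning's own list is the authority on which entries to remove.

```python
def bare_entries(allowed_tools):
    """Hypothetical helper: return entries that have no "(scope)" part."""
    return [entry for entry in allowed_tools if "(" not in entry]


allowed = ["Read", "Bash(npm test *)", "Grep"]
shadowing = bare_entries(allowed)
trimmed = [entry for entry in allowed if entry not in shadowing]

print(shadowing)  # ['Read', 'Grep']
print(trimmed)  # ['Bash(npm test *)']
```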

## Allow and deny rules

To approve some tool calls in advance and block others, add allow and deny rules with these options:

* **TypeScript**: `allowedTools` and `disallowedTools`
* **Python**: `allowed_tools` and `disallowed_tools`

Claude can still call any tool in the session that you omit from both options. If the call needs approval, it falls through to the [permission mode](#permission-modes).

The following table shows the effect of example entries:

| Option | Effect |
| :- | :- |
| `allowed_tools=["Read", "Grep"]` | `Read` and `Grep` are auto-approved, apart from [reads from network paths](/docs/en/permissions#network-paths). |
| `disallowed_tools=["Bash"]` | The `Bash` tool definition is removed from the request. |
| `disallowed_tools=["Bash(rm *)"]` | `Bash` stays available. Calls matching `rm *` [as written](/docs/en/permissions#bash-rule-limits) are denied in every permission mode, including `bypassPermissions`. Other `Bash` calls, including `/bin/rm`, fall through to the permission mode. |
| `disallowed_tools=["*"]` | The rule matches every tool. Deny rules support tool-name globs, so `"mcp__*"` likewise matches every MCP tool across all servers. |
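
The deny rows show why a scoped rule matches the command as written. This sketch approximates that matching with Python's `fnmatch` globs, which is a simplification: Claude Code's matcher has its own rules, for example for compound commands. `deny_matches` and the tool name `mcp__github__get_issue` are hypothetical.

```python
from fnmatch import fnmatchcase


def deny_matches(rule, tool, argument=""):
    """Hypothetical approximation of whether a deny rule matches a call."""
    name, paren, scope = rule.partition("(")
    if not fnmatchcase(tool, name):  # the name part may be a glob such as "mcp__*"
        return False
    if not paren:  # bare name or name glob: covers every call to the tool
        return True
    # Claude Code splits compound commands and strips wrappers before matching; this sketch doesn't.
    return fnmatchcase(argument, scope[:-1])


print(deny_matches("Bash(rm *)", "Bash", "rm -rf build"))  # True
print(deny_matches("Bash(rm *)", "Bash", "/bin/rm -rf build"))  # False
print(deny_matches("mcp__*", "mcp__github__get_issue"))  # True
```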

Allow rules accept tool-name globs only after a literal `mcp__<server>__` prefix that names one server you configured, as in these examples:

* `mcp__puppeteer__*` matches every tool from the `puppeteer` server
* `mcp__github__get_*` matches the `get_` tools from the `github` server

A glob that doesn't name a server, such as `allowed_tools=["*"]` or `allowed_tools=["mcp__*"]`, is ignored and doesn't auto-approve anything.
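
The prefix requirement can be expressed as a small check. This is a sketch for tool-name entries only, using `fnmatch`-style globs; `allow_entry_matches` and the `get_issue` and `create_issue` tool names are hypothetical.

```python
from fnmatch import fnmatchcase


def allow_entry_matches(entry, tool, servers):
    """Hypothetical model of tool-name matching in an allow list."""
    if "*" not in entry:
        # A bare mcp__<server> entry matches any tool from that server.
        if entry in [f"mcp__{server}" for server in servers]:
            return tool.startswith(f"{entry}__")
        return entry == tool
    # A glob counts only after a literal mcp__<server>__ prefix for a configured server.
    if not any(entry.startswith(f"mcp__{server}__") for server in servers):
        return False
    return fnmatchcase(tool, entry)


servers = ["github", "puppeteer"]
print(allow_entry_matches("mcp__github__get_*", "mcp__github__get_issue", servers))  # True
print(allow_entry_matches("mcp__github__get_*", "mcp__github__create_issue", servers))  # False
print(allow_entry_matches("mcp__*", "mcp__github__get_issue", servers))  # False
```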

### Allow a whole tool or only matching calls

Which calls an allow rule approves depends on how you write it:

* **Bare name**: an entry like `Edit` auto-approves most calls to that tool. Exceptions include `Edit` and `Write` calls on [protected paths](/docs/en/permission-modes#protected-paths) in a local session, and the [actions no mode auto-approves](/docs/en/permission-modes#actions-no-mode-auto-approves).
* **Scoped rule**: an entry like `Bash(npm test *)` auto-approves calls that match it, and other `Bash` calls that need approval fall through to the permission mode.

> [!WARNING]
>
> Calls approved by an allow rule, `acceptEdits` mode, or `bypassPermissions` mode silently skip the permission checks in your [`canUseTool` callback](/docs/en/agent-sdk/user-input). To check those calls, use a [`PreToolUse` hook](/docs/en/agent-sdk/hooks), which runs for them too.
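
A check that has to run even for pre-approved calls can live in a `PreToolUse` hook. This is a minimal sketch: `block_env_edits` and the `.env` policy are hypothetical, and the callback signature, the `tool_input` field, and the `hookSpecificOutput` shape are assumptions to confirm against the [hooks guide](/docs/en/agent-sdk/hooks).

```python
import asyncio
from pathlib import PurePosixPath


# Assumption: hook callbacks take (input_data, tool_use_id, context) and return a dict.
async def block_env_edits(input_data, tool_use_id, context):
    """Hypothetical hook: deny calls whose file_path names a .env file."""
    path = input_data.get("tool_input", {}).get("file_path", "")
    if PurePosixPath(path).name == ".env":
        return {
            "hookSpecificOutput": {
                "hookEventName": "PreToolUse",
                "permissionDecision": "deny",
                "permissionDecisionReason": "Edits to .env files are blocked",
            }
        }
    return {}  # no decision: the call continues to the next step


# Call the hook directly with a sample payload.
sample = {"tool_name": "Edit", "tool_input": {"file_path": "/work/app/.env"}}
result = asyncio.run(block_env_edits(sample, None, None))
print(result["hookSpecificOutput"]["permissionDecision"])  # deny
```

Registered for the `Edit` and `Write` tools, a hook like this would still run when `allowed_tools` contains a bare `Edit` entry.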

### Handle calls that an allow rule doesn't approve

If calls to a tool you allowed still reach your `canUseTool` callback, check whether they appear in the following list or are [reads from a network path](/docs/en/permissions#network-paths) by a file-reading tool. No [allow rule](#allow-and-deny-rules) approves either kind of call.

In [`dontAsk` mode](#permission-modes), Claude Code denies most of these calls without calling your callback. In other modes, handle the listed calls as follows:

* `AskUserQuestion`, MCP tools marked [`_meta["anthropic/requiresUserInteraction"]`](/docs/en/mcp#require-approval-for-a-specific-tool), and connector tools [your organization set to `ask`](/docs/en/mcp#organization-controls-on-connector-tools): answer them in the callback. [Handle clarifying questions](/docs/en/agent-sdk/user-input#handle-clarifying-questions) shows how to answer `AskUserQuestion`. A connector call arrives with the reason `Your organization requires approval for this tool`.
* Custom tools your application marks [`always_ask`](/docs/en/agent-sdk/custom-tools#require-approval-for-specific-tools): decide the call in the callback. To stop these calls from arriving, [change the policy mid-session](/docs/en/agent-sdk/typescript#mcpsdkserverconfigwithinstance). In `auto`, `plan`, and `bypassPermissions` mode, the call can instead be approved before the callback runs, in the cases listed under [Permission modes that can approve an `always_ask` call](/docs/en/agent-sdk/typescript#permission-modes-that-can-approve-an-always_ask-call).
* `RemoteTrigger` tool calls that create, change, or run a [cloud scheduled task](/docs/en/routines): allow or deny each call that reaches the callback. `bypassPermissions` mode approves these calls before the callback runs, and [auto mode's classifier](/docs/en/permission-modes#eliminate-prompts-with-auto-mode) can too.
* Recognized `rm` and `rmdir` [critical-path removals](/docs/en/permission-modes#critical-paths): allow or deny each removal that reaches the callback. For which permission modes ask and which deny, see [Critical-path removals in each permission mode](/docs/en/permission-modes#critical-path-removals-in-each-permission-mode).
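
One way to organize a callback for these cases is to keep the routing in a plain function and translate its result into the SDK's allow or deny response. This is a sketch of one possible app policy: `route_call` and its return values are hypothetical, and it assumes a Bash call carries its text in a `command` field.

```python
def route_call(tool_name, tool_input):
    """Hypothetical policy: return "answer", "deny", or "prompt_user"."""
    if tool_name == "AskUserQuestion":
        return "answer"  # collect the user's answers and send them back
    if tool_name == "RemoteTrigger":
        return "deny"  # example choice: this app never manages scheduled tasks
    if tool_name == "Bash":
        # Assumption: the shell text is in tool_input["command"].
        words = tool_input.get("command", "").split()
        if words and words[0] in {"rm", "rmdir"}:
            return "deny"  # refuse any direct removal that reaches the callback
    # Connector tools, always_ask tools, and anything else go to a person.
    return "prompt_user"


print(route_call("Bash", {"command": "rm -rf ~"}))  # deny
print(route_call("AskUserQuestion", {}))  # answer
```

The first-word check is deliberately coarse and isn't Claude Code's critical-path detection, so treat it as a policy for calls that already reached the callback rather than as a safety boundary.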

### Lock down an agent

For a locked-down agent, pair `allowedTools` with `permissionMode: "dontAsk"`:

```typescript theme={null}
const options = {
  allowedTools: ["Read", "Glob", "Grep"],
  permissionMode: "dontAsk" as const
};
```

The listed `Read`, `Glob`, and `Grep` calls are approved, apart from the [actions no mode auto-approves](/docs/en/permission-modes#actions-no-mode-auto-approves) and [reads from network paths](/docs/en/permissions#network-paths). Every other call that would prompt is denied instead, though a [mod](/docs/en/plugins/mods/overview) you installed can still approve [some of those calls](/docs/en/permissions#precedence-among-rules-hooks-and-mods).

Calls that need no approval in `default` mode run whether or not you list them. These include [read-only Bash commands](/docs/en/permissions#read-only-commands), tools like `Agent` that don't ask before running, and file reads inside your working directories. To hide a built-in tool from Claude entirely rather than deny its calls, add its bare name to `disallowedTools`.
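
As a sketch of the same setup in Python with two tools hidden, the following options also remove `Bash` and `Agent`, whose no-approval calls would otherwise still run. The name `locked_down` and the choice of hidden tools are illustrative.

```python
# Hypothetical option set; the keys are the Python option names from this page.
locked_down = {
    "allowed_tools": ["Read", "Glob", "Grep"],  # approved in advance
    "disallowed_tools": ["Bash", "Agent"],  # bare names hide these tools entirely
    "permission_mode": "dontAsk",  # deny whatever would otherwise prompt
}

# A tool listed in both would be denied, because deny rules run before allow rules.
overlap = set(locked_down["allowed_tools"]) & set(locked_down["disallowed_tools"])
print(overlap)  # set()
```

Pass the options with `ClaudeAgentOptions(**locked_down)`.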

> [!WARNING]
>
> In [`bypassPermissions` mode](#bypass-permissions-mode-bypasspermissions), Claude Code also approves most calls to tools you didn't list in `allowed_tools`, such as shell commands and file edits. To block specific tools, use the `disallowed_tools` option.

### Set rules in settings files

You can configure allow, deny, and ask rules in `.claude/settings.json`. Claude Code reads these rules by default. If you set the `setting_sources` option (TypeScript: `settingSources`), include `"project"` for them to apply. See [Permission settings](/docs/en/settings-reference#permission-settings) for the rule syntax.

For when allow rules in a project's `.claude/settings.json` apply, see [Project allow rules and workspace trust](/docs/en/permissions#project-allow-rules-and-workspace-trust).
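
This sketch writes a project settings file with one rule of each kind. It assumes the rules go in `allow`, `ask`, and `deny` lists under a `permissions` key, which you can confirm in [Permission settings](/docs/en/settings-reference#permission-settings). `write_project_rules` and the example rules are hypothetical.

```python
import json
import tempfile
from pathlib import Path


def write_project_rules(project_dir, allow, ask, deny):
    """Hypothetical helper. Overwrites any existing .claude/settings.json."""
    path = Path(project_dir) / ".claude" / "settings.json"
    path.parent.mkdir(parents=True, exist_ok=True)
    # Assumption: rules live under permissions.allow, .ask, and .deny.
    settings = {"permissions": {"allow": allow, "ask": ask, "deny": deny}}
    path.write_text(json.dumps(settings, indent=2))
    return path


with tempfile.TemporaryDirectory() as project:
    written = write_project_rules(
        project,
        allow=["Bash(npm test *)"],
        ask=["Bash(git push *)"],
        deny=["Bash(rm *)"],
    )
    loaded = json.loads(written.read_text())

# If you set setting_sources at all, include "project" so the file applies.
options = {"setting_sources": ["project"]}
```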

### Path patterns in rules

Scoped rules for `Read` and `Edit` take a path pattern. `Edit(path)` rules govern all built-in tools that write files, including `Write` and `NotebookEdit`, so write a path rule for any of them as `Edit(path)`. If you write a path rule as `Write(path)` or `NotebookEdit(path)`, it [matches no call](/docs/en/permissions#path-rules-that-never-match) and has no effect.

In `allowed_tools` and `disallowed_tools`, start a path pattern with `//` for an absolute path, or with a single `/` for a path inside the session's working directory:

* **`//path`**: with a deny rule of `Edit(//secrets/**)`, Claude Code blocks Claude's file tools from writing under `/secrets` on disk. A script that Claude runs and that opens files itself can still write under `/secrets`. To keep sandboxed commands from writing there, turn on [Bash sandboxing](/docs/en/sandboxing) and add the path to the [`denyWrite` setting](/docs/en/settings-reference#sandbox-filesystem-denywrite).
* **`/path`**: `Edit(/secrets/**)` matches the `secrets` directory inside the working directory.
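
The two prefixes differ by one character but point at different directories. This sketch shows where each one is anchored, assuming POSIX paths; `resolve_pattern` and the `/work/app` working directory are hypothetical.

```python
from pathlib import PurePosixPath


def resolve_pattern(pattern, cwd):
    """Hypothetical helper: anchor a "//" or "/" path pattern on disk."""
    if pattern.startswith("//"):  # check this first, since "//" also starts with "/"
        return pattern[1:]  # absolute path
    if pattern.startswith("/"):
        return str(PurePosixPath(cwd) / pattern[1:])  # inside the working directory
    raise ValueError("other prefixes aren't modeled in this sketch")


print(resolve_pattern("//secrets/**", "/work/app"))  # /secrets/**
print(resolve_pattern("/secrets/**", "/work/app"))  # /work/app/secrets/**
```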

For other ways to start a path pattern, see [Read and Edit rules](/docs/en/permissions#read-and-edit).

## Permission modes

Permission modes provide global control over how Claude uses tools. You can set the permission mode when calling `query()` or change it dynamically during streaming sessions.

With Claude Code v2.1.302 or later, your app starts in `default` mode unless you set a permission mode or its settings files supply one through [`permissions.defaultMode`](/docs/en/settings-reference#permissions-defaultmode). In `default` mode, Claude Code denies any tool call that needs approval unless you approve it through an allow rule, hook, `canUseTool` callback, or permission prompt tool. If tool calls are denied, see [Tool calls denied in `claude -p` and Agent SDK runs](/docs/en/permission-modes#which-mode-a-non-interactive-run-starts-in).

### Available modes

The SDK supports these permission modes:

| Mode | Description | Tool behavior |
| :- | :- | :- |
| `default` | Standard permission behavior | No mode-based auto-approvals; calls that need approval and match no allow rule trigger your `canUseTool` callback |
| `dontAsk` | Deny calls that need approval | Calls that would show a permission prompt are denied without calling `canUseTool`, though a [mod](/docs/en/plugins/mods/overview) you installed can still approve [some of those calls](/docs/en/permissions#precedence-among-rules-hooks-and-mods). [Most calls that match an allow rule](#calls-an-allow-rule-never-approves) still run |
| `acceptEdits` | Auto-accept file edits | File edits and [filesystem operations](#accept-edits-mode-acceptedits) (`mkdir`, `rm`, `mv`, etc.) inside your [working directories](/docs/en/permissions#working-directories) are automatically approved |
| `bypassPermissions` | Bypass permission checks | Tools run without permission prompts, except for the [actions no mode auto-approves](/docs/en/permission-modes#actions-no-mode-auto-approves) and, outside a [cloud session](/docs/en/claude-code-on-the-web), custom tools your application [marks `always_ask`](/docs/en/agent-sdk/custom-tools#require-approval-for-specific-tools). Use with caution |
| `plan` | Planning mode | Claude explores and plans. For which calls reach your `canUseTool` callback, see [Plan mode](#plan-mode-plan) |
| `auto` | Model-classified approvals | A model classifier reviews actions such as shell commands and network requests, allowing or blocking each one it reviews. See [Auto mode](/docs/en/permission-modes#eliminate-prompts-with-auto-mode) for availability and the decision order |

> [!WARNING]
>
> **Subagent inheritance:** If your main session is in [plan mode](/docs/en/permission-modes#analyze-before-you-edit-with-plan-mode), a subagent whose [`AgentDefinition`](/docs/en/agent-sdk/typescript#agentdefinition) sets `permissionMode: "acceptEdits"` still runs in plan mode. Plan mode applies to the subagents you define too, so that handing work to one doesn't get around reviewing the plan first.
>
> A subagent inherits `plan`, `acceptEdits`, `auto`, or `bypassPermissions` mode from the main session. When the main session is in `default` or `dontAsk` mode, the subagent runs in the mode you set for it. Even then, Claude Code never applies a `"bypassPermissions"` value, and applies an `"auto"` value only when [auto mode is available](/docs/en/permission-modes#eliminate-prompts-with-auto-mode) to that subagent. The `bypassPermissions` exception requires Claude Code v2.1.267 or later.
>
> Subagents may have different system prompts and less constrained behavior than your main agent, so inheriting `bypassPermissions` grants them full, autonomous system access. The [actions no mode auto-approves](/docs/en/permission-modes#actions-no-mode-auto-approves) still apply.
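
The inheritance rules reduce to a short function. This is a sketch, not the SDK's logic: `subagent_mode` is a hypothetical name, and it returns `None` when the subagent's own value isn't applied.

```python
INHERITED_MODES = {"plan", "acceptEdits", "auto", "bypassPermissions"}


def subagent_mode(main_mode, requested, auto_available=False):
    """Hypothetical model of the mode a subagent ends up in."""
    if main_mode in INHERITED_MODES:
        return main_mode  # the subagent's own value is ignored
    if requested == "bypassPermissions":
        return None  # Claude Code never applies this value
    if requested == "auto" and not auto_available:
        return None  # applied only when auto mode is available
    return requested


print(subagent_mode("plan", "acceptEdits"))  # plan
print(subagent_mode("default", "acceptEdits"))  # acceptEdits
print(subagent_mode("default", "auto", auto_available=True))  # auto
```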

### Set permission mode

You can set the permission mode once when starting a query, or change it dynamically while the session is active.

> **At query time**
>
> Pass `permission_mode` (Python) or `permissionMode` (TypeScript) when creating a query.
>
> ```python Python theme={null}
> import asyncio
> from claude_agent_sdk import query, ClaudeAgentOptions
>
>
> async def main():
>     async for message in query(
>         prompt="Help me refactor this code",
>         options=ClaudeAgentOptions(
>             permission_mode="default",  # Set the mode here
>         ),
>     ):
>         if hasattr(message, "result"):
>             print(message.result)
>
>
> asyncio.run(main())
> ```
>
> ```typescript TypeScript theme={null}
> import { query } from "@anthropic-ai/claude-agent-sdk";
>
> async function main() {
>   for await (const message of query({
>     prompt: "Help me refactor this code",
>     options: {
>       permissionMode: "default" // Set the mode here
>     }
>   })) {
>     if ("result" in message) {
>       console.log(message.result);
>     }
>   }
> }
>
> main();
> ```

> **During streaming**
>
> Call `set_permission_mode()` (Python) or `setPermissionMode()` (TypeScript) to change the mode mid-session. For example, switch to `acceptEdits` after you review Claude's initial approach. The new mode takes effect immediately.
>
> ```python Python theme={null}
> import asyncio
> from claude_agent_sdk import ClaudeSDKClient, ClaudeAgentOptions
>
>
> async def main():
>     async with ClaudeSDKClient(
>         options=ClaudeAgentOptions(
>             permission_mode="default",  # Start in default mode
>         )
>     ) as client:
>         await client.query("Help me refactor this code")
>
>         # Change mode dynamically mid-session
>         await client.set_permission_mode("acceptEdits")
>
>         # Process messages with the new permission mode
>         async for message in client.receive_response():
>             if hasattr(message, "result"):
>                 print(message.result)
>
>
> asyncio.run(main())
> ```
>
> ```typescript TypeScript theme={null}
> import { query } from "@anthropic-ai/claude-agent-sdk";
>
> async function main() {
>   const q = query({
>     prompt: "Help me refactor this code",
>     options: {
>       permissionMode: "default" // Start in default mode
>     }
>   });
>
>   // Change mode dynamically mid-session
>   await q.setPermissionMode("acceptEdits");
>
>   // Process messages with the new permission mode
>   for await (const message of q) {
>     if ("result" in message) {
>       console.log(message.result);
>     }
>   }
> }
>
> main();
> ```

### Mode details

#### Accept edits mode (`acceptEdits`)

Auto-approves file operations so Claude can edit code without prompting. Other calls, such as Bash commands that aren't filesystem operations, still go through the normal permission checks.

**Auto-approved operations:**

* File edits with the Edit, Write, and NotebookEdit tools
* Filesystem commands: `mkdir`, `touch`, `rm`, `rmdir`, `mv`, `cp`, `sed`

Both kinds of operation are auto-approved only for paths inside the working directory or a directory you add. Add a directory with `add_dirs` in Python or `additionalDirectories` in TypeScript. In `acceptEdits` mode, Claude Code doesn't auto-approve the request when Claude:

* Works on a path outside that scope
* Writes to a [protected path](/docs/en/permission-modes#protected-paths)
* Removes a path that Claude Code recognizes as a [critical path](/docs/en/permission-modes#critical-paths) with `rm` or `rmdir`
* Runs [`touch`](/docs/en/permission-modes#auto-approve-file-edits-with-acceptedits-mode) in certain forms, for example with an option, a glob, or a prefix such as `timeout 5` or `LANG=C`
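
The directory scope is the first of these conditions. This sketch models only that check, assuming POSIX paths and ignoring symlinks, protected paths, and critical paths; `in_scope` and the `/work/...` directories are hypothetical.

```python
import posixpath
from pathlib import PurePosixPath


def in_scope(path, cwd, add_dirs=()):
    """Hypothetical check: is path inside cwd or one of the added directories?"""
    # Assumption: purely lexical normalization, so symlinks aren't followed.
    target = PurePosixPath(posixpath.normpath(posixpath.join(cwd, path)))
    roots = [PurePosixPath(directory) for directory in (cwd, *add_dirs)]
    return any(target == root or root in target.parents for root in roots)


options = {"permission_mode": "acceptEdits", "add_dirs": ["/work/shared"]}

print(in_scope("src/main.py", "/work/app"))  # True
print(in_scope("../shared/util.py", "/work/app"))  # False
print(in_scope("../shared/util.py", "/work/app", options["add_dirs"]))  # True
```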

**Use when:** you trust Claude's edits and want faster iteration, such as during prototyping or when working in an isolated directory.

#### Don't ask mode (`dontAsk`)

Claude Code denies calls that would show a permission prompt, without calling your [`canUseTool` callback](/docs/en/agent-sdk/user-input), though a [mod](/docs/en/plugins/mods/overview) you installed can still approve [some of those calls](/docs/en/permissions#precedence-among-rules-hooks-and-mods).

These calls still run:

* [Most calls that match an allow rule](#calls-an-allow-rule-never-approves), and most that a [`PreToolUse` hook](/docs/en/agent-sdk/hooks) approves
* Calls that don't need approval in `default` mode, such as file reads inside your working directories

A `PreToolUse` hook's `allow` doesn't approve a recognized [critical-path removal](/docs/en/permission-modes#critical-paths) such as `rm -rf ~`, a file-reading tool's read from a network path, or an [`always_ask`](/docs/en/agent-sdk/custom-tools#require-approval-for-specific-tools) tool call. The check that recognizes these removals [can miss some commands](/docs/en/permission-modes#critical-paths).

**Use when:** you run a headless agent and want a hard deny for each call that would otherwise prompt.

#### Bypass permissions mode (`bypassPermissions`)

Auto-approves tool uses without prompting, except the [actions no mode auto-approves](/docs/en/permission-modes#actions-no-mode-auto-approves). Hooks still execute and can block operations if needed. To avoid a startup failure on Linux and macOS, use this mode as a [non-root user](/docs/en/permission-modes#skip-all-checks-with-bypasspermissions-mode).

> [!WARNING]
>
> Claude has full system access in this mode. Use it only in controlled environments where you trust all possible operations. Calls to tools you didn't list in `allowed_tools` are approved too.
>
> These controls still apply:
>
> * Deny rules, [`ask` rules that apply](#how-permissions-are-evaluated), and hooks are evaluated before the permission mode step and can still block a tool.
> * Connector tools [your organization set to `ask`](/docs/en/mcp#organization-controls-on-connector-tools), tools that require user interaction, recognized [critical-path removals](/docs/en/permission-modes#critical-paths), and Bash commands flagged [`Dangerous rm operation not ruled out`](/docs/en/permission-modes#dangerous-rm-operation-not-ruled-out) still fall through to your `canUseTool` callback. The check that recognizes critical-path removals [can miss some commands](/docs/en/permission-modes#critical-paths), and you can [turn off the critical-path removal prompt](/docs/en/permission-modes#turn-off-the-critical-path-removal-prompt-in-bypasspermissions-mode). Outside a [cloud session](/docs/en/claude-code-on-the-web), calls to custom tools your application [marks `always_ask`](/docs/en/agent-sdk/custom-tools#require-approval-for-specific-tools) fall through to the callback too.
>   * Under the sandbox's auto-allow mode, some critical-path removals in [inline scripts](/docs/en/permission-modes#removals-inside-nested-commands-and-inline-scripts) run without reaching the callback.
> * The [cross-session messaging safeguards](/docs/en/permission-modes#skip-all-checks-with-bypasspermissions-mode) still apply.

#### Plan mode (`plan`)

Claude explores the codebase and produces a plan. During planning, [`AskUserQuestion`](/docs/en/agent-sdk/user-input#handle-clarifying-questions) calls and most edits made with Claude's file tools outside [protected paths](/docs/en/permission-modes#protected-paths) reach your `canUseTool` callback, even when an allow rule matches. Those edits also reach your callback when a `PreToolUse` hook returns `allow`.

When [auto mode](/docs/en/permission-modes#eliminate-prompts-with-auto-mode) is available and no allow rule approves the call, Claude Code can send calls such as these to [auto mode's classifier](/docs/en/permission-modes#analyze-before-you-edit-with-plan-mode) instead of your callback:

* Shell commands
* Web fetches
* Web searches
* Calls to MCP tools that their server marks read-only

The classifier's review is on by default. To turn it off, set [`useAutoModeDuringPlan`](/docs/en/settings-reference#useautomodeduringplan) to `false` in either place:

* The `settings` option you pass to `query()`
* Your user settings
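
As a sketch of the first option, the following builds options for a plan-mode query with the review turned off. It assumes the Python `settings` option accepts a JSON string; check the [Python reference](/docs/en/agent-sdk/python#claudesdkclient) for the form your SDK version expects. The name `plan_options` is illustrative.

```python
import json

plan_options = {
    "permission_mode": "plan",
    # Assumption: `settings` accepts inline JSON. Python's False serializes to false.
    "settings": json.dumps({"useAutoModeDuringPlan": False}),
}

print(plan_options["settings"])  # {"useAutoModeDuringPlan": false}
```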

From February 16, 2027, on Claude Code v2.1.348 or later, this review can also be off in [sessions such as those on a cloud provider](/docs/en/permission-modes#permission-prompts-in-plan-mode). While the review is off, web searches and calls to MCP tools marked read-only reach your callback when no allow rule approves them.

For shell commands and web fetches, the table shows whether each call reaches your callback:

| Call during planning | Review on | Review off, or auto mode not available |
| :- | :- | :- |
| A [read-only](/docs/en/permissions#read-only-commands) shell command, such as `ls` | Runs without reaching your callback | Runs without reaching your callback |
| Any other shell command that no allow rule approves, except some [critical-path removals](/docs/en/permission-modes#critical-paths) | Goes to the classifier, which approves or refuses it without your callback | Reaches your callback |
| A `WebFetch` call to a [preapproved documentation domain](/docs/en/tools-reference#webfetch-tool-behavior) | Runs without reaching your callback | Runs without reaching your callback |
| Any other `WebFetch` call that no allow rule approves | Goes to the classifier, which approves or refuses it without your callback | Reaches your callback |
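
All four rows follow one pattern, sketched here for calls that no allow rule approves. `route_during_plan` and its parameters are hypothetical, `exempt` stands for a read-only shell command or a preapproved documentation domain, and critical-path removals aren't modeled.

```python
def route_during_plan(tool, *, exempt, review_on, auto_available):
    """Hypothetical model of the table: "run", "classifier", or "callback"."""
    if tool not in {"Bash", "WebFetch"}:
        raise ValueError("the table covers shell commands and web fetches only")
    if exempt:  # read-only command or preapproved domain
        return "run"
    # The classifier needs both the review setting and auto mode availability.
    return "classifier" if review_on and auto_available else "callback"


print(route_during_plan("Bash", exempt=True, review_on=False, auto_available=False))  # run
print(route_during_plan("WebFetch", exempt=False, review_on=True, auto_available=True))  # classifier
print(route_during_plan("Bash", exempt=False, review_on=True, auto_available=False))  # callback
```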

In [sessions that change on February 16, 2027](/docs/en/permission-modes#permission-prompts-in-plan-mode), if you enter plan mode from `dontAsk` mode, Claude Code can deny calls that would otherwise reach your callback.

For what happens after the classifier refuses several calls in a row, see [Repeated-block thresholds](/docs/en/permission-modes#repeated-block-thresholds).

> [!NOTE]
>
> To move a TypeScript session that starts in plan mode to `bypassPermissions` later, set `allowDangerouslySkipPermissions: true` from the start. Then call [`setPermissionMode()`](#set-permission-mode) when you want to switch. While the session is in plan mode, most edits made with Claude's file tools outside protected paths still reach your `canUseTool` callback.

**Use when:** you want Claude to produce a plan first, such as during code review or before a large change.

#### Auto mode (`auto`)

A classifier model reviews actions such as shell commands and network requests before they run, and allows or blocks each one it reviews. For the models and providers auto mode requires and the order it evaluates actions in, see [Eliminate permission prompts with auto mode](/docs/en/permission-modes#eliminate-prompts-with-auto-mode).

If you switch a session that's in auto mode to a model that auto mode doesn't support, using [`set_model()`](/docs/en/agent-sdk/python#claudesdkclient), [`setModel()`](/docs/en/agent-sdk/typescript#query-object), or [`applyFlagSettings()`](/docs/en/agent-sdk/typescript#applyflagsettings), the session changes to `default` mode:

* **What you see**: a `system` message with subtype `status` and `permissionMode` set to `"default"`, which the TypeScript SDK types as [`SDKStatusMessage`](/docs/en/agent-sdk/typescript#sdkstatusmessage). From then on, calls that need approval and match no allow rule reach your `canUseTool` callback.
* **To return to auto mode**: switch to a supported model, then call `set_permission_mode("auto")` or `setPermissionMode("auto")`. If you switch the model back without making that call, the session stays in `default` mode. While the unsupported model is active, the call fails with `Cannot set permission mode to auto: auto mode unavailable for this model`.

The change to `default` mode after a `set_model()`, `setModel()`, or `applyFlagSettings()` call requires Claude Code v2.1.299 or later.
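
The fallback is one-way until you ask for auto mode again, which a small state model makes visible. This is a sketch rather than SDK code: `SessionModel`, the placeholder model names, and the use of `RuntimeError` are assumptions, while the error text comes from this page.

```python
class SessionModel:
    """Hypothetical stand-in for a session that starts in auto mode."""

    def __init__(self, model, auto_models):
        self.model = model
        self.auto_models = set(auto_models)  # models that auto mode supports
        self.mode = "auto"

    def set_model(self, model):
        self.model = model
        if self.mode == "auto" and model not in self.auto_models:
            self.mode = "default"  # switching back later doesn't undo this

    def set_permission_mode(self, mode):
        if mode == "auto" and self.model not in self.auto_models:
            # Assumption: the exception type is a placeholder.
            raise RuntimeError(
                "Cannot set permission mode to auto: auto mode unavailable for this model"
            )
        self.mode = mode


session = SessionModel("supported-model", auto_models=["supported-model"])
session.set_model("unsupported-model")
print(session.mode)  # default
session.set_model("supported-model")
print(session.mode)  # default
session.set_permission_mode("auto")
print(session.mode)  # auto
```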

## Related resources

For the other steps in the permission evaluation flow:

* [Handle approvals and user input](/docs/en/agent-sdk/user-input): interactive approval prompts and clarifying questions
* [Hooks guide](/docs/en/agent-sdk/hooks): run custom code at key points in the agent lifecycle
* [Permission rules](/docs/en/settings-reference#permission-settings): declarative allow/deny rules in `settings.json`