# Plugins in the SDK
Source: https://code.claude.com/docs/en/agent-sdk/plugins

Load custom plugins through the Agent SDK to extend Claude Code with skills, agents, hooks, and MCP servers.

Plugins let you extend Claude Code with custom functionality that can be shared across projects. Through the Agent SDK, you can programmatically load plugins from local directories to add capabilities to your agent sessions. A plugin can include:

* **Skills**: capabilities Claude invokes autonomously when relevant. You can also invoke a plugin skill directly with `/plugin-name:skill-name`.
* **Agents**: specialized subagents for specific tasks
* **Hooks**: event handlers that respond to tool use and other events
* **MCP servers**: external tool integrations via Model Context Protocol

For complete information on plugin structure and how to create plugins, see [Plugins](/docs/en/plugins/overview).

## Loading plugins

Load plugins by providing their local file system paths in your options configuration. The `type` field must be `"local"`, the only value the SDK accepts. The SDK supports loading multiple plugins from different locations.

To use a plugin distributed through a [marketplace](/docs/en/plugins/overview) or remote repository, download it first and provide the local directory path. For the directory layout a plugin needs, see the [Plugin structure reference](#plugin-structure-reference) below.

```typescript
import { query } from "@anthropic-ai/claude-agent-sdk";

for await (const message of query({
  prompt: "Hello",
  options: {
    plugins: [
      { type: "local", path: "./my-plugin" },
      { type: "local", path: "/absolute/path/to/another-plugin" }
    ]
  }
})) {
  // Plugin commands, agents, and other features are now available
}
```

```python
import asyncio
from claude_agent_sdk import query, ClaudeAgentOptions


async def main():
    async for message in query(
        prompt="Hello",
        options=ClaudeAgentOptions(
            plugins=[
                {"type": "local", "path": "./my-plugin"},
                {"type": "local", "path": "/absolute/path/to/another-plugin"},
            ]
        ),
    ):
        # Plugin commands, agents, and other features are now available
        pass


asyncio.run(main())
```
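
Because the SDK accepts only local paths, a plugin hosted in a remote repository needs a download step first. The following is a minimal sketch of that step, assuming `git` is on your `PATH` and the repository root is also the plugin root. `local_plugin_from_git` is a hypothetical helper, not part of the SDK.

```python
import subprocess
from pathlib import Path


def local_plugin_from_git(repo_url: str, dest: Path) -> dict[str, str]:
    """Hypothetical helper: clone a plugin repository once, then return a plugin entry."""
    if not dest.exists():
        dest.parent.mkdir(parents=True, exist_ok=True)
        # Assumption: git is on PATH and the repository root is the plugin root
        subprocess.run(
            ["git", "clone", "--depth", "1", repo_url, str(dest)], check=True
        )
    # Same {"type": "local", "path": ...} shape the plugins option takes
    return {"type": "local", "path": str(dest.resolve())}
```

Add the returned dictionary to the `plugins` list. The sketch skips the clone when `dest` already exists, so it doesn't pick up later changes to the repository.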

### Path specifications

Plugin paths can be:

* **Relative paths**: resolved relative to the `cwd` option (for example, `"./plugins/my-plugin"`)
* **Absolute paths**: full file system paths (for example, `"/home/user/plugins/my-plugin"`)
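
These two rules can be sketched as a single path join, which is useful for logging the directory you expect the SDK to load. `expected_plugin_path` is a hypothetical helper that mirrors the rules above rather than the SDK's own resolution code, and `/work/app` is a placeholder `cwd`.

```python
from pathlib import Path


def expected_plugin_path(path: str, cwd: str) -> Path:
    """Hypothetical helper: approximate where a plugin path points for a given cwd."""
    # A relative path is appended to cwd; an absolute path replaces cwd entirely
    return Path(cwd) / path


# "/work/app" is a placeholder; the outputs shown assume a POSIX system
print(expected_plugin_path("./plugins/my-plugin", "/work/app"))
# /work/app/plugins/my-plugin
print(expected_plugin_path("/home/user/plugins/my-plugin", "/work/app"))
# /home/user/plugins/my-plugin
```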

> [!NOTE]
>
> The path should point to the plugin's root directory: the parent of `skills/`, `agents/`, `hooks/`, `commands/`, or `.claude-plugin/`.

### Reload plugins in a running session

To apply a change to a plugin's skills, commands, agents, or hooks without starting a new session, call [`reloadPlugins()`](/docs/en/agent-sdk/typescript#query-object) on the TypeScript SDK's `Query` object. The Python SDK doesn't expose an equivalent method; send [`/reload-plugins`](/docs/en/plugins/cli-reference#reload-plugins) as a prompt in the session instead.
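
In Python, the reload is an ordinary prompt sent on a session that stays open. The following is a minimal sketch, assuming your session object has an async `query()` method that sends a prompt and a `receive_response()` method that yields messages until the turn ends. `Session` and `reload_plugins` are hypothetical names.

```python
from collections.abc import AsyncIterator
from typing import Any, Protocol


class Session(Protocol):
    """Assumed shape of a long-lived session object (hypothetical type)."""

    async def query(self, prompt: str) -> None: ...

    def receive_response(self) -> AsyncIterator[Any]: ...


async def reload_plugins(session: Session) -> list[Any]:
    """Hypothetical helper: send /reload-plugins and collect the reply messages."""
    await session.query("/reload-plugins")
    # Read the whole reply so it doesn't mix with the response to the next prompt
    return [message async for message in session.receive_response()]
```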

### Add plugins to a running session

In the TypeScript SDK, call [`reloadPlugins()`](/docs/en/agent-sdk/typescript#load-more-plugin-folders-with-addplugins) on the `Query` object that `query()` returned, and list the plugin directory in that call's `addPlugins` option. Each `addPlugins` entry is a `{ type: "local", path }` object with an absolute `path`. This option requires TypeScript Agent SDK v0.3.301 or later.

In this example, `q` is the `Query` object that `query()` returned. The example adds one plugin directory to the running session and, after `reloadPlugins()` returns, prints the path of every plugin in the session:

```typescript
const result = await q.reloadPlugins({
  addPlugins: [{ type: "local", path: "/home/user/plugins/another-plugin" }]
});

console.log(result.plugins.map((plugin) => plugin.path));
```

If the plugin loaded, the printed list includes `/home/user/plugins/another-plugin`. If that path is missing from the list, or `reloadPlugins()` rejects, see [When `reloadPlugins()` doesn't load the `addPlugins` folders](/docs/en/agent-sdk/typescript#when-reloadplugins-doesnt-load-the-addplugins-folders) for the causes.

## Verifying plugin installation

Plugins that load successfully appear in the system initialization (`init`) message. Inspect its `plugins`, `skills`, and `slash_commands` fields to confirm that your plugins are available:

```typescript
import { query } from "@anthropic-ai/claude-agent-sdk";

for await (const message of query({
  prompt: "Hello",
  options: {
    plugins: [{ type: "local", path: "./my-plugin" }]
  }
})) {
  if (message.type === "system" && message.subtype === "init") {
    // Check loaded plugins
    console.log("Plugins:", message.plugins);
    // Example: [{ name: "my-plugin", path: "/absolute/path/to/my-plugin" }]

    // Plugin skills appear with the plugin name as a prefix
    console.log("Skills:", message.skills);
    // Example: ["my-plugin:greet"]

    // Plugin commands use the same prefix, and skills appear here too
    console.log("Commands:", message.slash_commands);
    // Example: ["compact", "context", "my-plugin:custom-command", "my-plugin:greet"]
  }
}
```

```python
import asyncio
from claude_agent_sdk import query, ClaudeAgentOptions, SystemMessage


async def main():
    async for message in query(
        prompt="Hello",
        options=ClaudeAgentOptions(
            plugins=[{"type": "local", "path": "./my-plugin"}]
        ),
    ):
        if isinstance(message, SystemMessage) and message.subtype == "init":
            # Check loaded plugins
            print("Plugins:", message.data.get("plugins"))
            # Example: [{"name": "my-plugin", "path": "/absolute/path/to/my-plugin"}]

            # Plugin skills appear with the plugin name as a prefix
            print("Skills:", message.data.get("skills"))
            # Example: ["my-plugin:greet"]

            # Plugin commands use the same prefix, and skills appear here too
            print("Commands:", message.data.get("slash_commands"))
            # Example: ["compact", "context", "my-plugin:custom-command", "my-plugin:greet"]


asyncio.run(main())
```
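
To turn this inspection into an automated check, you can compare the loaded plugin names against the ones you expect. The following is a minimal sketch, assuming `init_data` is the `message.data` dictionary from the Python example above and its `plugins` entries have the `name` and `path` keys shown there. `missing_plugins` and `other-plugin` are hypothetical names.

```python
from typing import Any


def missing_plugins(init_data: dict[str, Any], expected: set[str]) -> set[str]:
    """Hypothetical helper: return expected plugin names absent from the init message."""
    # Assumption: each entry has a "name" key; a missing list means nothing loaded
    loaded = {plugin["name"] for plugin in init_data.get("plugins") or []}
    return expected - loaded


sample = {"plugins": [{"name": "my-plugin", "path": "/absolute/path/to/my-plugin"}]}
print(missing_plugins(sample, {"my-plugin", "other-plugin"}))
# {'other-plugin'}
```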

## Use plugin skills

Skills from plugins are automatically namespaced with the plugin name to avoid conflicts. To invoke one directly, send `/plugin-name:skill-name` as the prompt.

```typescript
import { query } from "@anthropic-ai/claude-agent-sdk";

// Load a plugin with a custom /greet skill
for await (const message of query({
  prompt: "/my-plugin:greet", // Use plugin skill with namespace
  options: {
    plugins: [{ type: "local", path: "./my-plugin" }]
  }
})) {
  // Claude executes the custom greeting skill from the plugin
  if (message.type === "assistant") {
    console.log(message.message.content);
  }
}
```

```python
import asyncio
from claude_agent_sdk import query, ClaudeAgentOptions, AssistantMessage, TextBlock


async def main():
    # Load a plugin with a custom /greet skill
    async for message in query(
        prompt="/my-plugin:greet",  # Use plugin skill with namespace
        options=ClaudeAgentOptions(
            plugins=[{"type": "local", "path": "./my-plugin"}]
        ),
    ):
        # Claude executes the custom greeting skill from the plugin
        if isinstance(message, AssistantMessage):
            for block in message.content:
                if isinstance(block, TextBlock):
                    print(f"Claude: {block.text}")


asyncio.run(main())
```
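
The namespace is what lets two plugins each ship a skill called `greet`. As a small sketch, assuming the init message's `skills` list holds `plugin-name:skill-name` strings as shown earlier, you can filter by prefix to get the prompts that one plugin offers. `plugin_skill_prompts` and `other-plugin` are hypothetical names.

```python
def plugin_skill_prompts(skills: list[str], plugin: str) -> list[str]:
    """Hypothetical helper: list the slash prompts for one plugin's skills."""
    # Include the colon so "my-plugin" doesn't also match "my-plugin-extra"
    prefix = f"{plugin}:"
    return [f"/{skill}" for skill in skills if skill.startswith(prefix)]


# Assumption: entries follow the "plugin-name:skill-name" format
print(plugin_skill_prompts(["my-plugin:greet", "other-plugin:greet"], "my-plugin"))
# ['/my-plugin:greet']
```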

> [!NOTE]
>
> If you installed a plugin via the CLI (for example, `/plugin install my-plugin@marketplace`), you can still use it in the SDK by providing its installation path. Check `~/.claude/plugins/` for CLI-installed plugins.
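
One way to locate those installation paths is to search that directory for manifests. The following sketch makes no assumption about the subdirectory layout under `~/.claude/plugins/`, but it does assume each plugin you want includes the optional `.claude-plugin/plugin.json` file. `find_plugin_roots` is a hypothetical helper.

```python
from pathlib import Path


def find_plugin_roots(base: Path) -> list[Path]:
    """Hypothetical helper: find directories that contain .claude-plugin/plugin.json."""
    if not base.is_dir():
        return []
    # Assumption: the plugin has a manifest; plugins without one are not found
    return sorted(
        manifest.parent.parent
        for manifest in base.rglob("plugin.json")
        if manifest.parent.name == ".claude-plugin"
    )


if __name__ == "__main__":
    for root in find_plugin_roots(Path.home() / ".claude" / "plugins"):
        print(root)
```

The results may include plugins you downloaded but don't intend to load, so pick the paths you need rather than passing the whole list to `plugins`.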

## Complete example

This example loads a plugin from a directory next to the script, prints what the init message reports, and then prints Claude's replies:

```typescript
import { query } from "@anthropic-ai/claude-agent-sdk";
import { fileURLToPath } from "node:url";

async function runWithPlugin() {
  const pluginPath = fileURLToPath(new URL("./plugins/my-plugin", import.meta.url));

  console.log("Loading plugin from:", pluginPath);

  for await (const message of query({
    prompt: "What custom commands do you have available?",
    options: {
      plugins: [{ type: "local", path: pluginPath }],
      maxTurns: 3
    }
  })) {
    if (message.type === "system" && message.subtype === "init") {
      console.log("Loaded plugins:", message.plugins);
      console.log("Available skills:", message.skills);
      console.log("Available commands:", message.slash_commands);
    }

    if (message.type === "assistant") {
      console.log("Assistant:", message.message.content);
    }
  }
}

runWithPlugin().catch(console.error);
```

```python
#!/usr/bin/env python3
"""Example demonstrating how to use plugins with the Agent SDK."""

import asyncio
from pathlib import Path

from claude_agent_sdk import (
    AssistantMessage,
    ClaudeAgentOptions,
    SystemMessage,
    TextBlock,
    query,
)


async def run_with_plugin():
    """Example using a custom plugin."""
    plugin_path = Path(__file__).parent / "plugins" / "my-plugin"

    print(f"Loading plugin from: {plugin_path}")

    options = ClaudeAgentOptions(
        plugins=[{"type": "local", "path": str(plugin_path)}],
        max_turns=3,
    )

    async for message in query(
        prompt="What custom commands do you have available?", options=options
    ):
        if isinstance(message, SystemMessage) and message.subtype == "init":
            print(f"Loaded plugins: {message.data.get('plugins')}")
            print(f"Available skills: {message.data.get('skills')}")
            print(f"Available commands: {message.data.get('slash_commands')}")

        if isinstance(message, AssistantMessage):
            for block in message.content:
                if isinstance(block, TextBlock):
                    print(f"Assistant: {block.text}")


if __name__ == "__main__":
    asyncio.run(run_with_plugin())
```

## Plugin structure reference

A plugin directory typically contains a `.claude-plugin/plugin.json` manifest file. The manifest is optional. When omitted, Claude Code auto-discovers components from the directory layout. The directory can include:

```text
my-plugin/
├── .claude-plugin/
│   └── plugin.json           # Plugin manifest (optional, components auto-discovered without it)
├── skills/                   # Agent Skills (invoked autonomously or via /plugin-name:skill-name)
│   └── my-skill/
│       └── SKILL.md
├── commands/                 # Skills as flat .md files
│   └── custom-cmd.md
├── agents/                   # Custom agents
│   └── specialist.md
├── hooks/                    # Event handlers
│   └── hooks.json
└── .mcp.json                 # MCP server definitions
```

> [!NOTE]
>
> The `commands/` directory holds skills as flat Markdown files. Use `skills/` for new plugins. Claude Code supports both locations.
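
To try this layout quickly, you can generate a plugin with a manifest and one skill. The following is a minimal sketch: `scaffold_plugin` is a hypothetical helper, and the file contents (a manifest with only a `name` field, and `name` and `description` frontmatter in `SKILL.md`) are assumptions to check against the [Plugins reference](/docs/en/plugins/manifest-reference).

```python
import json
from pathlib import Path


def scaffold_plugin(root: Path, skill: str, description: str, instructions: str) -> None:
    """Hypothetical helper: write a manifest and one skill under root."""
    manifest_dir = root / ".claude-plugin"
    manifest_dir.mkdir(parents=True, exist_ok=True)
    # Assumption: a manifest containing only "name" is sufficient
    manifest = json.dumps({"name": root.name}, indent=2) + "\n"
    (manifest_dir / "plugin.json").write_text(manifest, encoding="utf-8")

    skill_dir = root / "skills" / skill
    skill_dir.mkdir(parents=True, exist_ok=True)
    # Quote the description so characters such as ":" stay valid YAML
    quoted = json.dumps(description, ensure_ascii=False)
    # Assumption: SKILL.md starts with name and description frontmatter
    body = f"---\nname: {skill}\ndescription: {quoted}\n---\n\n{instructions}\n"
    (skill_dir / "SKILL.md").write_text(body, encoding="utf-8")
```

For example, `scaffold_plugin(Path("my-plugin"), "greet", "Greet the user", "Say hello.")` creates `my-plugin/skills/greet/SKILL.md` alongside the manifest.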

## Multiple plugin sources

Combine plugins from different locations:

```typescript theme={null}
import * as os from "node:os";
import * as path from "node:path";

plugins: [
  { type: "local", path: "./local-plugin" },
  {
    type: "local",
    path: path.join(os.homedir(), ".claude", "custom-plugins", "shared-plugin")
  }
];
```

> [!NOTE]
>
> The SDK doesn't expand tilde paths like `~/plugins`. If a plugin path doesn't exist, the SDK skips that plugin and the session continues, so check the `plugins` list in the init message to confirm each plugin loaded.
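
If you'd rather fail early than have a plugin skipped, you can expand tildes and check each directory before building the options. The following is a minimal sketch; `local_plugins` is a hypothetical helper, and it resolves relative paths against the directory you pass as the `cwd` option, as the SDK does.

```python
from pathlib import Path


def local_plugins(paths: list[str], cwd: str) -> list[dict[str, str]]:
    """Hypothetical helper: build plugin entries, raising on a missing directory."""
    entries = []
    for raw in paths:
        # expanduser() replaces a leading "~" with the home directory.
        # Relative paths resolve against cwd; absolute paths are left as they are.
        path = (Path(cwd) / Path(raw).expanduser()).resolve()
        if not path.is_dir():
            raise FileNotFoundError(f"Plugin directory not found: {path}")
        entries.append({"type": "local", "path": str(path)})
    return entries
```

Pass the result as the `plugins` option, for example `plugins=local_plugins(["./local-plugin", "~/.claude/custom-plugins/shared-plugin"], cwd=project_dir)`, where `project_dir` is the directory you pass as the `cwd` option.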

## Troubleshooting

### Plugin not loading

If your plugin doesn't appear in the init message's `plugins` list, check the message's [`plugin_errors`](/docs/en/agent-sdk/typescript#sdksystemmessage) field for the reason, then work through these checks:

1. **Check the path**: ensure the path points to the plugin root directory, the parent of `skills/`, `agents/`, `hooks/`, `commands/`, or `.claude-plugin/`
2. **Validate `plugin.json`**: if your plugin includes a manifest, ensure it has valid JSON syntax
3. **Check file permissions**: ensure the plugin directory is readable
4. **Confirm the directory exists**: the SDK skips a nonexistent path, and the plugin doesn't appear in the init message's `plugins` list
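
The four checks above can be sketched as one function that runs before you start a session. `diagnose_plugin` is a hypothetical helper that approximates these checks; it isn't the SDK's own validation, and it assumes a plugin root contains at least one of the directories listed in the first check.

```python
import json
import os
from pathlib import Path

# Assumption: a plugin root has at least one of these directories
ROOT_MARKERS = ("skills", "agents", "hooks", "commands", ".claude-plugin")


def diagnose_plugin(root: Path) -> list[str]:
    """Hypothetical helper: return likely reasons a plugin fails to load."""
    # Checks 4 and 3 run first because the other checks read the directory
    if not root.is_dir():
        return ["directory does not exist"]
    if not os.access(root, os.R_OK | os.X_OK):
        return ["directory is not readable"]

    problems = []
    # Check 1: the path should be the parent of a component directory
    if not any((root / marker).is_dir() for marker in ROOT_MARKERS):
        problems.append("path may not be the plugin root")

    # Check 2: the manifest is optional, but must parse when present
    manifest = root / ".claude-plugin" / "plugin.json"
    if manifest.is_file():
        try:
            json.loads(manifest.read_text(encoding="utf-8"))
        except json.JSONDecodeError as error:
            problems.append(f"plugin.json is not valid JSON: {error}")
    return problems
```

An empty list means only that these checks passed, so still read `plugin_errors` if the plugin doesn't load.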

### Skills not appearing

If plugin skills don't work:

1. **Use the namespace**: invoke plugin skills as `/plugin-name:skill-name`
2. **Check the init message**: verify the skill appears in the `skills` list with the correct namespace
3. **Validate skill files**: ensure each skill has a `SKILL.md` file in its own subdirectory under `skills/`, for example `skills/my-skill/SKILL.md`
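
The last two checks can be sketched as a comparison between the skill directories on disk and the init message's `skills` list. `diagnose_skills` is a hypothetical helper, and it assumes each skill's name matches its subdirectory name under `skills/`.

```python
from pathlib import Path


def diagnose_skills(root: Path, plugin: str, loaded_skills: list[str]) -> list[str]:
    """Hypothetical helper: report skill directories that lack SKILL.md or didn't load."""
    skills_dir = root / "skills"
    if not skills_dir.is_dir():
        return []

    problems = []
    for skill_dir in sorted(p for p in skills_dir.iterdir() if p.is_dir()):
        # Assumption: the skill name equals the directory name
        qualified = f"{plugin}:{skill_dir.name}"
        if not (skill_dir / "SKILL.md").is_file():
            problems.append(f"{qualified}: missing SKILL.md")
        elif qualified not in loaded_skills:
            problems.append(f"{qualified}: not in the init message")
    return problems
```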

## See also

* [Plugins](/docs/en/plugins/overview) - Complete plugin development guide
* [Plugins reference](/docs/en/plugins/manifest-reference) - Technical specifications
* [Commands](/docs/en/agent-sdk/skills#dispatch-commands-by-name) - Dispatching commands in the SDK
* [Subagents](/docs/en/agent-sdk/subagents) - Working with specialized agents
* [Skills](/docs/en/agent-sdk/skills) - Using Agent Skills