# Agent SDK reference - Python
Source: https://code.claude.com/docs/en/agent-sdk/python

Complete API reference for the Python Agent SDK, including all functions, types, and classes.

## Installation

Install the package into a virtual environment. On recent Debian, Ubuntu, and Homebrew Python installs, running `pip install` against system Python fails with `error: externally-managed-environment`.

```bash theme={null}
python3 -m venv .venv
source .venv/bin/activate
pip install claude-agent-sdk
```

For uv, Windows PowerShell, and API key setup, see [Setup in the Agent SDK quickstart](/docs/en/agent-sdk/quickstart#setup).

## Choosing between `query()` and `ClaudeSDKClient`

The Python SDK provides two ways to interact with Claude Code:

| Feature | `query()` | `ClaudeSDKClient` |
| :- | :- | :- |
| **Session** | Creates a new session by default | Reuses the same session |
| **Conversation** | Single exchange | Multiple exchanges in the same context |
| **Connection** | Managed automatically | Manual control |
| **Streaming Input** | ✅ Supported | ✅ Supported |
| **Interrupts** | ❌ Not supported | ✅ Supported |
| **Hooks** | ✅ Supported | ✅ Supported |
| **Custom Tools** | ✅ Supported | ✅ Supported |
| **Continue Chat** | Manual via `continue_conversation` or `resume` | ✅ Automatic |
| **Use Case** | One-off tasks | Continuous conversations |

Use `ClaudeSDKClient` for interactive applications such as chat interfaces, or when the next action depends on Claude's response.

## Functions

> [!NOTE]
>
> Signature blocks and bare `async for` / `async with` fragments on this page are illustrative. To run them, wrap the body in `async def main(): ...` and call `asyncio.run(main())`.

### `query()`

Starts a new conversation on each call unless you pass `continue_conversation=True` or `resume` in [`ClaudeAgentOptions`](#claudeagentoptions). Returns an async iterator that yields messages as they arrive. See [Sessions](/docs/en/agent-sdk/sessions).

```python theme={null}
async def query(
    *,
    prompt: str | AsyncIterable[dict[str, Any]],
    options: ClaudeAgentOptions | None = None,
    transport: Transport | None = None
) -> AsyncIterator[Message]
```

#### Parameters

| Parameter | Type | Description |
| :- | :- | :- |
| `prompt` | `str \| AsyncIterable[dict]` | The input prompt as a string or async iterable for streaming mode |
| `options` | `ClaudeAgentOptions \| None` | Optional configuration object (defaults to `ClaudeAgentOptions()` if `None`) |
| `transport` | `Transport \| None` | Optional custom transport for communicating with the CLI process |

#### Returns

Returns an `AsyncIterator[Message]` that yields messages from the conversation.

#### Example - With options

```python theme={null}
import asyncio
from claude_agent_sdk import query, ClaudeAgentOptions


async def main():
    options = ClaudeAgentOptions(
        system_prompt="You are an expert Python developer",
        permission_mode="acceptEdits",
    )

    async for message in query(prompt="Create a Python web server", options=options):
        print(message)


asyncio.run(main())
```

### `tool()`

Decorator for defining MCP tools with type safety.

```python theme={null}
def tool(
    name: str,
    description: str,
    input_schema: type | dict[str, Any],
    annotations: ToolAnnotations | None = None
) -> Callable[[Callable[[Any], Awaitable[dict[str, Any]]]], SdkMcpTool[Any]]
```

#### Parameters

| Parameter | Type | Description |
| :- | :- | :- |
| `name` | `str` | Unique identifier for the tool |
| `description` | `str` | Human-readable description of what the tool does |
| `input_schema` | `type \| dict[str, Any]` | Schema defining the tool's input parameters. See [Input schema options](#input-schema-options) |
| `annotations` | [`ToolAnnotations`](#toolannotations)` \| None` | Optional MCP tool annotations providing behavioral hints to clients |

#### Input schema options

1. **Simple type mapping** (recommended):

   ```python theme={null}
   {"text": str, "count": int, "enabled": bool}
   ```

2. **JSON Schema format** (for complex validation):

   ```python theme={null}
   {
       "type": "object",
       "properties": {
           "text": {"type": "string"},
           "count": {"type": "integer", "minimum": 0},
       },
       "required": ["text"],
   }
   ```

3. **TypedDict class**: a typed schema whose `NotRequired` keys are left out of `required`.

   * **Python 3.11 and later**: import `TypedDict` and `NotRequired` from `typing`.
   * **Python 3.10**: `typing` has no `NotRequired`. Import `TypedDict` and `NotRequired` from `typing_extensions`, which the SDK installs on Python 3.10.

   ```python theme={null}
   from typing import Annotated, Any, NotRequired, TypedDict
   from claude_agent_sdk import tool


   class ForecastArgs(TypedDict):
       latitude: Annotated[float, "Latitude coordinate"]
       hours: NotRequired[Annotated[int, "How many hours of forecast to return"]]


   @tool("get_forecast", "Get the hourly forecast for a location", ForecastArgs)
   async def get_forecast(args: dict[str, Any]) -> dict[str, Any]:
       hours = args.get("hours", 12)
       return {"content": [{"type": "text", "text": f"{hours}-hour forecast for {args['latitude']}"}]}
   ```

In the simple mapping and TypedDict forms, wrap a type in `Annotated[type, "description"]` to set the field's description.
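
If one file has to run on both Python 3.10 and 3.11+, a version check can pick the right import. This sketch also prints which keys Python treats as required, which should line up with the `required` list described above. It inspects only the `TypedDict`, not the schema the SDK generates.

```python
import sys
from typing import Annotated

# typing gained NotRequired in 3.11; fall back to typing_extensions on 3.10.
if sys.version_info >= (3, 11):
    from typing import NotRequired, TypedDict
else:
    from typing_extensions import NotRequired, TypedDict


class ForecastArgs(TypedDict):
    latitude: Annotated[float, "Latitude coordinate"]
    hours: NotRequired[Annotated[int, "How many hours of forecast to return"]]


print(sorted(ForecastArgs.__required_keys__))  # ['latitude']
print(sorted(ForecastArgs.__optional_keys__))  # ['hours']
```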

#### Returns

Returns a decorator that wraps the tool implementation and produces an `SdkMcpTool` instance.

#### Example

```python theme={null}
from claude_agent_sdk import tool
from typing import Any


@tool("greet", "Greet a user", {"name": str})
async def greet(args: dict[str, Any]) -> dict[str, Any]:
    return {"content": [{"type": "text", "text": f"Hello, {args['name']}!"}]}
```

#### `ToolAnnotations`

Behavioral hints for a tool, passed as the `annotations` argument of [`tool()`](#tool). This class extends the MCP SDK's `mcp.types.ToolAnnotations` with a `maxResultSizeChars` field. The Agent SDK accepts annotations of either type.

On the Agent SDK's class, each hint has a camelCase and a snake_case spelling:

* **To set a hint**: use either spelling. `ToolAnnotations(readOnlyHint=True)` and `ToolAnnotations(read_only_hint=True)` are equivalent.
* **To read a hint back**: match your installed `mcp` version. Use `.readOnlyHint` on 1.x or `.read_only_hint` on 2.x. `.maxResultSizeChars` works on both.
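
Code that must work with either `mcp` version can try both spellings. A minimal sketch; `is_read_only` is a hypothetical helper.

```python
from typing import Any


def is_read_only(annotations: Any) -> bool:
    """Hypothetical helper: read the read-only hint on mcp 1.x or 2.x."""
    for name in ("readOnlyHint", "read_only_hint"):
        value = getattr(annotations, name, None)
        if value is not None:
            return value
    # No annotations or an unset hint: use the documented default.
    return False
```

For a decorated tool, call it as `is_read_only(my_tool.annotations)`, where `my_tool` stands for any `SdkMcpTool`.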

The snake_case names and the typed `maxResultSizeChars` field require Python Agent SDK 0.2.140 or later. On versions 0.1.55 through 0.2.139 you can still pass `maxResultSizeChars` as a keyword argument.

All fields are optional. Clients shouldn't rely on the hints for security decisions.

| Field | Type | Default | Description |
| :- | :- | :- | :- |
| `title` | `str \| None` | `None` | Human-readable title for the tool |
| `readOnlyHint` | `bool \| None` | `False` | If `True`, the tool does not modify its environment |
| `destructiveHint` | `bool \| None` | `True` | If `True`, the tool may perform destructive updates (only meaningful when `readOnlyHint` is `False`) |
| `idempotentHint` | `bool \| None` | `False` | If `True`, repeated calls with the same arguments have no additional effect (only meaningful when `readOnlyHint` is `False`) |
| `openWorldHint` | `bool \| None` | `True` | If `True`, the tool interacts with external entities (for example, web search). If `False`, the tool's domain is closed (for example, a memory tool) |
| `maxResultSizeChars` | `int \| None` | `None` | Number of characters up to which Claude Code keeps this tool's text result inline in the conversation instead of saving it to a file, up to 500,000. Results that contain images aren't affected. See [Raise the limit for a specific tool](/docs/en/mcp#raise-the-limit-for-a-specific-tool) |

This example marks a search tool as read-only and as interacting with external entities:

```python theme={null}
from claude_agent_sdk import tool, ToolAnnotations
from typing import Any


@tool(
    "search",
    "Search the web",
    {"query": str},
    annotations=ToolAnnotations(readOnlyHint=True, openWorldHint=True),
)
async def search(args: dict[str, Any]) -> dict[str, Any]:
    return {"content": [{"type": "text", "text": f"Results for: {args['query']}"}]}
```

### `create_sdk_mcp_server()`

Creates an in-process MCP server that runs within your Python application.

```python theme={null}
def create_sdk_mcp_server(
    name: str,
    version: str = "1.0.0",
    tools: list[SdkMcpTool[Any]] | None = None
) -> McpSdkServerConfig
```

#### Parameters

| Parameter | Type | Default | Description |
| :- | :- | :- | :- |
| `name` | `str` | required | Unique identifier for the server |
| `version` | `str` | `"1.0.0"` | Server version string |
| `tools` | `list[SdkMcpTool[Any]] \| None` | `None` | List of tool functions created with the `@tool` decorator |

#### Returns

Returns an `McpSdkServerConfig` object that you pass as a value in the `ClaudeAgentOptions.mcp_servers` dict.

#### Example

```python theme={null}
from claude_agent_sdk import tool, create_sdk_mcp_server, ClaudeAgentOptions


@tool("add", "Add two numbers", {"a": float, "b": float})
async def add(args):
    return {"content": [{"type": "text", "text": f"Sum: {args['a'] + args['b']}"}]}


@tool("multiply", "Multiply two numbers", {"a": float, "b": float})
async def multiply(args):
    return {"content": [{"type": "text", "text": f"Product: {args['a'] * args['b']}"}]}


calculator = create_sdk_mcp_server(
    name="calculator",
    version="2.0.0",
    tools=[add, multiply],  # Pass decorated functions
)

# Use with Claude
options = ClaudeAgentOptions(
    mcp_servers={"calc": calculator},
    allowed_tools=["mcp__calc__add", "mcp__calc__multiply"],
)
```
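
In that example, the `allowed_tools` entries use the `mcp_servers` key (`calc`), not the server's `name` (`calculator`). Assuming the `mcp__<key>__<tool>` pattern holds generally, you can derive the entries instead of typing them. `allowed_tool_names` is a hypothetical helper, and `SimpleNamespace` stands in for decorated tools.

```python
from collections.abc import Iterable
from types import SimpleNamespace
from typing import Any


def allowed_tool_names(server_key: str, tools: Iterable[Any]) -> list[str]:
    """Hypothetical helper: build allowed_tools entries for one server."""
    # Assumption: names follow mcp__<mcp_servers key>__<tool name>.
    return [f"mcp__{server_key}__{tool.name}" for tool in tools]


# Stand-ins for SdkMcpTool instances, which expose a `name` field.
demo_tools = [SimpleNamespace(name="add"), SimpleNamespace(name="multiply")]
print(allowed_tool_names("calc", demo_tools))  # ['mcp__calc__add', 'mcp__calc__multiply']
```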

### `list_sessions()`

Lists past sessions with metadata. Filter by project directory or list sessions across all projects. Synchronous; call it without `await`.

```python theme={null}
def list_sessions(
    directory: str | None = None,
    limit: int | None = None,
    offset: int = 0,
    include_worktrees: bool = True
) -> list[SDKSessionInfo]
```

#### Parameters

| Parameter | Type | Default | Description |
| :- | :- | :- | :- |
| `directory` | `str \| None` | `None` | Directory to list sessions for. When omitted, returns sessions across all projects |
| `limit` | `int \| None` | `None` | Maximum number of sessions to return |
| `offset` | `int` | `0` | Number of sessions to skip from the start of the sorted results. Use with `limit` for pagination |
| `include_worktrees` | `bool` | `True` | When `directory` is inside a git repository, include sessions from all worktree paths |

#### Return type: `SDKSessionInfo`

| Property | Type | Description |
| :- | :- | :- |
| `session_id` | `str` | Unique session identifier |
| `summary` | `str` | Display title: custom title, most recent prompt, auto-generated summary, or first prompt |
| `last_modified` | `int` | Last modified time in milliseconds since epoch |
| `file_size` | `int \| None` | Session file size in bytes (`None` for remote storage backends) |
| `custom_title` | `str \| None` | Session title: the user-set title, or the auto-generated title when none is set |
| `first_prompt` | `str \| None` | First meaningful user prompt in the session |
| `git_branch` | `str \| None` | Git branch at the end of the session |
| `cwd` | `str \| None` | Working directory for the session |
| `tag` | `str \| None` | User-set session tag (see [`tag_session()`](#tag_session)) |
| `created_at` | `int \| None` | Session creation time in milliseconds since epoch |

#### Example

Print the 10 most recent sessions for a project. Results are sorted by `last_modified` descending, so the first item is the newest. Omit `directory` to search across all projects.

```python theme={null}
from claude_agent_sdk import list_sessions

for session in list_sessions(directory="/path/to/project", limit=10):
    print(f"{session.summary} ({session.session_id})")
```
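
To page through results, advance `offset` by `limit` until a short page comes back. A minimal sketch; `iter_all` and the default page size of 50 are illustrative, and `fetch` is any callable that accepts `limit` and `offset` keywords.

```python
from collections.abc import Callable, Iterator
from typing import TypeVar

T = TypeVar("T")


def iter_all(fetch: Callable[..., list[T]], page_size: int = 50) -> Iterator[T]:
    """Hypothetical helper: yield every item, one page at a time."""
    if page_size < 1:
        raise ValueError("page_size must be positive")
    offset = 0
    while True:
        page = fetch(limit=page_size, offset=offset)
        yield from page
        if len(page) < page_size:  # A short page means there is nothing left.
            return
        offset += page_size
```

Use it as `iter_all(functools.partial(list_sessions, directory="/path/to/project"))`. Results are sorted by `last_modified`, so a session that changes while you page can be skipped or appear twice.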

### `get_session_messages()`

Retrieves messages from a past session. Synchronous; call it without `await`.

```python theme={null}
def get_session_messages(
    session_id: str,
    directory: str | None = None,
    limit: int | None = None,
    offset: int = 0
) -> list[SessionMessage]
```

#### Parameters

| Parameter | Type | Default | Description |
| :- | :- | :- | :- |
| `session_id` | `str` | required | The session ID to retrieve messages for |
| `directory` | `str \| None` | `None` | Project directory to look in. When omitted, searches all projects |
| `limit` | `int \| None` | `None` | Maximum number of messages to return |
| `offset` | `int` | `0` | Number of messages to skip from the start |

#### Return type: `SessionMessage`

| Property | Type | Description |
| :- | :- | :- |
| `type` | `Literal["user", "assistant"]` | Message role |
| `uuid` | `str` | Unique message identifier |
| `session_id` | `str` | Session identifier |
| `message` | `Any` | Raw message content |
| `parent_tool_use_id` | `str \| None` | For subagent messages, the id of the spawning `Agent` tool-use block. `None` for main-session messages and older sessions |
| `parent_agent_id` | `str \| None` | For messages from a [nested subagent](/docs/en/sub-agents#let-subagents-spawn-their-own-subagents), the agent id of the parent subagent. `None` for main-session messages, top-level subagent messages, and older sessions. Requires Python Agent SDK 0.2.140 or later |

#### Example

```python theme={null}
from claude_agent_sdk import list_sessions, get_session_messages

sessions = list_sessions(limit=1)
if sessions:
    messages = get_session_messages(sessions[0].session_id)
    for msg in messages:
        print(f"[{msg.type}] {msg.uuid}")
```

### `get_session_info()`

Reads metadata for a single session by ID without scanning the full project directory. Synchronous; call it without `await`.

```python theme={null}
def get_session_info(
    session_id: str,
    directory: str | None = None,
) -> SDKSessionInfo | None
```

#### Parameters

| Parameter | Type | Default | Description |
| :- | :- | :- | :- |
| `session_id` | `str` | required | UUID of the session to look up |
| `directory` | `str \| None` | `None` | Project directory path. When omitted, searches all project directories |

Returns [`SDKSessionInfo`](#return-type-sdksessioninfo), or `None` if the session is not found.

#### Example

Look up a session's metadata when you already have its ID from a previous run.

```python theme={null}
from claude_agent_sdk import get_session_info

info = get_session_info("550e8400-e29b-41d4-a716-446655440000")
if info:
    print(f"{info.summary} (branch: {info.git_branch}, tag: {info.tag})")
```

### `rename_session()`

Renames a session by appending a custom-title entry. Repeated calls are safe; the most recent title wins. Synchronous.

```python theme={null}
def rename_session(
    session_id: str,
    title: str,
    directory: str | None = None,
) -> None
```

#### Parameters

| Parameter | Type | Default | Description |
| :- | :- | :- | :- |
| `session_id` | `str` | required | UUID of the session to rename |
| `title` | `str` | required | New title. Must be non-empty after stripping whitespace |
| `directory` | `str \| None` | `None` | Project directory path. When omitted, searches all project directories |

Raises `ValueError` if `session_id` is not a valid UUID or `title` is empty; `FileNotFoundError` if the session cannot be found.

#### Example

Rename the most recent session so it's easier to find later. The new title appears in [`SDKSessionInfo.custom_title`](#return-type-sdksessioninfo) on subsequent reads.

```python theme={null}
from claude_agent_sdk import list_sessions, rename_session

sessions = list_sessions(directory="/path/to/project", limit=1)
if sessions:
    rename_session(sessions[0].session_id, "Refactor auth module")
```
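
When the ID or title comes from user input, both documented exceptions are worth handling. A minimal sketch; `try_rename` and its status strings are hypothetical, and the rename function is passed in as an argument.

```python
from collections.abc import Callable


def try_rename(rename: Callable[[str, str], None], session_id: str, title: str) -> str:
    """Hypothetical helper: rename a session and report the outcome as a string."""
    try:
        rename(session_id, title)
    except ValueError as exc:  # Invalid UUID or empty title
        return f"invalid input: {exc}"
    except FileNotFoundError:  # No session with that ID
        return "session not found"
    return "renamed"
```

Call it as `try_rename(rename_session, session_id, title)`.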

### `tag_session()`

Tags a session. Pass `None` to clear the tag. Repeated calls are safe; the most recent tag wins. Synchronous.

```python theme={null}
def tag_session(
    session_id: str,
    tag: str | None,
    directory: str | None = None,
) -> None
```

#### Parameters

| Parameter | Type | Default | Description |
| :- | :- | :- | :- |
| `session_id` | `str` | required | UUID of the session to tag |
| `tag` | `str \| None` | required | Tag string, or `None` to clear. Unicode-sanitized before storing |
| `directory` | `str \| None` | `None` | Project directory path. When omitted, searches all project directories |

Raises `ValueError` if `session_id` is not a valid UUID or `tag` is empty after sanitization; `FileNotFoundError` if the session cannot be found.

#### Example

Tag a session, then filter by that tag on a later read. Pass `None` to clear an existing tag.

```python theme={null}
from claude_agent_sdk import list_sessions, tag_session

# Tag the most recent session
sessions = list_sessions(directory="/path/to/project", limit=1)
if sessions:
    tag_session(sessions[0].session_id, "needs-review")

# Later: find all sessions with that tag
for session in list_sessions(directory="/path/to/project"):
    if session.tag == "needs-review":
        print(session.summary)
```

### `fork_session()`

Copies a session's transcript into a new session so you can take the conversation in another direction while the original stays unchanged. To branch from an earlier point in the conversation, pass `up_to_message_id`. Synchronous.

```python theme={null}
def fork_session(
    session_id: str,
    directory: str | None = None,
    up_to_message_id: str | None = None,
    title: str | None = None,
) -> ForkSessionResult
```

#### Parameters

| Parameter | Type | Default | Description |
| :- | :- | :- | :- |
| `session_id` | `str` | required | UUID of the session to fork |
| `directory` | `str \| None` | `None` | Project directory path. When omitted, searches all project directories |
| `up_to_message_id` | `str \| None` | `None` | Copy the transcript up to and including the message with this UUID, such as a `uuid` from [`get_session_messages()`](#get_session_messages). When omitted, copies the whole transcript |
| `title` | `str \| None` | `None` | Title for the fork. When omitted, the SDK derives one from the original session, followed by `(fork)` |

Returns a `ForkSessionResult` whose `session_id` is the new session's UUID. Pass it as [`resume`](#claudeagentoptions) to continue the fork. The fork doesn't include the original session's [file checkpoints](/docs/en/agent-sdk/file-checkpointing), so you can't rewind it to a checkpoint captured before the fork.

`fork_session()` raises:

* `ValueError`: `session_id` or `up_to_message_id` is not a valid UUID
* `ValueError`: the session has no messages, or `up_to_message_id` matches no message in the transcript
* `FileNotFoundError`: the session cannot be found

#### Example

Fork the most recent session under a new title and print the ID you can use to resume the fork. The original session keeps its own history.

```python theme={null}
from claude_agent_sdk import fork_session, list_sessions

sessions = list_sessions(directory="/path/to/project", limit=1)
if sessions:
    forked = fork_session(sessions[0].session_id, title="Try the OAuth approach")
    print(forked.session_id)  # pass as ClaudeAgentOptions(resume=...) to continue the fork
```

## Classes

### `ClaudeSDKClient`

**Maintains a conversation session across multiple exchanges.** It is the Python equivalent of how the TypeScript SDK's `query()` function works internally: a client object that can continue a conversation. See the [comparison with `query()`](#choosing-between-query-and-claudesdkclient).

```python theme={null}
class ClaudeSDKClient:
    def __init__(self, options: ClaudeAgentOptions | None = None, transport: Transport | None = None)
    async def connect(self, prompt: str | AsyncIterable[dict] | None = None) -> None
    async def query(self, prompt: str | AsyncIterable[dict], session_id: str = "default") -> None
    async def receive_messages(self) -> AsyncIterator[Message]
    async def receive_response(self) -> AsyncIterator[Message]
    async def interrupt(self) -> None
    async def set_permission_mode(self, mode: PermissionMode) -> None
    async def set_model(self, model: str | None = None) -> None
    async def rewind_files(self, user_message_id: str) -> None
    async def get_mcp_status(self) -> McpStatusResponse
    async def get_context_usage(self) -> ContextUsageResponse
    async def reconnect_mcp_server(self, server_name: str) -> None
    async def toggle_mcp_server(self, server_name: str, enabled: bool) -> None
    async def stop_task(self, task_id: str) -> None
    async def get_server_info(self) -> dict[str, Any] | None
    async def disconnect(self) -> None
```

#### Methods

| Method | Description |
| :- | :- |
| `__init__(options, transport)` | Initialize the client with optional configuration and an optional custom [`Transport`](#transport) |
| `connect(prompt)` | Connect to Claude with an optional initial prompt or message stream |
| `query(prompt, session_id)` | Send a new request in streaming mode |
| `receive_messages()` | Receive all messages from Claude as an async iterator |
| `receive_response()` | Receive messages up to and including the next `ResultMessage` |
| `interrupt()` | Send an interrupt signal (only works in streaming mode) |
| `set_permission_mode(mode)` | Change the permission mode for the current session |
| `set_model(model)` | Change the model for the current session. Pass `None` to reset to [Claude Code's default model](/docs/en/model-config). A session in `auto` mode [changes to `default` mode](/docs/en/agent-sdk/permissions#auto-mode-auto) if the new model doesn't support auto mode |
| `rewind_files(user_message_id)` | Restore files to their state at the specified user message. Requires `enable_file_checkpointing=True`. See [File checkpointing](/docs/en/agent-sdk/file-checkpointing) |
| `get_mcp_status()` | Get the status of all configured MCP servers. Returns [`McpStatusResponse`](#mcpstatusresponse) |
| `get_context_usage()` | Get a breakdown of context window usage by category, skill, and tool. Includes the data `/context` shows in an interactive session. Returns [`ContextUsageResponse`](#contextusageresponse). To compute the breakdown, Claude Code makes several token-counting API requests that don't appear in the message stream; see [how these requests are handled](#contextusageresponse) |
| `reconnect_mcp_server(server_name)` | Retry connecting to an MCP server that failed or was disconnected |
| `toggle_mcp_server(server_name, enabled)` | Enable or disable an MCP server mid-session. Disabling a stdio, SSE, or HTTP server removes its tools and [saves your choice for the project](/docs/en/mcp#disable-a-server-without-removing-it) |
| `stop_task(task_id)` | Stop a running background task. A [`TaskNotificationMessage`](#tasknotificationmessage) with status `"stopped"` follows in the message stream |
| `get_server_info()` | Get the server's initialization info, including available commands and output styles |
| `disconnect()` | Disconnect from Claude |

#### Context Manager Support

The client can be used as an async context manager for automatic connection management:

```python theme={null}
import asyncio
from claude_agent_sdk import ClaudeSDKClient


async def main():
    async with ClaudeSDKClient() as client:
        await client.query("Hello Claude")
        async for message in client.receive_response():
            print(message)


asyncio.run(main())
```

> **Important:** Avoid using `break` to exit a message loop early, because it can cause asyncio cleanup issues. Let the iteration finish, and use a flag to track when you've found what you need.

#### Example - Continuing a conversation

```python theme={null}
import asyncio
from claude_agent_sdk import ClaudeSDKClient, AssistantMessage, TextBlock, ResultMessage


async def main():
    async with ClaudeSDKClient() as client:
        # First question
        await client.query("What's the capital of France?")

        # Process response
        async for message in client.receive_response():
            if isinstance(message, AssistantMessage):
                for block in message.content:
                    if isinstance(block, TextBlock):
                        print(f"Claude: {block.text}")

        # Follow-up question - the session retains the previous context
        await client.query("What's the population of that city?")

        async for message in client.receive_response():
            if isinstance(message, AssistantMessage):
                for block in message.content:
                    if isinstance(block, TextBlock):
                        print(f"Claude: {block.text}")

        # Another follow-up - still in the same conversation
        await client.query("What are some famous landmarks there?")

        async for message in client.receive_response():
            if isinstance(message, AssistantMessage):
                for block in message.content:
                    if isinstance(block, TextBlock):
                        print(f"Claude: {block.text}")


asyncio.run(main())
```

#### Example - Streaming input with ClaudeSDKClient

`ClaudeSDKClient.query()` also accepts an async iterable of user message dicts, so you can assemble the prompt at send time or include content blocks such as images. Claude Code starts responding to the first yielded message as soon as it arrives, without waiting for the iterable to finish, and `receive_response()` stops at the `ResultMessage` that ends that response. Put everything Claude should read before answering into one message, as this generator does, and pair each `query()` call with its own `receive_response()` loop.

```python theme={null}
import asyncio
from claude_agent_sdk import ClaudeSDKClient


async def message_stream():
    """Assemble the prompt at send time and yield it as one user message."""
    readings = {"Temperature": "25°C", "Humidity": "60%"}
    data = ", ".join(f"{name}: {value}" for name, value in readings.items())
    yield {
        "type": "user",
        "message": {
            "role": "user",
            "content": f"Analyze the following sensor data and describe any patterns you see: {data}",
        },
    }


async def main():
    async with ClaudeSDKClient() as client:
        # Stream input to Claude
        await client.query(message_stream())

        # Process response
        async for message in client.receive_response():
            print(message)

        # Follow-up in same session
        await client.query("Should we be concerned about these readings?")

        async for message in client.receive_response():
            print(message)


asyncio.run(main())
```
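
To send an image together with a question, put both blocks in the same message. A sketch that assumes `content` accepts the Anthropic Messages API base64 image block; `image_prompt` and the PNG media type are illustrative.

```python
import base64
from collections.abc import AsyncIterator
from typing import Any


async def image_prompt(question: str, png_bytes: bytes) -> AsyncIterator[dict[str, Any]]:
    """Hypothetical helper: yield one user message with an image and a question."""
    yield {
        "type": "user",
        "message": {
            "role": "user",
            "content": [
                # Assumption: Messages API image block with base64-encoded PNG data.
                {
                    "type": "image",
                    "source": {
                        "type": "base64",
                        "media_type": "image/png",
                        "data": base64.b64encode(png_bytes).decode("ascii"),
                    },
                },
                {"type": "text", "text": question},
            ],
        },
    }
```

Send it with `await client.query(image_prompt("What does this chart show?", png_bytes))`, where `png_bytes` holds the image file's contents.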

#### Example - Using interrupts

```python theme={null}
import asyncio
from claude_agent_sdk import ClaudeSDKClient, ClaudeAgentOptions, ResultMessage


async def interruptible_task():
    options = ClaudeAgentOptions(allowed_tools=["Bash"], permission_mode="acceptEdits")

    async with ClaudeSDKClient(options=options) as client:
        # Start a long-running task
        await client.query("Count from 1 to 100 slowly, using the bash sleep command")

        # Let it run for a bit
        await asyncio.sleep(2)

        # Interrupt the task
        await client.interrupt()
        print("Task interrupted!")

        # Drain the interrupted task's messages (including its ResultMessage)
        async for message in client.receive_response():
            if isinstance(message, ResultMessage):
                print(f"Interrupted task: terminal_reason={message.terminal_reason!r}")
                # terminal_reason is "aborted_streaming" or "aborted_tools"
                # for interrupted turns

        # Send a new command
        await client.query("Just say hello instead")

        # Now receive the new response
        async for message in client.receive_response():
            if isinstance(message, ResultMessage) and message.subtype == "success":
                print(f"New result: {message.result}")


asyncio.run(interruptible_task())
```

> [!NOTE]
>
> **Buffer behavior after interrupt:** `interrupt()` sends a stop signal but does not clear the message buffer. Messages already produced by the interrupted task, including its `ResultMessage`, remain in the stream. You must drain them with `receive_response()` before reading the response to a new query. If you send a new query immediately after `interrupt()` and call `receive_response()` only once, you'll receive the interrupted task's messages, not the new query's response.
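
Bundling the two steps makes it harder to forget the drain. A minimal sketch with a hypothetical `interrupt_and_drain` helper, assuming the interrupted task's `ResultMessage` hasn't been read yet:

```python
from typing import Any


async def interrupt_and_drain(client: Any) -> list[Any]:
    """Hypothetical helper: stop the current task and return its leftover messages."""
    await client.interrupt()
    # Assumption: the interrupted ResultMessage is still unread, so this loop ends there.
    return [message async for message in client.receive_response()]
```

After `await interrupt_and_drain(client)`, the next `query()` and `receive_response()` pair reads the new response. If that `ResultMessage` was already consumed, the drain loop would wait for the next one instead.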

#### Example - Advanced permission control

```python theme={null}
import asyncio
from claude_agent_sdk import ClaudeSDKClient, ClaudeAgentOptions
from claude_agent_sdk.types import (
    PermissionResultAllow,
    PermissionResultDeny,
    ToolPermissionContext,
)


async def custom_permission_handler(
    tool_name: str, input_data: dict, context: ToolPermissionContext
) -> PermissionResultAllow | PermissionResultDeny:
    """Custom logic for tool permissions."""

    # Block Write and Edit calls under /system/
    if tool_name in ["Write", "Edit"] and input_data.get("file_path", "").startswith("/system/"):
        return PermissionResultDeny(
            message="System directory write not allowed", interrupt=True
        )

    # Redirect sensitive file operations
    if tool_name in ["Write", "Edit"] and "config" in input_data.get("file_path", ""):
        safe_path = f"./sandbox/{input_data['file_path']}"
        return PermissionResultAllow(
            updated_input={**input_data, "file_path": safe_path}
        )

    # Allow everything else
    return PermissionResultAllow(updated_input=input_data)


async def main():
    # Don't also list the gated tools in allowed_tools: allow rules approve calls before can_use_tool runs
    options = ClaudeAgentOptions(can_use_tool=custom_permission_handler)

    async with ClaudeSDKClient(options=options) as client:
        await client.query("Update the system config file")

        async for message in client.receive_response():
            # Writes under /system/ are denied; other "config" paths go to ./sandbox
            print(message)


asyncio.run(main())
```
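
The `startswith("/system/")` check compares raw strings, so a path containing `..` or a symlink can reach the same directory without matching. A sketch of a stricter check that resolves both paths first; `is_under` and the sample paths are hypothetical, and POSIX paths are assumed.

```python
from pathlib import Path


def is_under(file_path: str, root: str) -> bool:
    """Hypothetical helper: True if file_path resolves to a location inside root."""
    # resolve() collapses ".." segments and follows symlinks before comparing.
    return Path(file_path).resolve().is_relative_to(Path(root).resolve())


# Assumption: /project is not a symlink on this machine.
sneaky = "/project/../system/hosts"
print(sneaky.startswith("/system/"))  # False
print(is_under(sneaky, "/system"))  # True
```

Relative paths resolve against your Python process's working directory, which may differ from the directory Claude works in.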

## Types

> [!NOTE]
>
> **`@dataclass` vs `TypedDict`:** This SDK uses two kinds of types. Classes decorated with `@dataclass` (such as `ResultMessage`, `AgentDefinition`, `TextBlock`) are object instances at runtime and support attribute access: `msg.result`. Classes defined with `TypedDict` (such as `ThinkingConfigEnabled`, `McpStdioServerConfig`, `SyncHookJSONOutput`) are **plain dicts at runtime** and require key access: `config["budget_tokens"]`, not `config.budget_tokens`. The `ClassName(field=value)` call syntax works for both, but only dataclasses produce objects with attributes.
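
The difference is plain Python behavior, so it can be shown without the SDK. `DemoResult` and `DemoThinking` are hypothetical stand-ins for an SDK dataclass and an SDK `TypedDict`, with arbitrary values.

```python
from dataclasses import dataclass
from typing import TypedDict


@dataclass
class DemoResult:  # Hypothetical stand-in for a dataclass type
    result: str


class DemoThinking(TypedDict):  # Hypothetical stand-in for a TypedDict type
    budget_tokens: int


# The call syntax is identical, but the runtime values differ.
msg = DemoResult(result="done")
config = DemoThinking(budget_tokens=1024)

print(msg.result)  # done
print(config["budget_tokens"])  # 1024
print(type(config) is dict)  # True
print(hasattr(config, "budget_tokens"))  # False
```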

### `SdkMcpTool`

Definition for an SDK MCP tool created with the `@tool` decorator.

```python theme={null}
@dataclass
class SdkMcpTool(Generic[T]):
    name: str
    description: str
    input_schema: type[T] | dict[str, Any]
    handler: Callable[[T], Awaitable[dict[str, Any]]]
    annotations: ToolAnnotations | None = None
```

| Property | Type | Description |
| :- | :- | :- |
| `name` | `str` | Unique identifier for the tool |
| `description` | `str` | Human-readable description |
| `input_schema` | `type[T] \| dict[str, Any]` | Schema for input validation |
| `handler` | `Callable[[T], Awaitable[dict[str, Any]]]` | Async function that handles tool execution |
| `annotations` | [`ToolAnnotations`](#toolannotations)` \| None` | Optional tool annotations (for example `readOnlyHint`, `destructiveHint`, `openWorldHint`, `maxResultSizeChars`) |
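
Since `handler` is an ordinary field, you can call it directly to unit test a tool without starting a session. A sketch with a hypothetical `tool_text` helper, assuming the handler returns the `content` list shape used in the `tool()` examples:

```python
from typing import Any


async def tool_text(sdk_tool: Any, args: dict[str, Any]) -> str:
    """Hypothetical helper: run a tool's handler and join its text blocks."""
    result = await sdk_tool.handler(args)
    # Assumption: result["content"] is a list of blocks with a "type" key.
    return "".join(block["text"] for block in result["content"] if block["type"] == "text")
```

With the `greet` tool from the [`tool()`](#tool) example, `asyncio.run(tool_text(greet, {"name": "Ada"}))` returns `"Hello, Ada!"`. Calling the handler this way doesn't check `args` against `input_schema`.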

### `Transport`

Abstract base class for custom transport implementations. Use this to communicate with the Claude process over a custom channel (for example, a remote connection instead of a local subprocess).

> [!WARNING]
>
> This is a low-level internal API. The interface may change in future releases. Custom implementations must be updated to match any interface changes.

```python theme={null}
from abc import ABC, abstractmethod
from collections.abc import AsyncIterator
from typing import Any


class Transport(ABC):
    @abstractmethod
    async def connect(self) -> None: ...

    @abstractmethod
    async def write(self, data: str) -> None: ...

    @abstractmethod
    def read_messages(self) -> AsyncIterator[dict[str, Any]]: ...

    @abstractmethod
    async def close(self) -> None: ...

    @abstractmethod
    def is_ready(self) -> bool: ...

    @abstractmethod
    async def end_input(self) -> None: ...
```

| Method | Description |
| :- | :- |
| `connect()` | Connect the transport and prepare for communication |
| `write(data)` | Write raw data (JSON + newline) to the transport |
| `read_messages()` | Return an async iterator that yields parsed JSON messages |
| `close()` | Close the connection and clean up resources |
| `is_ready()` | Return `True` if the transport can send and receive |
| `end_input()` | Close the input stream (for example, close stdin for subprocess transports) |

Import: `from claude_agent_sdk import Transport`

### `ClaudeAgentOptions`

Configuration dataclass for Claude Code queries.

```python theme={null}
@dataclass
class ClaudeAgentOptions:
    tools: list[str] | ToolsPreset | None = None
    allowed_tools: list[str] = field(default_factory=list)
    system_prompt: str | SystemPromptPreset | SystemPromptCustom | SystemPromptFile | None = None
    mcp_servers: dict[str, McpServerConfig] | str | Path = field(default_factory=dict)
    strict_mcp_config: bool = False
    permission_mode: PermissionMode | None = None
    continue_conversation: bool = False
    resume: str | None = None
    session_id: str | None = None
    max_turns: int | None = None
    max_budget_usd: float | None = None
    disallowed_tools: list[str] = field(default_factory=list)
    model: str | None = None
    fallback_model: str | None = None
    betas: list[SdkBeta] = field(default_factory=list)
    output_format: dict[str, Any] | None = None
    permission_prompt_tool_name: str | None = None
    cwd: str | Path | None = None
    cli_path: str | Path | None = None
    settings: str | None = None
    add_dirs: list[str | Path] = field(default_factory=list)
    env: dict[str, str] = field(default_factory=dict)
    extra_args: dict[str, str | None] = field(default_factory=dict)
    max_buffer_size: int | None = None
    debug_stderr: Any = sys.stderr  # Deprecated
    stderr: Callable[[str], None] | None = None
    can_use_tool: CanUseTool | None = None
    hooks: dict[HookEvent, list[HookMatcher]] | None = None
    user: str | None = None
    include_partial_messages: bool = False
    include_hook_events: bool = False
    forward_subagent_text: bool = False
    verbatim_prompts: bool = False
    fork_session: bool = False
    resume_session_at: str | None = None
    resume_drops_turn: str | None = None
    agents: dict[str, AgentDefinition] | None = None
    setting_sources: list[SettingSource] | None = None
    skills: list[str] | Literal["all"] | None = None
    sandbox: SandboxSettings | None = None
    plugins: list[SdkPluginConfig] = field(default_factory=list)
    max_thinking_tokens: int | None = None  # Deprecated: use thinking instead
    thinking: ThinkingConfig | None = None
    effort: EffortLevel | None = None
    enable_file_checkpointing: bool = False
    session_store: SessionStore | None = None
    session_store_flush: SessionStoreFlushMode = "batched"
    load_timeout_ms: int = 60_000
    task_budget: TaskBudget | None = None
    client_app: str | None = None
    ask_when_auto_mode_cannot_check: bool = False
```

| Property | Type | Default | Description |
| :- | :- | :- | :- |
| `tools` | `list[str] \| ToolsPreset \| None` | `None` | Tools configuration. Use `{"type": "preset", "preset": "claude_code"}` for Claude Code's default tools |
| `allowed_tools` | `list[str]` | `[]` | Tools to auto-approve, apart from the [calls that still need approval](/docs/en/agent-sdk/permissions#calls-an-allow-rule-never-approves). Claude can still call the session's other tools, so use the `disallowed_tools` option to block one. If you name one of the [task-tracking tools](/docs/en/agent-sdk/todo-tracking#model-availability) here, Claude Code also opts the session in |
| `system_prompt` | `str \| SystemPromptPreset \| SystemPromptCustom \| SystemPromptFile \| None` | `None` | System prompt configuration. Pass a string for a custom prompt, `{"type": "preset", "preset": "claude_code"}` for Claude Code's system prompt with optional `"append"`, `{"type": "custom", "prompt": "..."}` for a custom prompt that can also set `"snapshot"`, or `{"type": "file", "path": "..."}` to load a large prompt from disk. See [`SystemPromptPreset`](#systempromptpreset), [`SystemPromptCustom`](#systempromptcustom), and [`SystemPromptFile`](#systempromptfile) |
| `mcp_servers` | `dict[str, McpServerConfig] \| str \| Path` | `{}` | MCP server configurations, or a path to a config file |
| `strict_mcp_config` | `bool` | `False` | When `True`, use the servers passed in `mcp_servers` and ignore project `.mcp.json`, user settings, plugin-provided MCP servers, and [claude.ai connectors](/docs/en/mcp#use-mcp-servers-from-claude-ai). Maps to the CLI `--strict-mcp-config` flag |
| `permission_mode` | `PermissionMode \| None` | `None` | Permission mode for tool usage. See [`PermissionMode`](#permissionmode) |
| `continue_conversation` | `bool` | `False` | Continue the most recent conversation |
| `resume` | `str \| None` | `None` | Session ID to resume |
| `session_id` | `str \| None` | `None` | Use a specific session ID instead of an auto-generated one. Must be a valid UUID. Can't be combined with `continue_conversation` or `resume` unless `fork_session` is also set |
| `max_turns` | `int \| None` | `None` | Maximum agentic [turns](/docs/en/agent-sdk/agent-loop#turns-and-messages) |
| `max_budget_usd` | `float \| None` | `None` | Stop the query when the client-side cost estimate reaches this USD value. The estimate can exceed this value, so [leave headroom](/docs/en/agent-sdk/agent-loop#budget-headroom). Counts only the call's own spend; totals restored from a resumed session don't count. For accuracy caveats and reset behavior, see [Track cost and usage](/docs/en/agent-sdk/cost-tracking) |
| `disallowed_tools` | `list[str]` | `[]` | Tools to deny. A bare name such as `"Bash"` removes the tool from Claude's context. A scoped rule such as `"Bash(rm *)"` leaves the tool available and denies matching calls in every permission mode, including `bypassPermissions`, for the command [as written](/docs/en/permissions#bash-rule-limits). See [Permissions](/docs/en/agent-sdk/permissions#allow-and-deny-rules) |
| `enable_file_checkpointing` | `bool` | `False` | Enable file change tracking for rewinding. See [File checkpointing](/docs/en/agent-sdk/file-checkpointing) |
| `model` | `str \| None` | `None` | Claude model alias or full model name. See [accepted values and provider-specific IDs](/docs/en/model-config#available-models) |
| `fallback_model` | `str \| None` | `None` | Fallback model to use if the primary model fails. Accepts a comma-separated list. For guidance, see [Choose a model](/docs/en/agent-sdk/configuration#choose-a-model) |
| `betas` | `list[SdkBeta]` | `[]` | Beta features to enable. See [`SdkBeta`](#sdkbeta) for available options |
| `output_format` | `dict[str, Any] \| None` | `None` | Output format for structured responses (for example, `{"type": "json_schema", "schema": {...}}`). See [Structured outputs](/docs/en/agent-sdk/structured-outputs) for details |
| `permission_prompt_tool_name` | `str \| None` | `None` | MCP tool name for permission prompts |
| `cwd` | `str \| Path \| None` | `None` | Working directory for the Claude Code subprocess |
| `cli_path` | `str \| Path \| None` | `None` | Custom path to the Claude Code CLI executable |
| `settings` | `str \| None` | `None` | Path to a settings file or an inline JSON string |
| `add_dirs` | `list[str \| Path]` | `[]` | Additional directories Claude can access. The SDK passes each entry to Claude Code as `--add-dir`, so with the `project` setting source Claude Code also [loads the directory's skills, commands, and subagents](/docs/en/permissions#additional-directories-grant-file-access-not-configuration) |
| `env` | `dict[str, str]` | `{}` | Environment variables merged on top of the inherited process environment. See [Environment variables](/docs/en/env-vars) for variables the underlying CLI reads, and [Handle slow or stalled API responses](#handle-slow-or-stalled-api-responses) for timeout-related variables. A settings file's [`env` block](/docs/en/settings-reference#env) can override your values; see the [`setting_sources`](#settingsource) option. Set `CLAUDE_AGENT_SDK_CLIENT_APP` to identify your app in the User-Agent header |
| `extra_args` | `dict[str, str \| None]` | `{}` | Additional arguments to pass directly to the CLI |
| `max_buffer_size` | `int \| None` | `None` | Longest single message the SDK accepts from the CLI, in characters. `None` uses 1,048,576. A longer message raises [`CLIJSONDecodeError`](#clijsondecodeerror) |
| `debug_stderr` | `Any` | `sys.stderr` | *Deprecated* - The SDK ignores this value. Use the `stderr` callback for CLI stderr output |
| `stderr` | `Callable[[str], None] \| None` | `None` | Callback that receives stderr output from the CLI |
| `can_use_tool` | [`CanUseTool`](#canusetool) ` \| None` | `None` | Tool permission callback, invoked only when the [permission flow](/docs/en/agent-sdk/permissions#how-permissions-are-evaluated) falls through to a prompt. Not invoked for calls auto-approved by `allowed_tools`, allow rules, or `permission_mode`. An allow rule doesn't pre-approve the [actions no mode auto-approves](/docs/en/permission-modes#actions-no-mode-auto-approves). See [`CanUseTool`](#canusetool) for details |
| `ask_when_auto_mode_cannot_check` | `bool` | `False` | Set to `True` to send tool calls to your [`can_use_tool`](#canusetool) callback instead of denying them when [auto mode's safety check](/docs/en/permission-modes#eliminate-prompts-with-auto-mode) isn't available. Claude Code still denies some of these calls itself, such as when the check times out, and denies all of them if the session loads any custom [auto mode block rule](/docs/en/auto-mode-config#override-the-block-and-allow-rules). Use this option only if a person answers the prompts, because allowed calls run unchecked. Requires Python Agent SDK 0.2.194 or later and Claude Code v2.1.339 or later |
| `hooks` | `dict[HookEvent, list[HookMatcher]] \| None` | `None` | Hook configurations for intercepting events |
| `user` | `str \| None` | `None` | On POSIX platforms, the OS user account the Claude Code subprocess runs as. Claude Code keeps the parent process's groups and environment, including `HOME`, and runs in `cwd` |
| `include_partial_messages` | `bool` | `False` | Include partial message streaming events. When enabled, [`StreamEvent`](#streamevent) messages are yielded |
| `include_hook_events` | `bool` | `False` | Include hook lifecycle events in the message stream as `HookEventMessage` objects |
| `forward_subagent_text` | `bool` | `False` | Forward subagent text and thinking blocks in the message stream. Without this option, Claude Code omits the text and thinking blocks of a subagent that runs in the [foreground](/docs/en/sub-agents#run-subagents-in-foreground-or-background). For nested subagents, skills with `context: fork`, and the Claude Code version each needs, see [Follow subagent messages](/docs/en/headless#follow-subagent-messages). Requires Python Agent SDK 0.2.140 or later |
| `verbatim_prompts` | `bool` | `False` | Deliver every prompt as written. The SDK sends each user message with `client_composed` set to `True`. See [`client_composed`](/docs/en/agent-sdk/typescript#sdkusermessage) for what Claude Code skips on those messages. Use this option when your prompt text includes content the end user didn't type. For per-turn control, leave it off and set `"client_composed": True` on individual streamed messages instead. While the option is on, the SDK overwrites any `client_composed` value you set. Requires Python Agent SDK 0.2.158 or later and Claude Code v2.1.248 or later; the CLI bundled with those SDK versions satisfies the Claude Code requirement |
| `fork_session` | `bool` | `False` | When resuming with `resume`, fork to a new session ID instead of continuing the original session |
| `resume_session_at` | `str \| None` | `None` | When resuming, load the conversation only up to and including the message with this UUID. Use with `resume`, and usually `fork_session`, to branch from an earlier point. Requires Python Agent SDK 0.2.137 or later |
| `resume_drops_turn` | `str \| None` | `None` | UUID of the user prompt whose turn a `resume_session_at` truncation discards. When set, the CLI refuses the resume if the discarded range holds entries not attributable to that turn. Requires Python Agent SDK 0.2.137 or later and Claude Code v2.1.223 or later; the CLI bundled with those SDK versions satisfies the Claude Code requirement |
| `agents` | `dict[str, AgentDefinition] \| None` | `None` | Programmatically defined subagents. See [`AgentDefinition`](#agentdefinition) |
| `plugins` | `list[SdkPluginConfig]` | `[]` | Load custom plugins from local paths. See [Plugins](/docs/en/agent-sdk/plugins) for details |
| `sandbox` | [`SandboxSettings`](#sandboxsettings) ` \| None` | `None` | Configure sandbox behavior programmatically. See [Sandbox settings](#sandboxsettings) for details |
| `setting_sources` | `list[SettingSource] \| None` | `None` (CLI defaults: all sources) | Control which filesystem settings to load. Pass `[]` to disable user, project, and local settings. With `skills` set and this field unset, only user and project sources load. Set `setting_sources` explicitly to keep local settings. Endpoint-managed policy loads regardless; server-managed settings are fetched when the session authenticates with an organization credential on an [eligible configuration](/docs/en/server-managed-settings#platform-availability). For inputs read regardless of this option, see [What settingSources does not control](/docs/en/agent-sdk/claude-code-features#what-settingsources-does-not-control) |
| `skills` | `list[str] \| Literal["all"] \| None` | `None` | Limits the main agent's skills. Pass `"all"` to enable every discovered skill, or a list of skill names. Pass exact names only. The SDK rejects malformed and wildcard-form names with a `ValueError` before starting the Claude Code process; this check requires Python Agent SDK 0.2.129 or later. If you also pass `tools`, include `"Skill"` in that list. See [Skills](/docs/en/agent-sdk/skills) |
| `max_thinking_tokens` | `int \| None` | `None` | *Deprecated* - Maximum tokens for thinking blocks. Use `thinking` instead |
| `thinking` | [`ThinkingConfig`](#thinkingconfig) ` \| None` | `None` | Controls extended thinking behavior. Takes precedence over `max_thinking_tokens` |
| `effort` | [`EffortLevel`](#effortlevel) ` \| None` | `None` | Effort level for thinking depth. See [adjust the effort level](/docs/en/model-config#adjust-effort-level) |
| `session_store` | [`SessionStore`](/docs/en/agent-sdk/session-storage#the-sessionstore-interface) ` \| None` | `None` | Mirror session transcripts to an external backend so another host can resume them. See [Persist sessions to external storage](/docs/en/agent-sdk/session-storage) |
| `session_store_flush` | `Literal["batched", "eager"]` | `"batched"` | When to flush mirrored transcript entries to `session_store`. `"batched"` flushes once per turn or when the buffer fills; `"eager"` triggers a background flush after every frame. Ignored when `session_store` is `None` |
| `load_timeout_ms` | `int` | `60000` | Per-call timeout for `session_store.load()` and `list_subkeys()` during resume materialization, in milliseconds |
| `task_budget` | `TaskBudget \| None` | `None` | API-side token budget. Sent as `output_config.task_budget` with the `task-budgets-2026-03-13` beta header. Pass `{"total": <int>}` |
| `client_app` | `str \| None` | `None` | Your app's identifier in the User-Agent header, such as `"my-app/1.0.0"`. Requires Python Agent SDK 0.2.181 or later |

#### Handle slow or stalled API responses

The CLI subprocess reads several environment variables that control API timeouts and stall detection. Pass them through `ClaudeAgentOptions.env`:

```python theme={null}
from claude_agent_sdk import ClaudeAgentOptions

options = ClaudeAgentOptions(
    env={
        "API_TIMEOUT_MS": "120000",
        "CLAUDE_CODE_MAX_RETRIES": "2",
        "CLAUDE_ASYNC_AGENT_STALL_TIMEOUT_MS": "120000",
    },
)
```

* [`API_TIMEOUT_MS`](/docs/en/env-vars): how long each request attempt can wait for response headers, in milliseconds. It doesn't limit how long a streaming response runs after the headers arrive. Default `600000`. Applies to the main loop and all subagents.
* `CLAUDE_CODE_MAX_RETRIES`: maximum API retries. Default `10`, capped at `15`. Each retry gets its own `API_TIMEOUT_MS` window.

  For unattended runs that need to wait through longer outages, set [`CLAUDE_CODE_RETRY_WATCHDOG=1`](/docs/en/errors#tune-retry-behavior) to keep retrying transient capacity errors. With `CLAUDE_CODE_RETRY_WATCHDOG` set on v2.1.199 or later, the cap doesn't apply, and the default for other transient errors is `300`.
* `CLAUDE_ASYNC_AGENT_STALL_TIMEOUT_MS`: stall watchdog for subagents. While the stream watchdog is on, the default is `CLAUDE_STREAM_IDLE_TIMEOUT_MS` plus 5 minutes, which comes to `600000` unless you raise that variable. With the stream watchdog off, the default is `600000`. Before v2.1.257, the default was always `600000`.

  The timer resets on each stream event. On a stall, Claude Code aborts the subagent and reports the stall to the parent. For a background subagent, it also marks the task failed and attaches any partial result.
* `CLAUDE_ENABLE_STREAM_WATCHDOG` with `CLAUDE_STREAM_IDLE_TIMEOUT_MS`: stream watchdog that aborts the request when headers have arrived but the response body stops streaming. The watchdog is on by default for all providers; set `CLAUDE_ENABLE_STREAM_WATCHDOG=0` to disable it. `CLAUDE_STREAM_IDLE_TIMEOUT_MS` defaults to `300000`, which is also its minimum: lower values are raised to it. What Claude Code does after the abort depends on how far the response had progressed; see [Automatic retries](/docs/en/errors#automatic-retries).

  While the watchdog waits out a response that a gateway behind `ANTHROPIC_BASE_URL` holds open with keep-alive pings, a host that sets `include_partial_messages` keeps receiving `ping` [`StreamEvent`](#streamevent) messages. Read those frames as liveness rather than timing the session out on silence. Before v2.1.257, the frames stopped 5 minutes after the last real stream event.
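
The rules above can be sketched as arithmetic. Both functions are hypothetical. The first estimates total time spent waiting for headers; it ignores any delay between retries and assumes `CLAUDE_CODE_RETRY_WATCHDOG` is unset. The second models the subagent stall default on v2.1.257 or later and assumes the idle timeout's minimum applies before the 5 minutes are added.

```python theme={null}
# Hypothetical estimate: first attempt plus retries, each with its own window
def max_header_wait_ms(timeout_ms: int = 600_000, max_retries: int = 10) -> int:
    attempts = 1 + min(max_retries, 15)  # Retries are capped at 15
    return attempts * timeout_ms


# Hypothetical model of the CLAUDE_ASYNC_AGENT_STALL_TIMEOUT_MS default
def default_stall_timeout_ms(
    idle_timeout_ms: int = 300_000, watchdog_on: bool = True
) -> int:
    if not watchdog_on:
        return 600_000
    # Assumption: the 300000 minimum applies before adding 5 minutes
    return max(idle_timeout_ms, 300_000) + 5 * 60 * 1000


print(max_header_wait_ms(120_000, 2))  # 360000
print(default_stall_timeout_ms())  # 600000
print(default_stall_timeout_ms(600_000))  # 900000
```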

### `OutputFormat`

Configuration for structured output validation. Pass this as a `dict` to the `output_format` field on `ClaudeAgentOptions`:

```python theme={null}
# Expected dict shape for output_format
{
    "type": "json_schema",
    "schema": {...},  # Your JSON Schema definition
}
```

| Field | Required | Description |
| :- | :- | :- |
| `type` | Yes | Must be `"json_schema"` for JSON Schema validation |
| `schema` | Yes | JSON Schema definition for output validation |
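
A minimal sketch of a filled-in value. The `summary` and `issue_count` properties are hypothetical; replace them with the fields your application needs.

```python theme={null}
import json
from typing import Any

output_format: dict[str, Any] = {
    "type": "json_schema",
    "schema": {
        "type": "object",
        # Hypothetical fields for a code review result
        "properties": {
            "summary": {"type": "string"},
            "issue_count": {"type": "integer"},
        },
        "required": ["summary", "issue_count"],
    },
}

# The value contains only JSON-serializable data
print(json.dumps(output_format, indent=2))
```

Pass it as `ClaudeAgentOptions(output_format=output_format)`.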

### `SystemPromptPreset`

Configuration for using Claude Code's preset system prompt with optional additions.

```python theme={null}
class SystemPromptPreset(TypedDict):
    type: Literal["preset"]
    preset: Literal["claude_code"]
    append: NotRequired[str]
    exclude_dynamic_sections: NotRequired[bool]
    snapshot: NotRequired[bool]
```

| Field | Required | Description |
| :- | :- | :- |
| `type` | Yes | Must be `"preset"` to use a preset system prompt |
| `preset` | Yes | Must be `"claude_code"` to use Claude Code's system prompt |
| `append` | No | Additional instructions to append to the preset system prompt |
| `exclude_dynamic_sections` | No | Move per-user context, such as the auto memory location, from the system prompt into the first user message. Improves prompt-cache reuse across users and machines. See [Modify system prompts](/docs/en/agent-sdk/modifying-system-prompts#improve-prompt-caching-across-users-and-machines) |
| `snapshot` | No | Set to `False` to rebuild the system prompt on every request instead of [reusing the prompt the session recorded on its first request](/docs/en/agent-sdk/modifying-system-prompts#change-the-prompt-of-an-existing-session). Requires `claude-agent-sdk` v0.2.153 or later |
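
Because `SystemPromptPreset` is a `TypedDict`, a plain dict works. A minimal sketch, with hypothetical `append` text:

```python theme={null}
from typing import Any

system_prompt: dict[str, Any] = {
    "type": "preset",
    "preset": "claude_code",
    # Hypothetical project-specific instruction
    "append": "Run the test suite before you report a task as done.",
    # Move per-user context into the first user message for better cache reuse
    "exclude_dynamic_sections": True,
}
```

Pass it as `ClaudeAgentOptions(system_prompt=system_prompt)`.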

### `SystemPromptCustom`

A custom system prompt in object form. It's equivalent to passing a string as `system_prompt`, but it can also set `snapshot`. Requires `claude-agent-sdk` v0.2.153 or later.

```python theme={null}
class SystemPromptCustom(TypedDict):
    type: Literal["custom"]
    prompt: str
    snapshot: NotRequired[bool]
```

| Field | Required | Description |
| :- | :- | :- |
| `type` | Yes | Must be `"custom"` |
| `prompt` | Yes | The system prompt text. Passed to the CLI as a command-line argument, so the [command-line length limits](#systempromptfile) apply |
| `snapshot` | No | Same as [`SystemPromptPreset.snapshot`](#systempromptpreset), applied to `prompt` |
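
A minimal sketch comparing the string form with the object form, using hypothetical prompt text:

```python theme={null}
from typing import Any

prompt_text = "You are a release-notes assistant."  # Hypothetical prompt

# String form: no way to set snapshot
string_form = prompt_text

# Object form: same prompt, rebuilt on every request
object_form: dict[str, Any] = {
    "type": "custom",
    "prompt": prompt_text,
    "snapshot": False,
}
```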

### `SystemPromptFile`

Configuration for loading a custom system prompt from a file instead of passing it as a string. The SDK maps this to the CLI [`--system-prompt-file`](/docs/en/cli-reference#system-prompt-flags) flag.

Use the file form when the prompt is large. The SDK passes a string `system_prompt` on the CLI subprocess argv, so an oversized prompt hits OS command-line length limits before the SDK sends any API request. On Linux, a single argument longer than roughly 128 KB fails at process spawn with `Argument list too long`. On Windows, the whole command line is capped at roughly 32 KB, so the string form fails at a lower threshold.

```python theme={null}
class SystemPromptFile(TypedDict):
    type: Literal["file"]
    path: str
```

| Field | Required | Description |
| :- | :- | :- |
| `type` | Yes | Must be `"file"` to load the prompt from disk |
| `path` | Yes | Path to a file containing the system prompt |

### `SettingSource`

Controls which filesystem-based configuration sources the SDK loads settings from.

```python theme={null}
SettingSource = Literal["user", "project", "local"]
```

| Value | Description | Location |
| :- | :- | :- |
| `"user"` | Global user settings | `~/.claude/settings.json` |
| `"project"` | Shared project settings (version controlled) | `.claude/settings.json` |
| `"local"` | Local project settings, gitignored when Claude Code saves a setting to it | `.claude/settings.local.json` |

#### Default behavior

When you leave `setting_sources` unset, `query()` loads user, project, and local settings, the same as the Claude Code CLI. If you set the `skills` option, the default differs, as the [`setting_sources`](#claudeagentoptions) row describes.

For managed policy and other inputs that load independently of `setting_sources`, see [What settingSources does not control](/docs/en/agent-sdk/claude-code-features#what-settingsources-does-not-control).

#### Why use setting_sources

**Disable filesystem settings:**

```python theme={null}
# Do not load user, project, or local settings from disk
import asyncio
from claude_agent_sdk import query, ClaudeAgentOptions


async def main():
    async for message in query(
        prompt="Analyze this code",
        options=ClaudeAgentOptions(
            setting_sources=[]
        ),
    ):
        print(message)


asyncio.run(main())
```

> [!NOTE]
>
> In Python SDK 0.1.59 and earlier, an empty list was treated the same as omitting the option, so `setting_sources=[]` did not disable filesystem settings. Upgrade to a newer release if you need an empty list to take effect. The TypeScript SDK is not affected.

**Load only specific setting sources:**

```python theme={null}
# Load only project settings, ignore user and local
import asyncio
from claude_agent_sdk import query, ClaudeAgentOptions


async def main():
    async for message in query(
        prompt="Run CI checks",
        options=ClaudeAgentOptions(
            setting_sources=["project"]  # Only .claude/settings.json
        ),
    ):
        print(message)


asyncio.run(main())
```

**SDK-only applications:**

```python theme={null}
# Define everything programmatically.
# Pass [] to opt out of filesystem setting sources.
import asyncio
from claude_agent_sdk import AgentDefinition, ClaudeAgentOptions, query


async def main():
    async for message in query(
        prompt="Review this PR",
        options=ClaudeAgentOptions(
            setting_sources=[],
            agents={
                "code-reviewer": AgentDefinition(
                    description="Reviews code changes",
                    prompt="You are a code reviewer. Report issues in the diff.",
                ),
            },
            allowed_tools=["Read", "Grep", "Glob"],
        ),
    ):
        print(message)


asyncio.run(main())
```

To load CLAUDE.md project instructions, include `"project"` in `setting_sources`. See [Modify system prompts](/docs/en/agent-sdk/modifying-system-prompts#claude-md-files-for-project-level-instructions) for how CLAUDE.md loading interacts with the system prompt options.

#### Settings precedence

When the SDK loads more than one settings file, most settings follow this [precedence](/docs/en/settings#settings-precedence) (highest to lowest):

1. Local settings (`.claude/settings.local.json`)
2. Project settings (`.claude/settings.json`)
3. User settings (`~/.claude/settings.json`)

Permission rules you pass in `allowed_tools` or `settings` [add to](/docs/en/settings#lists-merge-instead-of-overriding) the rules in these files. For most single values, Claude Code uses the value in `settings` over the value in these files. Managed policy settings take precedence over most programmatic options.
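
These rules can be sketched as a layered merge in which higher layers replace single values and lists accumulate. `merge_settings` is a hypothetical, simplified model rather than Claude Code's implementation: it leaves out managed policy, nested objects other than `permissions`, and the settings that follow other rules.

```python theme={null}
from typing import Any


# Hypothetical model: pass layers from lowest to highest precedence
def merge_settings(*layers: dict[str, Any]) -> dict[str, Any]:
    merged: dict[str, Any] = {}
    for layer in layers:
        for key, value in layer.items():
            current = merged.get(key)
            if isinstance(value, list) and isinstance(current, list):
                merged[key] = current + value  # Lists accumulate
            elif key == "permissions" and current is not None:
                merged[key] = merge_settings(current, value)  # Permission rules add up
            else:
                merged[key] = value  # The higher layer wins
    return merged


# Hypothetical file contents
user = {"model": "haiku", "permissions": {"allow": ["Read"]}}
project = {"model": "sonnet", "permissions": {"allow": ["Grep"]}}
local = {"model": "opus"}
settings_option = {"permissions": {"allow": ["Glob"]}}

effective = merge_settings(user, project, local, settings_option)
print(effective["model"])  # opus
print(effective["permissions"]["allow"])  # ['Read', 'Grep', 'Glob']
```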

### `AgentDefinition`

Configuration for a subagent defined programmatically.

```python theme={null}
@dataclass
class AgentDefinition:
    description: str
    prompt: str
    tools: list[str] | None = None
    disallowedTools: list[str] | None = None
    model: str | None = None
    skills: list[str] | None = None
    memory: Literal["user", "project", "local"] | None = None
    mcpServers: list[str | dict[str, Any]] | None = None
    initialPrompt: str | None = None
    maxTurns: int | None = None
    background: bool | None = None
    effort: EffortLevel | int | None = None
    permissionMode: PermissionMode | None = None
```

| Field | Required | Description |
| :- | :- | :- |
| `description` | Yes | Natural language description of when to use this agent |
| `prompt` | Yes | The agent's system prompt |
| `tools` | No | List of tool names available to this agent. If omitted, the agent inherits every [tool available to subagents](/docs/en/sub-agents#available-tools) |
| `disallowedTools` | No | List of tool names to remove from the agent's tool set. MCP server-level patterns are also accepted: `mcp__server` or `mcp__server__*` removes every tool from that server, and `mcp__*` removes every MCP tool from any server |
| `model` | No | Model override for this agent. Accepts an alias such as `"sonnet"`, `"opus"`, `"haiku"`, or `"inherit"`, or a full model ID. When you omit it, Claude Code picks the model in the [subagent model order](/docs/en/sub-agents#choose-a-model) |
| `skills` | No | List of skill names to preload into the agent's context at startup. Unlisted skills remain invocable through the Skill tool |
| `memory` | No | Memory source for this agent: `"user"`, `"project"`, or `"local"` |
| `mcpServers` | No | MCP servers to add to any that this agent inherits. Each entry is a server name or an inline `{name: config}` dict |
| `initialPrompt` | No | Auto-submitted as the first user turn when this agent runs as the main thread agent |
| `maxTurns` | No | Maximum number of agentic turns before the agent stops |
| `background` | No | Run this agent as a non-blocking background task when invoked |
| `effort` | No | Reasoning effort level for this agent. Accepts a named level or an integer. See [`EffortLevel`](#effortlevel) |
| `permissionMode` | No | Permission mode for tool execution within this agent. The [subagent inheritance rules](/docs/en/agent-sdk/permissions#available-modes) decide when it applies. See [`PermissionMode`](#permissionmode) |

> [!NOTE]
>
> `AgentDefinition` field names use camelCase, such as `disallowedTools`, `permissionMode`, and `maxTurns`. These names map directly to the wire format shared with the TypeScript SDK. This differs from `ClaudeAgentOptions`, which uses Python snake_case for the equivalent top-level fields such as `disallowed_tools` and `permission_mode`. Because `AgentDefinition` is a dataclass, passing a snake_case keyword raises a `TypeError` at construction time.

### `PermissionMode`

Permission modes for controlling tool execution. For the controls that still apply in `bypassPermissions` mode, see [Bypass permissions mode](/docs/en/agent-sdk/permissions#bypass-permissions-mode-bypasspermissions).

```python theme={null}
PermissionMode = Literal[
    "default",  # Standard permission behavior
    "acceptEdits",  # Auto-accept file edits
    "plan",  # Planning mode - Claude explores and plans
    "dontAsk",  # Deny calls that would otherwise prompt
    "bypassPermissions",  # Bypass most permission checks (use with caution)
    "auto",  # A model classifier reviews actions such as shell commands and network requests
]
```

### `EffortLevel`

Effort levels for guiding thinking depth.

```python theme={null}
EffortLevel = Literal[
    "low",  # Minimal thinking, fastest responses
    "medium",  # Moderate thinking
    "high",  # Deep reasoning
    "xhigh",  # Extended reasoning; falls back to "high" on models that don't support it
    "max",  # Maximum effort
]
```

### `CanUseTool`

Type alias for tool permission callback functions.

```python theme={null}
CanUseTool = Callable[
    [str, dict[str, Any], ToolPermissionContext], Awaitable[PermissionResult]
]
```

The callback receives:

* `tool_name`: Name of the tool being called
* `input_data`: The tool's input parameters
* `context`: A `ToolPermissionContext` with additional information

The callback returns a `PermissionResult` (either `PermissionResultAllow` or `PermissionResultDeny`).

The callback replaces the interactive permission prompt. The SDK calls `can_use_tool` when the [permission evaluation flow](/docs/en/agent-sdk/permissions#how-permissions-are-evaluated) resolves to a prompt. Calls approved in either of these ways run without calling `can_use_tool`:

* A call that an `allowed_tools` entry or a settings allow rule approves
* A call the permission mode approves, such as a file edit in `acceptEdits` mode

To check those calls, use a [`PreToolUse` hook](/docs/en/agent-sdk/hooks), which runs for them too.

An allow rule doesn't pre-approve the [actions no mode auto-approves](/docs/en/permission-modes#actions-no-mode-auto-approves); see [How permissions are evaluated](/docs/en/agent-sdk/permissions#how-permissions-are-evaluated) for which of them reach the callback and what happens in `dontAsk` and `auto` mode.

### `ToolPermissionContext`

Context information passed to tool permission callbacks.

```python theme={null}
@dataclass
class ToolPermissionContext:
    signal: Any | None = None  # Future: abort signal support
    suggestions: list[PermissionUpdate] = field(default_factory=list)
    tool_use_id: str | None = None
    agent_id: str | None = None
    blocked_path: str | None = None
    decision_reason: str | None = None
    title: str | None = None
    display_name: str | None = None
    description: str | None = None
    auto_mode_unchecked: bool = False
```

| Field | Type | Description |
| :- | :- | :- |
| `signal` | `Any \| None` | Reserved for future abort signal support |
| `suggestions` | `list[PermissionUpdate]` | Permission update suggestions from the CLI. Bash prompts can include a suggestion with the `localSettings` destination. Returning that suggestion in `updated_permissions` writes the rule to `.claude/settings.local.json`, so it persists across sessions |
| `tool_use_id` | `str \| None` | Identifier of the specific tool call this prompt is for. Always populated when delivered to `can_use_tool` |
| `agent_id` | `str \| None` | Subagent ID when the call originates from a subagent; `None` for the main agent |
| `blocked_path` | `str \| None` | File path that triggered the permission request, when applicable. For example, when a Bash command tries to access a path outside allowed directories |
| `decision_reason` | `str \| None` | Reason this permission request was triggered. Forwarded from a `PreToolUse` hook's `permissionDecisionReason` when the hook returned `"ask"` |
| `title` | `str \| None` | Full permission prompt sentence, such as `Claude wants to read foo.txt`. Use as the primary prompt text when present |
| `display_name` | `str \| None` | Short noun phrase for the tool action, such as `Read file`, suitable for button labels |
| `description` | `str \| None` | Human-readable subtitle for the permission UI |
| `auto_mode_unchecked` | `bool` | `True` when Claude Code asks your app in place of [auto mode's safety check](/docs/en/permission-modes#eliminate-prompts-with-auto-mode). Show a person the `decision_reason` text, and say that auto mode didn't check the call. A [`PermissionResultAllow`](#permissionresultallow) result covers only that call: Claude Code drops any `updated_permissions` you return. See [`ask_when_auto_mode_cannot_check`](#claudeagentoptions). Requires Python Agent SDK 0.2.194 or later |
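
The display fields can be combined into prompt text for your own permission UI. This is a rough sketch: `build_prompt` is a hypothetical helper, the fallback wording is an assumption, and `SimpleNamespace` stands in for a real `ToolPermissionContext`.

```python theme={null}
from types import SimpleNamespace
from typing import Any


def build_prompt(tool_name: str, context: Any) -> str:
    """Hypothetical helper: turn a permission context into prompt text."""
    # Prefer the full sentence; otherwise fall back to assumed wording.
    lines = [context.title or f"Allow {context.display_name or tool_name}?"]
    if context.description:
        lines.append(context.description)
    if context.blocked_path:
        lines.append(f"Path: {context.blocked_path}")
    if context.decision_reason:
        lines.append(f"Reason: {context.decision_reason}")
    # getattr tolerates SDK versions that predate this field.
    if getattr(context, "auto_mode_unchecked", False):
        lines.append("Auto mode didn't check this call.")
    return "\n".join(lines)


# Stand-in for a ToolPermissionContext.
context = SimpleNamespace(
    title="Claude wants to read foo.txt",
    display_name="Read file",
    description=None,
    blocked_path=None,
    decision_reason=None,
)
print(build_prompt("Read", context))  # Claude wants to read foo.txt
```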

### `PermissionResult`

Union type for permission callback results.

```python theme={null}
PermissionResult = PermissionResultAllow | PermissionResultDeny
```

### `PermissionResultAllow`

Result indicating the tool call should be allowed.

```python theme={null}
@dataclass
class PermissionResultAllow:
    behavior: Literal["allow"] = "allow"
    updated_input: dict[str, Any] | None = None
    updated_permissions: list[PermissionUpdate] | None = None
```

| Field | Type | Default | Description |
| :- | :- | :- | :- |
| `behavior` | `Literal["allow"]` | `"allow"` | Must be `"allow"` |
| `updated_input` | `dict[str, Any] \| None` | `None` | Modified input to use instead of the original input |
| `updated_permissions` | `list[PermissionUpdate] \| None` | `None` | Permission updates to apply |

If you return `PermissionResultAllow` with more than 4,096 items in `updated_permissions`, Claude Code treats the result as invalid and denies the tool call. Each [`PermissionUpdate`](#permissionupdate) counts as one item, and so does each entry in its `rules` or `directories` list. The denial message ends with `updatedPermissions may hold at most 4096 updates, rules and directories in all.` To avoid the denial, return 4,096 items or fewer.
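
The counting rule can be checked before you return a result. A minimal sketch, where `count_permission_items` is a hypothetical helper and `SimpleNamespace` stands in for `PermissionUpdate`:

```python theme={null}
from types import SimpleNamespace
from typing import Any

MAX_PERMISSION_ITEMS = 4096


def count_permission_items(updates: list[Any]) -> int:
    """Hypothetical helper: one item per update, rule, and directory."""
    return sum(
        1 + len(update.rules or []) + len(update.directories or [])
        for update in updates
    )


# Stand-ins for PermissionUpdate objects with placeholder entries.
updates = [
    SimpleNamespace(rules=["rule-a", "rule-b"], directories=None),  # 1 + 2 items
    SimpleNamespace(rules=None, directories=["/tmp/shared"]),  # 1 + 1 items
]
print(count_permission_items(updates))  # 5
print(count_permission_items(updates) <= MAX_PERMISSION_ITEMS)  # True
```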

### `PermissionResultDeny`

Result indicating the tool call should be denied.

```python theme={null}
@dataclass
class PermissionResultDeny:
    behavior: Literal["deny"] = "deny"
    message: str = ""
    interrupt: bool = False
```

| Field | Type | Default | Description |
| :- | :- | :- | :- |
| `behavior` | `Literal["deny"]` | `"deny"` | Must be `"deny"` |
| `message` | `str` | `""` | Message explaining why the tool call was denied |
| `interrupt` | `bool` | `False` | Whether to interrupt the current execution |

### `PermissionUpdate`

Configuration for updating permissions programmatically.

```python theme={null}
@dataclass
class PermissionUpdate:
    type: Literal[
        "addRules",
        "replaceRules",
        "removeRules",
        "setMode",
        "addDirectories",
        "removeDirectories",
    ]
    rules: list[PermissionRuleValue] | None = None
    behavior: Literal["allow", "deny", "ask"] | None = None
    mode: PermissionMode | None = None
    directories: list[str] | None = None
    destination: (
        Literal["userSettings", "projectSettings", "localSettings", "session"] | None
    ) = None
```

| Field | Type | Description |
| :- | :- | :- |
| `type` | `Literal[...]` | The type of permission update operation |
| `rules` | `list[PermissionRuleValue] \| None` | Rules for the `addRules`, `replaceRules`, and `removeRules` operations |
| `behavior` | `Literal["allow", "deny", "ask"] \| None` | Behavior for rule-based operations |
| `mode` | `PermissionMode \| None` | Mode for the `setMode` operation |
| `directories` | `list[str] \| None` | Directories for the `addDirectories` and `removeDirectories` operations |
| `destination` | `Literal[...] \| None` | Where to apply the permission update |

### `PermissionRuleValue`

A rule to add, replace, or remove in a permission update.

```python theme={null}
@dataclass
class PermissionRuleValue:
    tool_name: str
    rule_content: str | None = None
```

### `ToolsPreset`

Preset tools configuration for using Claude Code's default tool set.

```python theme={null}
class ToolsPreset(TypedDict):
    type: Literal["preset"]
    preset: Literal["claude_code"]
```

### `ThinkingConfig`

Controls extended thinking behavior. A union of three configurations:

```python theme={null}
ThinkingDisplay = Literal["summarized", "omitted"]


class ThinkingConfigAdaptive(TypedDict):
    type: Literal["adaptive"]
    display: NotRequired[ThinkingDisplay]


class ThinkingConfigEnabled(TypedDict):
    type: Literal["enabled"]
    budget_tokens: int
    display: NotRequired[ThinkingDisplay]


class ThinkingConfigDisabled(TypedDict):
    type: Literal["disabled"]


ThinkingConfig = ThinkingConfigAdaptive | ThinkingConfigEnabled | ThinkingConfigDisabled
```

| Variant | Fields | Description |
| :- | :- | :- |
| `adaptive` | `type`, `display` | Claude adaptively decides when to think |
| `enabled` | `type`, `budget_tokens`, `display` | Enable thinking with a specific token budget |
| `disabled` | `type` | Turn thinking off [where the model and provider allow it](/docs/en/model-config#where-you-cant-turn-thinking-off) |

The optional `display` field controls whether thinking text is returned `"summarized"` or `"omitted"`. On Claude Opus 4.7 and later, the API default is `"omitted"`, so set `"summarized"` to receive thinking content in [`ThinkingBlock`](#thinkingblock) outputs. On providers such as Amazon Bedrock and Google Cloud's Agent Platform, Claude Code doesn't pass `display` for the older models it recognizes (Opus 4.6, Sonnet 4.6, Haiku 4.5, and earlier), so those models use their own default.

Because these are `TypedDict` classes, they're plain dicts at runtime. Either construct them as dict literals or call the class like a constructor; both produce a `dict`. Access fields with `config["budget_tokens"]`, not `config.budget_tokens`:

```python theme={null}
from claude_agent_sdk import ClaudeAgentOptions, ThinkingConfigEnabled

# Option 1: dict literal (recommended, no ThinkingConfigEnabled import needed)
options = ClaudeAgentOptions(thinking={"type": "enabled", "budget_tokens": 20000})

# Option 2: constructor-style (returns a plain dict)
config = ThinkingConfigEnabled(type="enabled", budget_tokens=20000)
print(config["budget_tokens"])  # 20000
# config.budget_tokens would raise AttributeError
```

### `TaskBudget`

API-side task budget in tokens, used with the `task_budget` field in `ClaudeAgentOptions`.

```python theme={null}
class TaskBudget(TypedDict):
    total: int
```

| Field | Type | Description |
| :- | :- | :- |
| `total` | `int` | Total token budget for the task |

Because this is a `TypedDict`, pass it as a plain dict, such as `ClaudeAgentOptions(task_budget={"total": 50000})`.

### `SdkBeta`

Literal type for SDK beta features.

```python theme={null}
SdkBeta = Literal["context-1m-2025-08-07"]
```

Use with the `betas` field in `ClaudeAgentOptions` to enable beta features.

To run a session with a [1M-token context window](/docs/en/model-config#extended-context), set the `model` field to one of the following:

* A model that has that window by default, such as `claude-opus-5-5`. Its sessions [compact near 400K tokens](/docs/en/model-config#compaction-near-400k-on-a-1m-model) by default
* The `[1m]` variant of a model that has one, such as `claude-opus-4-6[1m]`

### `McpSdkServerConfig`

Configuration for an in-process MCP server. Create one with `create_sdk_mcp_server()`. To use your own `mcp.server.Server` object, set all three fields in the dict and put that object in the `instance` field.

```python theme={null}
class McpSdkServerConfig(TypedDict):
    type: Literal["sdk"]
    name: str
    instance: Any  # MCP Server instance
```

### `McpServerConfig`

Union type for MCP server configurations.

```python theme={null}
McpServerConfig = (
    McpStdioServerConfig | McpSSEServerConfig | McpHttpServerConfig | McpSdkServerConfig
)
```

#### `McpStdioServerConfig`

```python theme={null}
class McpStdioServerConfig(TypedDict):
    type: NotRequired[Literal["stdio"]]  # Optional for backwards compatibility
    command: str
    args: NotRequired[list[str]]
    env: NotRequired[dict[str, str]]
```

#### `McpSSEServerConfig`

```python theme={null}
class McpSSEServerConfig(TypedDict):
    type: Literal["sse"]
    url: str
    headers: NotRequired[dict[str, str]]
```

#### `McpHttpServerConfig`

```python theme={null}
class McpHttpServerConfig(TypedDict):
    type: Literal["http"]
    url: str
    headers: NotRequired[dict[str, str]]
```
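
Because these configs are `TypedDict` classes, each one is a plain dict. A minimal sketch of the three external transports; the server names, command, URLs, environment variable, and token are placeholders.

```python theme={null}
from typing import Any

# All names, commands, URLs, and credentials below are placeholders.
mcp_servers: dict[str, dict[str, Any]] = {
    # stdio: "type" can be left out
    "local-tools": {
        "command": "python",
        "args": ["server.py"],
        "env": {"LOG_LEVEL": "info"},
    },
    # SSE and HTTP: "type" and "url" are required
    "events": {"type": "sse", "url": "https://example.com/sse"},
    "remote": {
        "type": "http",
        "url": "https://example.com/mcp",
        "headers": {"Authorization": "Bearer <token>"},
    },
}

# A missing "type" identifies the stdio variant.
transports = {name: cfg.get("type", "stdio") for name, cfg in mcp_servers.items()}
print(transports)  # {'local-tools': 'stdio', 'events': 'sse', 'remote': 'http'}
```

Pass the mapping as `ClaudeAgentOptions(mcp_servers=mcp_servers)`.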

### `McpServerStatusConfig`

The configuration of an MCP server as reported by [`get_mcp_status()`](#methods). This is the union of all [`McpServerConfig`](#mcpserverconfig) transport variants plus an output-only `claudeai-proxy` variant for servers proxied through claude.ai.

```python theme={null}
McpServerStatusConfig = (
    McpStdioServerConfig
    | McpSSEServerConfig
    | McpHttpServerConfig
    | McpSdkServerConfigStatus
    | McpClaudeAIProxyServerConfig
)
```

`McpSdkServerConfigStatus` is the serializable form of [`McpSdkServerConfig`](#mcpsdkserverconfig) with only `type` (`"sdk"`) and `name` (`str`) fields; the in-process `instance` is omitted. `McpClaudeAIProxyServerConfig` has `type` (`"claudeai-proxy"`), `url` (`str`), and `id` (`str`) fields.

### `McpStatusResponse`

Response from [`ClaudeSDKClient.get_mcp_status()`](#methods). Wraps the list of server statuses under the `mcpServers` key.

```python theme={null}
class McpStatusResponse(TypedDict):
    mcpServers: list[McpServerStatus]
```

### `McpServerStatus`

Connection status of an MCP server, contained in [`McpStatusResponse`](#mcpstatusresponse).

```python theme={null}
class McpServerStatus(TypedDict):
    name: str
    status: McpServerConnectionStatus  # "connected" | "failed" | "needs-auth" | "pending" | "disabled"
    serverInfo: NotRequired[McpServerInfo]
    error: NotRequired[str]
    config: NotRequired[McpServerStatusConfig]
    scope: NotRequired[str]
    tools: NotRequired[list[McpToolInfo]]
```

| Field | Type | Description |
| :- | :- | :- |
| `name` | `str` | Server name |
| `status` | `str` | One of `"connected"`, `"failed"`, `"needs-auth"`, `"pending"`, or `"disabled"` |
| `serverInfo` | `dict` (optional) | Server name and version (`{"name": str, "version": str}`) |
| `error` | `str` (optional) | Error message if the server failed to connect |
| `config` | [`McpServerStatusConfig`](#mcpserverstatusconfig) (optional) | Server configuration. Same shape as [`McpServerConfig`](#mcpserverconfig) (stdio, SSE, HTTP, or SDK), plus a `claudeai-proxy` variant for servers connected through claude.ai |
| `scope` | `str` (optional) | Configuration scope |
| `tools` | `list` (optional) | Tools provided by this server, each with `name` and `annotations` fields |
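
A minimal sketch of finding servers that need attention in a `get_mcp_status()` response. `servers_needing_attention` is a hypothetical helper, and the sample response is made-up data.

```python theme={null}
from typing import Any


def servers_needing_attention(response: dict[str, Any]) -> dict[str, str]:
    """Hypothetical helper: map each failed or unauthenticated server to a reason."""
    return {
        # "error" is optional, so fall back to the status string.
        server["name"]: server.get("error", server["status"])
        for server in response["mcpServers"]
        if server["status"] in ("failed", "needs-auth")
    }


# Made-up response with the McpStatusResponse shape.
response = {
    "mcpServers": [
        {"name": "files", "status": "connected"},
        {"name": "db", "status": "failed", "error": "connection refused"},
        {"name": "crm", "status": "needs-auth"},
    ]
}
print(servers_needing_attention(response))
# {'db': 'connection refused', 'crm': 'needs-auth'}
```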

### `ContextUsageResponse`

Response from [`ClaudeSDKClient.get_context_usage()`](#methods). The response includes the payload Claude Code renders for the `/context` command in an interactive session. Alongside the token counts, that payload carries display fields such as `color` and `gridRows` that Claude Code uses to draw the `/context` usage grid.

Claude Code builds this payload by sending several requests to the [token-counting](https://platform.claude.com/docs/en/build-with-claude/token-counting) API. These requests don't appear in the message stream, so cost tracking that reads the stream won't see them. On the Anthropic API, token counting isn't billed.

```python theme={null}
class ContextUsageResponse(TypedDict):
    categories: list[ContextUsageCategory]
    totalTokens: int
    maxTokens: int
    rawMaxTokens: int
    percentage: float
    model: str
    isAutoCompactEnabled: bool
    memoryFiles: list[dict[str, Any]]
    mcpTools: list[dict[str, Any]]
    agents: list[dict[str, Any]]
    gridRows: list[list[dict[str, Any]]]
    autoCompactThreshold: NotRequired[int]
    deferredBuiltinTools: NotRequired[list[dict[str, Any]]]
    systemTools: NotRequired[list[dict[str, Any]]]
    systemPromptSections: NotRequired[list[dict[str, Any]]]
    slashCommands: NotRequired[dict[str, Any]]
    skills: NotRequired[dict[str, Any]]  # skill usage with frontmatter breakdown
    messageBreakdown: NotRequired[dict[str, Any]]  # message tokens by type
    apiUsage: NotRequired[dict[str, Any] | None]
```

Each `ContextUsageCategory` entry carries `name`, `tokens`, `color`, and an optional `isDeferred` flag. `totalTokens` is the session's current context usage, and `maxTokens` is the window that usage is measured against. That window is the model's context window, or the lower auto-compaction window when one applies, and `rawMaxTokens` carries the same value as `maxTokens`.

`apiUsage` holds the usage from the latest API response, not a running total for the session. The optional `deferredBuiltinTools`, `systemTools`, and `systemPromptSections` keys are declared on the type but absent from the response.
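
`totalTokens` and `maxTokens` are enough to estimate the remaining headroom. A rough sketch; both helpers are hypothetical, and the 80% threshold and sample numbers are assumptions.

```python theme={null}
from typing import Any


def tokens_remaining(usage: dict[str, Any]) -> int:
    """Hypothetical helper: tokens left in the window usage is measured against."""
    return max(usage["maxTokens"] - usage["totalTokens"], 0)


def near_limit(usage: dict[str, Any], threshold: float = 0.8) -> bool:
    """Hypothetical helper: True once usage reaches an assumed fraction of the window."""
    return usage["totalTokens"] >= threshold * usage["maxTokens"]


# Made-up subset of a ContextUsageResponse.
usage = {"totalTokens": 170_000, "maxTokens": 200_000}
print(tokens_remaining(usage))  # 30000
print(near_limit(usage))  # True
```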

### `SdkPluginConfig`

Configuration for loading plugins in the SDK.

```python theme={null}
class SdkPluginConfig(TypedDict):
    type: Literal["local"]
    path: str
```

| Field | Type | Description |
| :- | :- | :- |
| `type` | `Literal["local"]` | Must be `"local"` (only local plugins are currently supported) |
| `path` | `str` | Absolute or relative path to the plugin directory |

**Example:**

```python theme={null}
from claude_agent_sdk import ClaudeAgentOptions

plugins = [
    {"type": "local", "path": "./my-plugin"},
    {"type": "local", "path": "/absolute/path/to/plugin"},
]
options = ClaudeAgentOptions(plugins=plugins)
```

For complete information on creating and using plugins, see [Plugins](/docs/en/agent-sdk/plugins).

## Message Types

### `Message`

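Union type of all possible messages. Task messages such as [`TaskStartedMessage`](#taskstartedmessage) subclass `SystemMessage`, so the union covers them too.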

```python theme={null}
Message = (
    UserMessage
    | AssistantMessage
    | SystemMessage
    | ResultMessage
    | StreamEvent
    | RateLimitEvent
    | ConversationResetMessage
)
```
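
When you dispatch on message type, check subclasses of `SystemMessage` before `SystemMessage` itself. A minimal sketch, using trimmed local stand-ins so it runs without the SDK; `describe` is a hypothetical helper and the `subtype` values are placeholders.

```python theme={null}
from dataclasses import dataclass
from typing import Any


# Trimmed stand-ins; in an app, import the real classes from the SDK.
@dataclass
class SystemMessage:
    subtype: str
    data: dict[str, Any]


@dataclass
class TaskStartedMessage(SystemMessage):
    task_id: str


@dataclass
class ResultMessage:
    subtype: str


def describe(message: object) -> str:
    """Hypothetical helper: label a message by its type."""
    # The subclass check must come first, or SystemMessage would match it.
    if isinstance(message, TaskStartedMessage):
        return f"task started: {message.task_id}"
    if isinstance(message, SystemMessage):
        return f"system: {message.subtype}"
    if isinstance(message, ResultMessage):
        return f"result: {message.subtype}"
    return "other"


print(describe(TaskStartedMessage("placeholder", {}, "t1")))  # task started: t1
```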

### `UserMessage`

User input message.

```python theme={null}
@dataclass
class UserMessage:
    content: str | list[ContentBlock]
    uuid: str | None = None
    parent_tool_use_id: str | None = None
    tool_use_result: dict[str, Any] | None = None
    origin: MessageOrigin | None = None
```

| Field | Type | Description |
| :- | :- | :- |
| `content` | `str \| list[ContentBlock]` | Message content as text or content blocks |
| `uuid` | `str \| None` | Unique message identifier |
| `parent_tool_use_id` | `str \| None` | Tool use ID if this message is a tool result response |
| `tool_use_result` | `dict[str, Any] \| None` | Tool result data if applicable |
| `origin` | `MessageOrigin \| None` | Provenance of this message, populated on injected turns such as task notifications and peer messages. `None` when the CLI didn't attribute it. Requires Python Agent SDK 0.2.137 or later |

The SDK passes `tool_use_result` through from the CLI unmodified. For a tool on an external MCP server whose result contains `resource_link` blocks, the dict has a `resourceLinks` key holding a list of dicts with the keys of the TypeScript [`SDKMcpResourceLink`](/docs/en/agent-sdk/typescript#sdkmcpresourcelink) type. Claude receives each link as a line of text in the tool result. To render the files the server returned, read `resourceLinks` instead of parsing that text. The `resourceLinks` key requires Python Agent SDK 0.2.150 or later and Claude Code v2.1.257 or later; the CLI bundled with that SDK version satisfies the Claude Code requirement.

The CLI omits the key when the result has no links and on results from subagents. The CLI keeps at most 50 links per result and stops adding links once the list reaches 64 KiB of serialized JSON. A tool you define in-process with [`tool()`](#tool) never produces the key, because the SDK flattens its `resource_link` blocks to text before the CLI sees the result.
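
Because the key can be missing, read it defensively. A minimal sketch, where `resource_links` is a hypothetical helper, `SimpleNamespace` stands in for `UserMessage`, and the sample link is an empty dict (check `SDKMcpResourceLink` for the actual keys).

```python theme={null}
from types import SimpleNamespace
from typing import Any


def resource_links(message: Any) -> list[dict[str, Any]]:
    """Hypothetical helper: return the links, or [] when there are none."""
    result = message.tool_use_result
    if not isinstance(result, dict):  # None when there is no tool result
        return []
    return result.get("resourceLinks", [])


# Stand-in UserMessage; the sample link's keys are left out.
message = SimpleNamespace(
    tool_use_result={"resourceLinks": [{}]}
)
print(len(resource_links(message)))  # 1
```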

### `AssistantMessage`

Assistant response message with content blocks.

```python theme={null}
@dataclass
class AssistantMessage:
    content: list[ContentBlock]
    model: str
    parent_tool_use_id: str | None = None
    error: AssistantMessageError | None = None
    usage: dict[str, Any] | None = None
    message_id: str | None = None
    stop_reason: str | None = None
    session_id: str | None = None
    uuid: str | None = None
```

| Field | Type | Description |
| :- | :- | :- |
| `content` | `list[ContentBlock]` | List of content blocks in the response |
| `model` | `str` | Model that generated the response |
| `parent_tool_use_id` | `str \| None` | For a subagent Claude started, the ID of the tool call that first started it. `None` for main-session messages. See [Follow subagent messages](/docs/en/headless#follow-subagent-messages) |
| `error` | [`AssistantMessageError`](#assistantmessageerror) `\| None` | Error type if the response encountered an error |
| `usage` | `dict[str, Any] \| None` | Per-step token usage, with the same keys as [`ResultMessage.usage`](#resultmessage). Before you use the counts, see [Track per-step usage](/docs/en/agent-sdk/cost-tracking#track-per-step-usage) |
| `message_id` | `str \| None` | API message ID. Multiple messages from one turn share the same ID |
| `stop_reason` | `str \| None` | Usually `None`. Read the turn's stop reason from [`ResultMessage`](#resultmessage) |
| `session_id` | `str \| None` | ID of the session this message belongs to |
| `uuid` | `str \| None` | Unique message identifier within the session transcript |

### `AssistantMessageError`

Possible error types for assistant messages.

```python theme={null}
AssistantMessageError = Literal[
    "authentication_failed",
    "billing_error",
    "rate_limit",
    "invalid_request",
    "server_error",
    "unknown",
]
```

The underlying CLI process can emit error types this `Literal` doesn't list, such as `max_output_tokens`. The SDK passes the value through unmodified, so treat strings outside this list the way you treat `unknown`. The TypeScript [`SDKAssistantMessageError`](/docs/en/agent-sdk/typescript#sdkassistantmessage) type lists the full set of values the CLI can emit.

### `SystemMessage`

System message with metadata.

```python theme={null}
@dataclass
class SystemMessage:
    subtype: str
    data: dict[str, Any]
```

Subtypes that have no dataclass of their own arrive as `SystemMessage`. To follow the session between turns, set [`CLAUDE_CODE_EMIT_SESSION_STATE_EVENTS=1`](/docs/en/env-vars#variables) and read `message.data["state"]` on each message whose `subtype` is `session_state_changed`. [`SDKSessionStateChangedMessage`](/docs/en/agent-sdk/typescript#sdksessionstatechangedmessage) lists the states it can carry. Iterate with `receive_messages()` to read them: `receive_response()` stops at the `ResultMessage`, and a `session_state_changed` message can follow that result.
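
A minimal sketch of filtering the stream for state changes. `session_states` is a hypothetical helper, `fake_stream` stands in for `client.receive_messages()`, and the state string is a placeholder.

```python theme={null}
import asyncio
from collections.abc import AsyncIterator
from types import SimpleNamespace
from typing import Any


async def session_states(messages: AsyncIterator[Any]) -> AsyncIterator[str]:
    """Hypothetical helper: yield each state from session_state_changed messages."""
    async for message in messages:
        # Some message types have no subtype attribute.
        if getattr(message, "subtype", None) == "session_state_changed":
            yield message.data["state"]


async def fake_stream() -> AsyncIterator[Any]:
    # Stand-in for client.receive_messages(): a state change follows the result.
    yield SimpleNamespace(subtype="success")
    yield SimpleNamespace(subtype="session_state_changed", data={"state": "example"})


async def main() -> list[str]:
    return [state async for state in session_states(fake_stream())]


states = asyncio.run(main())
print(states)  # ['example']
```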

### `ResultMessage`

Final result message with cost and usage information.

```python theme={null}
@dataclass
class ResultMessage:
    subtype: str
    duration_ms: int
    duration_api_ms: int
    is_error: bool
    num_turns: int
    session_id: str
    stop_reason: str | None = None
    total_cost_usd: float | None = None
    usage: dict[str, Any] | None = None
    result: str | None = None
    structured_output: Any = None
    model_usage: dict[str, ModelUsage] | None = None
    permission_denials: list[Any] | None = None
    deferred_tool_use: DeferredToolUse | None = None
    errors: list[str] | None = None
    api_error_status: int | None = None
    uuid: str | None = None
    terminal_reason: str | None = None
    origin: MessageOrigin | None = None
```

The `subtype` field determines which other fields are populated. It is one of `"success"`, `"error_during_execution"`, `"error_max_turns"`, `"error_max_budget_usd"`, or `"error_max_structured_output_retries"`. The Python dataclass flattens all variants into one shape, so fields that don't apply to the returned subtype are `None`.

Several fields carry diagnostic detail about how the conversation ended:

* `is_error`: `True` when the conversation ended in an error state. Always `True` on the `error_*` subtypes. On `subtype="success"` it is `True` in three cases. Check `stop_reason` to tell them apart:
  * `"refusal"`: the model declined to respond. Read the refusal text in `result`, or in the preceding `AssistantMessage` when `result` is empty.
  * `"tool_deferred_unavailable"`: the [deferred tool](/docs/en/hooks#defer-a-tool-call-for-later) was no longer available when you resumed the session, for example because its MCP server wasn't connected. In the two cases below, a prompt you send after resuming counts the same as one passed with the resume:
    * No prompt: by default, the call is still pending. Make the tool available and resume again without a prompt, and the call runs first.
    * A prompt: by default, the prompt doesn't reach Claude and the call is still pending. To continue without the tool, [drop the call](/docs/en/hooks#resume-when-a-deferred-tool-is-unavailable).
  * Any other value: the turn ended on an error that Claude Code reported in place of a model response, such as an API error. Read `terminal_reason` for the cause, `result` for the message, and `api_error_status` for the HTTP status when the API returned one.
* `api_error_status`: the HTTP status code of the terminating API error. `None` when the turn ended without one. Populated only on `subtype="success"`.
* `result`: text of the final assistant message on `subtype="success"`, or `None` on the `error_*` subtypes. When `subtype="success"` and `is_error=True`, this holds the API error string if one is available but can be empty, so check `api_error_status` and the preceding `AssistantMessage` content for detail.
* `errors`: loop-level error strings such as the max-turns message. Populated only on the `error_*` subtypes.
* `terminal_reason`: why the query loop ended, such as `"completed"`, `"max_turns"`, `"api_error"`, `"aborted_streaming"`, or `"aborted_tools"`. A value of `"aborted_streaming"` or `"aborted_tools"` means the turn was aborted before completing. Common causes are [`interrupt()`](#claudesdkclient) and a permission callback returning [`PermissionResultDeny`](#permissionresultdeny) with `interrupt=True`. `None` on CLI versions that predate the field, on results from local commands such as `/voice` or `/usage`, which bypass the query loop, or on synthesized error results emitted when the session fails fatally. Mirrors the TypeScript SDK's [`SDKResultMessage.terminal_reason`](/docs/en/agent-sdk/typescript#sdkresultmessage), which lists the full set of values.
* `origin`: origin of the user message that triggered this turn. Requires Python Agent SDK 0.2.137 or later. Don't suppress a result based on `origin["kind"]` alone. In [streaming input mode](/docs/en/agent-sdk/streaming-vs-single-mode), check `origin` to see whether your own prompt started the turn:
  * **Your own prompt**: `origin` is `None` or `{"kind": "human"}`
  * **A background-task notification**: `origin["kind"]` is `"task-notification"`. That turn's result can also hold Claude's answer to a message you sent while the turn ran tools.
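
These checks can be sketched as one function that looks at `subtype`, then `is_error`, then `stop_reason`. `describe_result` is a hypothetical helper, the returned labels are assumptions, and `SimpleNamespace` stands in for `ResultMessage`.

```python theme={null}
from types import SimpleNamespace
from typing import Any


def describe_result(result: Any) -> str:
    """Hypothetical helper: summarize how a turn ended."""
    if result.subtype != "success":
        # error_* subtypes carry their detail in errors, not result.
        detail = "; ".join(result.errors or [])
        return f"{result.subtype}: {detail}"
    if not result.is_error:
        return result.result or ""
    if result.stop_reason == "refusal":
        # result can be empty; the preceding AssistantMessage then has the text.
        return f"refused: {result.result or 'see last assistant message'}"
    if result.stop_reason == "tool_deferred_unavailable":
        return "deferred tool unavailable"
    return f"failed: {result.terminal_reason} (HTTP {result.api_error_status})"


# Stand-in for a ResultMessage that ended on an API error (made-up status).
failed = SimpleNamespace(
    subtype="success",
    is_error=True,
    stop_reason=None,
    result="",
    errors=None,
    terminal_reason="api_error",
    api_error_status=500,
)
print(describe_result(failed))  # failed: api_error (HTTP 500)
```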

When several background tasks finish close together, Claude Code can answer their notifications in one turn rather than one turn each. You still receive one `ResultMessage` per notification, in order, each with an `origin` whose `kind` is `"task-notification"`. All but the last have `num_turns` set to `0` and an empty `result`, and the last one carries the turn that answers them all.
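
To skip those empty results without hiding a real answer, check `num_turns` and `result` along with `kind`. A minimal sketch, where `is_batched_placeholder` is a hypothetical helper and `SimpleNamespace` stands in for `ResultMessage`:

```python theme={null}
from types import SimpleNamespace
from typing import Any


def is_batched_placeholder(result: Any) -> bool:
    """Hypothetical helper: True for a notification result that carries no turn."""
    origin = result.origin or {}  # origin can be None for your own prompt
    return (
        origin.get("kind") == "task-notification"
        and result.num_turns == 0
        and not result.result
    )


# Stand-ins: two notifications answered by a single turn.
notification = {"kind": "task-notification"}
results = [
    SimpleNamespace(origin=notification, num_turns=0, result=""),
    SimpleNamespace(origin=notification, num_turns=1, result="Both tasks finished."),
]
shown = [r.result for r in results if not is_batched_placeholder(r)]
print(shown)  # ['Both tasks finished.']
```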

The `usage` dict covers the main agent loop only and excludes subagent and other nested or auxiliary model calls. In [streaming input mode](/docs/en/agent-sdk/streaming-vs-single-mode), the values are per-turn. Prefer `model_usage` for token and cost accounting. The `usage` dict contains the following keys when present:

| Key | Type | Description |
| :- | :- | :- |
| `input_tokens` | `int` | Input tokens consumed by the top-level agent loop. [Subagent tokens aren't included](/docs/en/agent-sdk/cost-tracking#get-the-total-cost-of-a-query); use `model_usage` for whole-tree accounting. |
| `output_tokens` | `int` | Output tokens generated by the top-level agent loop. Subagent tokens aren't included. |
| `cache_creation_input_tokens` | `int` | Tokens used to create new cache entries. |
| `cache_read_input_tokens` | `int` | Tokens read from existing cache entries. |

The `model_usage` dict maps model names to per-model usage. It covers every model call made through the query pipeline: the main loop, subagents, and internal calls such as compaction and Workflow agents. Some helper calls outside that pipeline, such as token-counting requests, are excluded from `model_usage`. Treat `model_usage` as an [estimate](/docs/en/agent-sdk/cost-tracking#estimates-not-billing). For authoritative billing, see [Manage costs for your organization](/docs/en/costs#manage-costs-for-your-organization).

In [streaming input mode](/docs/en/agent-sdk/streaming-vs-single-mode), `model_usage` and `total_cost_usd` are cumulative across turns, so read the latest result rather than summing across results. A call that resumes a session also counts the [totals restored from the session's earlier calls](/docs/en/agent-sdk/cost-tracking#accumulate-costs-across-multiple-calls). See [Track costs in streaming input mode](/docs/en/agent-sdk/cost-tracking#track-costs-in-streaming-input-mode) for resets and [Recover totals after a session crash](/docs/en/agent-sdk/cost-tracking#recover-totals-after-a-session-crash) for zeroed results.

Each value in `model_usage` is a `ModelUsage` TypedDict, imported via `from claude_agent_sdk.types import ModelUsage`. Its keys use camelCase because the SDK passes the value through unmodified from the underlying CLI process, matching the TypeScript [`ModelUsage`](/docs/en/agent-sdk/typescript#modelusage) type:

| Key | Type | Description |
| :- | :- | :- |
| `inputTokens` | `int` | Input tokens for this model. |
| `outputTokens` | `int` | Output tokens for this model. |
| `cacheReadInputTokens` | `int` | Cache read tokens for this model. |
| `cacheCreationInputTokens` | `int` | Cache creation tokens for this model. |
| `webSearchRequests` | `int` | Web search requests made by this model. |
| `thinkingTokens` | `int` | Thinking tokens generated by this model, already counted in `outputTokens`. Absent until a turn runs on a Claude Code version that records it, and not declared on the TypedDict, so read it with `.get()`. Requires Python Agent SDK 0.2.150 or later, whose bundled CLI records it. |
| `costUSD` | `float` | Estimated cost in USD for this model, computed client-side. See [Track cost and usage](/docs/en/agent-sdk/cost-tracking) for billing caveats. |
| `contextWindow` | `int` | Context window size for this model. |
| `maxOutputTokens` | `int` | Maximum output token limit for this model. |
| `canonicalModel` | `str` | Canonical model ID used for the pricing lookup. May differ from the raw model string the entry is keyed by, such as a provider-specific ID or alias. Not always present. |
| `provider` | `str` | API provider that served this model, such as `firstParty`, `bedrock`, `vertex`, `foundry`, `anthropicAws`, `mantle`, or `gateway`. Not always present. |
| `costBasis` | `str` | Price table that priced this model's latest request: `list` for list price, `managed` for a [`modelPricing`](/docs/en/settings-reference#modelpricing) table, or `unknown` when neither matched the model ID. Not always present, and not declared on the TypedDict, so read it with `.get()`. Requires Claude Code v2.1.246 or later. |

### `StreamEvent`

Stream event for partial message updates during streaming. Only received when `include_partial_messages=True` in `ClaudeAgentOptions`. Import via `from claude_agent_sdk.types import StreamEvent`.

```python theme={null}
@dataclass
class StreamEvent:
    uuid: str
    session_id: str
    event: dict[str, Any]  # The raw Claude API stream event
    parent_tool_use_id: str | None = None
```

| Field | Type | Description |
| :- | :- | :- |
| `uuid` | `str` | Unique identifier for this event |
| `session_id` | `str` | Session identifier |
| `event` | `dict[str, Any]` | The raw Claude API stream event data |
| `parent_tool_use_id` | `str \| None` | Always `None`. Stream events are emitted for the main session only. For subagent attribution, use complete messages such as [`AssistantMessage`](#assistantmessage) |
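
A common use is pulling incremental text out of `event`. A minimal sketch, assuming the Claude API streaming shape where text arrives in `content_block_delta` events with a `text_delta` payload; `text_delta` below is a hypothetical helper.

```python theme={null}
from typing import Any


def text_delta(event: dict[str, Any]) -> str:
    """Hypothetical helper: return streamed text, or "" for other events."""
    # Assumes the Claude API content_block_delta / text_delta event shape.
    if event.get("type") != "content_block_delta":
        return ""
    delta = event.get("delta", {})
    return delta.get("text", "") if delta.get("type") == "text_delta" else ""


# Trimmed sample values of StreamEvent.event.
events = [
    {"type": "message_start"},
    {"type": "content_block_delta", "delta": {"type": "text_delta", "text": "Hel"}},
    {"type": "content_block_delta", "delta": {"type": "text_delta", "text": "lo"}},
]
print("".join(text_delta(e) for e in events))  # Hello
```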

### `RateLimitEvent`

Emitted when rate limit status changes (for example, from `"allowed"` to `"allowed_warning"`). Use this to warn users before they hit a hard limit, or to back off when status is `"rejected"`.

```python theme={null}
@dataclass
class RateLimitEvent:
    rate_limit_info: RateLimitInfo
    uuid: str
    session_id: str
```

| Field | Type | Description |
| :- | :- | :- |
| `rate_limit_info` | [`RateLimitInfo`](#ratelimitinfo) | Current rate limit state |
| `uuid` | `str` | Unique event identifier |
| `session_id` | `str` | Session identifier |

### `RateLimitInfo`

Rate limit state carried by [`RateLimitEvent`](#ratelimitevent).

```python theme={null}
RateLimitStatus = Literal["allowed", "allowed_warning", "rejected"]
RateLimitType = Literal[
    "five_hour", "seven_day", "seven_day_opus", "seven_day_sonnet", "overage"
]


@dataclass
class RateLimitInfo:
    status: RateLimitStatus
    resets_at: int | None = None
    rate_limit_type: RateLimitType | None = None
    utilization: float | None = None
    overage_status: RateLimitStatus | None = None
    overage_resets_at: int | None = None
    overage_disabled_reason: str | None = None
    raw: dict[str, Any] = field(default_factory=dict)
```

| Field | Type | Description |
| :- | :- | :- |
| `status` | `RateLimitStatus` | Current status, one of `"allowed"`, `"allowed_warning"`, or `"rejected"`. `"allowed_warning"` means approaching the limit; `"rejected"` means the limit was hit |
| `resets_at` | `int \| None` | Unix timestamp when the rate limit window resets |
| `rate_limit_type` | `RateLimitType \| None` | Which rate limit window applies |
| `utilization` | `float \| None` | Fraction of the rate limit consumed (0.0 to 1.0) |
| `overage_status` | `RateLimitStatus \| None` | Status of pay-as-you-go overage usage, if applicable |
| `overage_resets_at` | `int \| None` | Unix timestamp when the overage window resets |
| `overage_disabled_reason` | `str \| None` | Why overage is unavailable, if status is `"rejected"` |
| `raw` | `dict[str, Any]` | Full raw dict from the CLI, including fields not modeled above |

### `ConversationResetMessage`

Emitted when the conversation is replaced without ending the connection, such as after `/clear`. See [Track costs in streaming input mode](/docs/en/agent-sdk/cost-tracking#track-costs-in-streaming-input-mode) for how a reset affects the running totals on later `ResultMessage` objects. Requires Python Agent SDK 0.2.137 or later.

```python theme={null}
@dataclass
class ConversationResetMessage:
    new_conversation_id: str
    uuid: str
    session_id: str
```

| Field | Type | Description |
| :- | :- | :- |
| `new_conversation_id` | `str` | Opaque identifier for the fresh conversation, separate from the new `session_id` |
| `uuid` | `str` | Unique message identifier |
| `session_id` | `str` | ID of the session that was reset. Read the new `session_id` from the `ResultMessage` of the `/clear` turn |

### `TaskStartedMessage`

Emitted when a background task starts. A background task is anything tracked outside the main turn, such as a backgrounded Bash command, a [Monitor](#monitor) watch, a subagent spawned via the Agent tool, or a remote agent. This naming is unrelated to the `Task`-to-`Agent` tool rename.

```python theme={null}
@dataclass
class TaskStartedMessage(SystemMessage):
    task_id: str
    description: str
    uuid: str
    session_id: str
    tool_use_id: str | None = None
    task_type: str | None = None
```

| Field | Type | Description |
| :- | :- | :- |
| `task_id` | `str` | Unique identifier for the task |
| `description` | `str` | Description of the task |
| `uuid` | `str` | Unique message identifier |
| `session_id` | `str` | Session identifier |
| `tool_use_id` | `str \| None` | Associated tool use ID |
| `task_type` | `str \| None` | Which kind of background task, such as `"local_bash"` for background Bash and Monitor watches, `"local_agent"` for subagents, `"mcp_task"` for [background MCP tool calls](/docs/en/mcp#automatic-backgrounding-of-long-tool-calls), or `"remote_agent"` |

### `TaskUsage`

Token count, tool call count, and elapsed time for a background task.

```python theme={null}
class TaskUsage(TypedDict):
    total_tokens: int
    tool_uses: int
    duration_ms: int
```

### `TaskProgressMessage`

Emitted periodically with progress updates for a running background task.

```python theme={null}
@dataclass
class TaskProgressMessage(SystemMessage):
    task_id: str
    description: str
    usage: TaskUsage
    uuid: str
    session_id: str
    tool_use_id: str | None = None
    last_tool_name: str | None = None
```

| Field | Type | Description |
| :- | :- | :- |
| `task_id` | `str` | Unique identifier for the task |
| `description` | `str` | Current status description |
| `usage` | `TaskUsage` | Tool calls, elapsed time, and tokens. For a subagent, the `total_tokens` value covers its latest API request |
| `uuid` | `str` | Unique message identifier |
| `session_id` | `str` | Session identifier |
| `tool_use_id` | `str \| None` | Associated tool use ID |
| `last_tool_name` | `str \| None` | Name of the last tool the task used |

### `TaskNotificationMessage`

Emitted when a background task completes, fails, or is stopped. Background tasks include `run_in_background` Bash commands, Monitor watches, and background subagents.

```python theme={null}
@dataclass
class TaskNotificationMessage(SystemMessage):
    task_id: str
    status: TaskNotificationStatus  # "completed" | "failed" | "stopped"
    output_file: str
    summary: str
    uuid: str
    session_id: str
    tool_use_id: str | None = None
    usage: TaskUsage | None = None
```

| Field | Type | Description |
| :- | :- | :- |
| `task_id` | `str` | Unique identifier for the task |
| `status` | `TaskNotificationStatus` | One of `"completed"`, `"failed"`, or `"stopped"` |
| `output_file` | `str` | Path to the task output file |
| `summary` | `str` | Summary of the task result |
| `uuid` | `str` | Unique message identifier |
| `session_id` | `str` | Session identifier |
| `tool_use_id` | `str \| None` | Associated tool use ID |
| `usage` | `TaskUsage \| None` | Tool calls, elapsed time, and tokens. For a subagent, the `total_tokens` value covers its final API request |

To show how long a shell command ran, read the milliseconds from the notification's `data` dict: `message.data.get("duration_ms")`. The CLI omits the key for a command it couldn't time, such as one that failed to start. Requires Claude Code v2.1.334 or later.

When the CLI [moves a long MCP tool call to the background](/docs/en/mcp#automatic-backgrounding-of-long-tool-calls), the tool result for that call holds only a placeholder and the call's real result arrives in this message. On a `"completed"` notification for such a call, the CLI adds a `resource_links` key listing the files the tool returned by reference, with the same entries and limits as the `resourceLinks` key on [`UserMessage.tool_use_result`](#usermessage). The `resource_links` key requires Python Agent SDK 0.2.150 or later and Claude Code v2.1.257 or later; the CLI bundled with that SDK version satisfies the Claude Code requirement.

The dataclass has no field for `resource_links`. Read it from the `data` dict the message inherits from [`SystemMessage`](#systemmessage): `message.data.get("resource_links")`. Match the notification to the call with `tool_use_id`. The CLI omits the key when the result had no links and on notifications for tasks that aren't MCP tool calls.
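
Both `duration_ms` and `resource_links` can be absent from `data`, so a handler should treat each as optional. A minimal sketch using a reduced local stand-in for the message class; `summarize_notification` is a hypothetical helper, and it only counts the links rather than assuming their shape.

```python theme={null}
from dataclasses import dataclass, field
from typing import Any


@dataclass
class TaskNotificationMessage:  # Local stand-in, reduced to three fields
    status: str
    summary: str
    data: dict[str, Any] = field(default_factory=dict)


def summarize_notification(message: TaskNotificationMessage) -> str:
    """Hypothetical helper: combine typed fields with optional data keys."""
    parts = [f"{message.status}: {message.summary}"]
    duration_ms = message.data.get("duration_ms")
    if duration_ms is not None:  # Omitted for commands the CLI couldn't time
        parts.append(f"ran {duration_ms / 1000:.1f}s")
    links = message.data.get("resource_links") or []  # Omitted when there are none
    if links:
        parts.append(f"{len(links)} linked file(s)")
    return "; ".join(parts)


shell = TaskNotificationMessage("completed", "build finished", {"duration_ms": 4200})
print(summarize_notification(shell))  # completed: build finished; ran 4.2s
```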

## Content Block Types

### `ContentBlock`

Union type of all content blocks.

```python theme={null}
ContentBlock = (
    TextBlock
    | ThinkingBlock
    | ToolUseBlock
    | ToolResultBlock
    | ServerToolUseBlock
    | ServerToolResultBlock
)
```

### `TextBlock`

Text content block.

```python theme={null}
@dataclass
class TextBlock:
    text: str
```

### `ThinkingBlock`

Thinking content block, produced by models that support thinking.

```python theme={null}
@dataclass
class ThinkingBlock:
    thinking: str
    signature: str
```

### `ToolUseBlock`

Tool use request block.

```python theme={null}
@dataclass
class ToolUseBlock:
    id: str
    name: str
    input: dict[str, Any]
```

### `ToolResultBlock`

Tool execution result block.

```python theme={null}
@dataclass
class ToolResultBlock:
    tool_use_id: str
    content: str | list[dict[str, Any]] | None = None
    is_error: bool | None = None
```

## Error Types

The types below are the exceptions your code can catch. To look up the cause and fix for a specific error message, see [Troubleshooting](/docs/en/agent-sdk/troubleshooting).

### `ClaudeSDKError`

Base exception class for all SDK errors.

```python theme={null}
class ClaudeSDKError(Exception):
    """Base error for Claude SDK."""
```

When a single-shot `query()` ends with an error result, for example a turn-limit error, the SDK raises a [`ResultError`](#resulterror).

### `CLINotFoundError`

Raised when the Claude Code CLI is not installed or can't be found.

```python theme={null}
class CLINotFoundError(CLIConnectionError):
    def __init__(
        self, message: str = "Claude Code not found", cli_path: str | None = None
    ):
        """
        Args:
            message: Error message (default: "Claude Code not found")
            cli_path: Optional path to the CLI that was not found
        """
```

### `CLIConnectionError`

Raised when the connection to Claude Code fails.

```python theme={null}
class CLIConnectionError(ClaudeSDKError):
    """Failed to connect to Claude Code."""
```

### `ProcessError`

Raised when the Claude Code process fails.

```python theme={null}
class ProcessError(ClaudeSDKError):
    def __init__(
        self, message: str, exit_code: int | None = None, stderr: str | None = None
    ):
        self.exit_code = exit_code
        self.stderr = stderr
```

### `ResultError`

Raised when the Claude Code process exits because the run ended with an error [result message](#resultmessage), such as a turn-limit error or an API error. `ResultError` subclasses `ProcessError`, so an existing `except ProcessError` handler also catches it. Its attributes carry the fields of that result message, so you can branch on why the run failed without parsing the message text. Requires Python Agent SDK 0.2.140 or later.

```python theme={null}
class ResultError(ProcessError):
    subtype: str | None  # "error_max_turns", "error_during_execution", ...; "success" when the run ended on a failed request
    errors: list[str]  # an empty list when the result message reported none
    result: str | None
    api_error_status: int | None
    terminal_reason: str | None  # "max_turns", "api_error", ...; check after data["stop_reason"], before subtype
    session_id: str | None
    data: dict[str, Any]  # the raw result message payload
```

To tell failures apart, check `data["stop_reason"]` first, then `terminal_reason`, then `subtype`:

* **Declined response**: `stop_reason` is `"refusal"`, usually with `subtype` `"success"`. Its `terminal_reason` doesn't single it out and can read `"completed"` or `"api_error"`.
* **Failed final request**: `subtype` is `"success"` and the cause is in `terminal_reason`, such as `"api_error"` for an API error.
* **A limit you set**: when the run hits a limit such as `max_turns` or `max_budget_usd`, you get an `error_*` subtype.

### `CLIJSONDecodeError`

Raised when JSON parsing fails, or when one message from the CLI is longer than `max_buffer_size`. To raise the limit and pick up the stopped work, see [Large tool calls and results](/docs/en/agent-sdk/troubleshooting#large-tool-calls-and-results).

```python theme={null}
class CLIJSONDecodeError(ClaudeSDKError):
    def __init__(self, line: str, original_error: Exception):
        """
        Args:
            line: The line that failed to parse
            original_error: The original JSON decode exception
        """
        self.line = line
        self.original_error = original_error
```
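
Python runs the first `except` clause that matches, so subclasses need to come before their bases. The sketch below rebuilds the hierarchy on this page as empty local stand-ins to show one workable ordering; `run_guarded` and its return labels are hypothetical.

```python theme={null}
import asyncio
from collections.abc import Awaitable, Callable


# Local stand-ins that mirror only the inheritance of the SDK exceptions
class ClaudeSDKError(Exception): ...
class CLIConnectionError(ClaudeSDKError): ...
class CLINotFoundError(CLIConnectionError): ...
class ProcessError(ClaudeSDKError): ...
class ResultError(ProcessError): ...
class CLIJSONDecodeError(ClaudeSDKError): ...


async def run_guarded(run: Callable[[], Awaitable[None]]) -> str:
    """Hypothetical helper: await run() and label the outcome."""
    try:
        await run()
    except CLINotFoundError:  # Before its base, CLIConnectionError
        return "cli not found"
    except CLIConnectionError:
        return "connection failed"
    except ResultError:  # Before its base, ProcessError
        return "error result"
    except ProcessError:
        return "process failed"
    except CLIJSONDecodeError:
        return "unparseable output"
    except ClaudeSDKError:  # Catch-all for any other SDK error
        return "sdk error"
    return "ok"


async def hits_turn_limit() -> None:
    raise ResultError("simulated turn-limit error")


print(asyncio.run(run_guarded(hits_turn_limit)))  # error result
```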

## Hook Types

For hook examples and common patterns, see the [Hooks guide](/docs/en/agent-sdk/hooks).

### `HookEvent`

Hook event types the Python SDK supports. For the additional events the TypeScript SDK supports, see the [hook availability table](/docs/en/agent-sdk/hooks#available-hooks).

```python theme={null}
HookEvent = Literal[
    "PreToolUse",  # Called before tool execution
    "PostToolUse",  # Called after a tool call succeeds
    "PostToolUseFailure",  # Called when a tool execution fails
    "UserPromptSubmit",  # Called when a prompt is submitted
    "Stop",  # Called when stopping execution
    "SubagentStop",  # Called when a subagent stops
    "PreCompact",  # Called before message compaction
    "Notification",  # Called for notification events
    "SubagentStart",  # Called when a subagent starts
    "PermissionRequest",  # Called when a permission decision is needed
]
```

### `HookCallback`

Type definition for hook callback functions.

```python theme={null}
HookCallback = Callable[[HookInput, str | None, HookContext], Awaitable[HookJSONOutput]]
```

Parameters:

* `input`: Typed hook input, a union discriminated on `hook_event_name` (see [`HookInput`](#hookinput))
* `tool_use_id`: Optional tool use identifier (for tool-related hooks)
* `context`: Context passed to the callback (see [`HookContext`](#hookcontext))

Returns a [`HookJSONOutput`](#hookjsonoutput).

### `HookContext`

Context information passed to hook callbacks.

```python theme={null}
class HookContext(TypedDict):
    signal: Any | None  # Future: abort signal support
```

### `HookMatcher`

Configuration for matching hooks to specific events or tools.

```python theme={null}
@dataclass
class HookMatcher:
    matcher: str | None = (
        None  # Tool name or pattern to match (e.g., "Bash", "Write|Edit")
    )
    hooks: list[HookCallback] = field(
        default_factory=list
    )  # List of callbacks to execute
    timeout: float | None = (
        None  # Timeout in seconds. When omitted, the per-event default applies:
        # 600 for most events, 30 for UserPromptSubmit
    )
    on_failure: Literal["continue", "block"] | None = (
        None  # "block" blocks the action when a callback fails
    )
```

For what `on_failure` covers, see [Block the action when a callback fails](/docs/en/agent-sdk/hooks#block-the-action-when-a-callback-fails).

### `HookInput`

Union type of all hook input types. The actual type depends on the `hook_event_name` field.

```python theme={null}
HookInput = (
    PreToolUseHookInput
    | PostToolUseHookInput
    | PostToolUseFailureHookInput
    | UserPromptSubmitHookInput
    | StopHookInput
    | SubagentStopHookInput
    | PreCompactHookInput
    | NotificationHookInput
    | SubagentStartHookInput
    | PermissionRequestHookInput
)
```

### `BaseHookInput`

Base fields present in all hook input types.

```python theme={null}
class BaseHookInput(TypedDict):
    session_id: str
    transcript_path: str
    cwd: str
    permission_mode: NotRequired[str]
    prompt_id: NotRequired[str]
    effort: NotRequired[HookEffort]
```

| Field | Type | Description |
| :- | :- | :- |
| `session_id` | `str` | Current session identifier |
| `transcript_path` | `str` | Path to the session transcript file |
| `cwd` | `str` | Current working directory |
| `permission_mode` | `str` (optional) | Current permission mode |
| `prompt_id` | `str` (optional) | UUID of the user prompt being processed |
| `effort` | `HookEffort` (optional) | [Effort level](/docs/en/hooks#common-input-fields) when the hook runs, such as `{"level": "high"}` |

### `PreToolUseHookInput`

Input data for `PreToolUse` hook events.

```python theme={null}
class PreToolUseHookInput(BaseHookInput):
    hook_event_name: Literal["PreToolUse"]
    tool_name: str
    tool_input: dict[str, Any]
    tool_use_id: str
    agent_id: NotRequired[str]
    agent_type: NotRequired[str]
```

| Field | Type | Description |
| :- | :- | :- |
| `hook_event_name` | `Literal["PreToolUse"]` | Always "PreToolUse" |
| `tool_name` | `str` | Name of the tool about to be executed |
| `tool_input` | `dict[str, Any]` | Input parameters for the tool |
| `tool_use_id` | `str` | Unique identifier for this tool use |
| `agent_id` | `str` (optional) | Subagent identifier, present when the hook fires inside a subagent |
| `agent_type` | `str` (optional) | Subagent type, present when the hook fires inside a subagent |

### `PostToolUseHookInput`

Input data for `PostToolUse` hook events.

```python theme={null}
class PostToolUseHookInput(BaseHookInput):
    hook_event_name: Literal["PostToolUse"]
    tool_name: str
    tool_input: dict[str, Any]
    tool_response: Any
    tool_use_id: str
    duration_ms: NotRequired[int]
    agent_id: NotRequired[str]
    agent_type: NotRequired[str]
```

| Field | Type | Description |
| :- | :- | :- |
| `hook_event_name` | `Literal["PostToolUse"]` | Always "PostToolUse" |
| `tool_name` | `str` | Name of the tool that was executed |
| `tool_input` | `dict[str, Any]` | Input parameters that were used |
| `tool_response` | `Any` | Response from the tool execution |
| `tool_use_id` | `str` | Unique identifier for this tool use |
| `duration_ms` | `int` (optional) | Tool execution time in milliseconds |
| `agent_id` | `str` (optional) | Subagent identifier, present when the hook fires inside a subagent |
| `agent_type` | `str` (optional) | Subagent type, present when the hook fires inside a subagent |

### `PostToolUseFailureHookInput`

Input data for `PostToolUseFailure` hook events, which fire when a tool execution fails.

```python theme={null}
class PostToolUseFailureHookInput(BaseHookInput):
    hook_event_name: Literal["PostToolUseFailure"]
    tool_name: str
    tool_input: dict[str, Any]
    tool_use_id: str
    error: str
    is_interrupt: NotRequired[bool]
    duration_ms: NotRequired[int]
    agent_id: NotRequired[str]
    agent_type: NotRequired[str]
```

| Field | Type | Description |
| :- | :- | :- |
| `hook_event_name` | `Literal["PostToolUseFailure"]` | Always "PostToolUseFailure" |
| `tool_name` | `str` | Name of the tool that failed |
| `tool_input` | `dict[str, Any]` | Input parameters that were used |
| `tool_use_id` | `str` | Unique identifier for this tool use |
| `error` | `str` | Error message from the failed execution |
| `is_interrupt` | `bool` (optional) | `True` when the failure reached Claude Code as an abort rather than as an error the tool reported. Cancelling a running tool with `interrupt()` does not fire this hook; the tool result carries the interruption message instead |
| `duration_ms` | `int` (optional) | Tool execution time in milliseconds |
| `agent_id` | `str` (optional) | Subagent identifier, present when the hook fires inside a subagent |
| `agent_type` | `str` (optional) | Subagent type, present when the hook fires inside a subagent |

### `UserPromptSubmitHookInput`

Input data for `UserPromptSubmit` hook events.

```python theme={null}
class UserPromptSubmitHookInput(BaseHookInput):
    hook_event_name: Literal["UserPromptSubmit"]
    prompt: str
```

| Field | Type | Description |
| :- | :- | :- |
| `hook_event_name` | `Literal["UserPromptSubmit"]` | Always "UserPromptSubmit" |
| `prompt` | `str` | The submitted prompt |

### `StopHookInput`

Input data for `Stop` hook events.

```python theme={null}
class StopHookInput(BaseHookInput):
    hook_event_name: Literal["Stop"]
    stop_hook_active: bool
    last_assistant_message: NotRequired[str]
    background_tasks: NotRequired[list[BackgroundTaskSummary]]
    session_crons: NotRequired[list[SessionCronSummary]]
```

| Field | Type | Description |
| :- | :- | :- |
| `hook_event_name` | `Literal["Stop"]` | Always "Stop" |
| `stop_hook_active` | `bool` | `True` when Claude is already continuing because of a stop hook |
| `last_assistant_message` | `str` (optional) | Text of Claude's last message |
| `background_tasks` | `list[BackgroundTaskSummary]` (optional) | [In-flight background work](/docs/en/hooks#stop-input) in this session |
| `session_crons` | `list[SessionCronSummary]` (optional) | [Session-scoped scheduled tasks](/docs/en/hooks#stop-input) |

### `SubagentStopHookInput`

Input data for `SubagentStop` hook events.

```python theme={null}
class SubagentStopHookInput(BaseHookInput):
    hook_event_name: Literal["SubagentStop"]
    stop_hook_active: bool
    agent_id: str
    agent_transcript_path: str
    agent_type: str
    last_assistant_message: NotRequired[str]
    background_tasks: NotRequired[list[BackgroundTaskSummary]]
    session_crons: NotRequired[list[SessionCronSummary]]
```

| Field | Type | Description |
| :- | :- | :- |
| `hook_event_name` | `Literal["SubagentStop"]` | Always "SubagentStop" |
| `stop_hook_active` | `bool` | `True` when the subagent is already continuing because of a stop hook |
| `agent_id` | `str` | Unique identifier for the subagent |
| `agent_transcript_path` | `str` | Path to the subagent's transcript file |
| `agent_type` | `str` | Type of the subagent |
| `last_assistant_message` | `str` (optional) | Text of the subagent's last message |
| `background_tasks` | `list[BackgroundTaskSummary]` (optional) | [In-flight background work](/docs/en/hooks#stop-input) in the parent session |
| `session_crons` | `list[SessionCronSummary]` (optional) | [Session-scoped scheduled tasks](/docs/en/hooks#stop-input) in the parent session |

### `PreCompactHookInput`

Input data for `PreCompact` hook events.

```python theme={null}
class PreCompactHookInput(BaseHookInput):
    hook_event_name: Literal["PreCompact"]
    trigger: Literal["manual", "auto"]
    custom_instructions: str | None
```

| Field | Type | Description |
| :- | :- | :- |
| `hook_event_name` | `Literal["PreCompact"]` | Always "PreCompact" |
| `trigger` | `Literal["manual", "auto"]` | What triggered the compaction |
| `custom_instructions` | `str \| None` | Custom instructions for compaction |

### `NotificationHookInput`

Input data for `Notification` hook events.

```python theme={null}
class NotificationHookInput(BaseHookInput):
    hook_event_name: Literal["Notification"]
    message: str
    title: NotRequired[str]
    notification_type: str
```

| Field | Type | Description |
| :- | :- | :- |
| `hook_event_name` | `Literal["Notification"]` | Always "Notification" |
| `message` | `str` | Notification message content |
| `title` | `str` (optional) | Notification title |
| `notification_type` | `str` | Type of notification |

### `SubagentStartHookInput`

Input data for `SubagentStart` hook events.

```python theme={null}
class SubagentStartHookInput(BaseHookInput):
    hook_event_name: Literal["SubagentStart"]
    agent_id: str
    agent_type: str
```

| Field | Type | Description |
| :- | :- | :- |
| `hook_event_name` | `Literal["SubagentStart"]` | Always "SubagentStart" |
| `agent_id` | `str` | Unique identifier for the subagent |
| `agent_type` | `str` | Type of the subagent |

### `PermissionRequestHookInput`

Input data for `PermissionRequest` hook events, which let a hook make permission decisions programmatically.

```python theme={null}
class PermissionRequestHookInput(BaseHookInput):
    hook_event_name: Literal["PermissionRequest"]
    tool_name: str
    tool_input: dict[str, Any]
    permission_suggestions: NotRequired[list[Any]]
    agent_id: NotRequired[str]
    agent_type: NotRequired[str]
```

| Field | Type | Description |
| :- | :- | :- |
| `hook_event_name` | `Literal["PermissionRequest"]` | Always "PermissionRequest" |
| `tool_name` | `str` | Name of the tool requesting permission |
| `tool_input` | `dict[str, Any]` | Input parameters for the tool |
| `permission_suggestions` | `list[Any]` (optional) | Suggested permission updates from the CLI |
| `agent_id` | `str` (optional) | Subagent identifier, present when the hook fires inside a subagent |
| `agent_type` | `str` (optional) | Subagent type, present when the hook fires inside a subagent |

### `HookJSONOutput`

Union type for hook callback return values.

```python theme={null}
HookJSONOutput = AsyncHookJSONOutput | SyncHookJSONOutput
```

#### `SyncHookJSONOutput`

Synchronous hook output with control and decision fields.

```python theme={null}
class SyncHookJSONOutput(TypedDict):
    # Control fields
    continue_: NotRequired[bool]  # Whether to proceed (default: True)
    suppressOutput: NotRequired[bool]  # Has no effect
    stopReason: NotRequired[str]  # Message when continue_ is False

    # Decision fields
    decision: NotRequired[Literal["block"]]
    systemMessage: NotRequired[str]  # Warning message for user
    reason: NotRequired[str]  # Reason for the block

    # Hook-specific output
    hookSpecificOutput: NotRequired[HookSpecificOutput]
```

> [!NOTE]
>
> Use `continue_` (with a trailing underscore) in Python code, because `continue` is a reserved keyword. The SDK converts it to `continue` when sending it to the CLI.

#### `HookSpecificOutput`

A discriminated union of event-specific `TypedDict` output types. The `hookEventName` field determines which fields are valid. For full details on available fields per hook event, see [Control execution with hooks](/docs/en/agent-sdk/hooks#outputs).

```python theme={null}
class PreToolUseHookSpecificOutput(TypedDict):
    hookEventName: Literal["PreToolUse"]
    permissionDecision: NotRequired[Literal["allow", "deny", "ask", "defer"]]
    permissionDecisionReason: NotRequired[str]
    updatedInput: NotRequired[dict[str, Any]]
    additionalContext: NotRequired[str]


class PostToolUseHookSpecificOutput(TypedDict):
    hookEventName: Literal["PostToolUse"]
    additionalContext: NotRequired[str]
    updatedToolOutput: NotRequired[Any]
    updatedMCPToolOutput: NotRequired[Any]  # MCP tools only. Prefer updatedToolOutput, which works for all tools


class PostToolUseFailureHookSpecificOutput(TypedDict):
    hookEventName: Literal["PostToolUseFailure"]
    additionalContext: NotRequired[str]


class UserPromptSubmitHookSpecificOutput(TypedDict):
    hookEventName: Literal["UserPromptSubmit"]
    additionalContext: NotRequired[str]
    sessionTitle: NotRequired[str]
    suppressOriginalPrompt: NotRequired[bool]


class NotificationHookSpecificOutput(TypedDict):
    hookEventName: Literal["Notification"]
    additionalContext: NotRequired[str]


class SubagentStartHookSpecificOutput(TypedDict):
    hookEventName: Literal["SubagentStart"]
    additionalContext: NotRequired[str]


class PermissionRequestHookSpecificOutput(TypedDict):
    hookEventName: Literal["PermissionRequest"]
    decision: dict[str, Any]


class StopHookSpecificOutput(TypedDict):
    hookEventName: Literal["Stop"]
    additionalContext: NotRequired[str]


class SubagentStopHookSpecificOutput(TypedDict):
    hookEventName: Literal["SubagentStop"]
    additionalContext: NotRequired[str]


HookSpecificOutput = (
    PreToolUseHookSpecificOutput
    | PostToolUseHookSpecificOutput
    | PostToolUseFailureHookSpecificOutput
    | UserPromptSubmitHookSpecificOutput
    | NotificationHookSpecificOutput
    | SubagentStartHookSpecificOutput
    | PermissionRequestHookSpecificOutput
    | StopHookSpecificOutput
    | SubagentStopHookSpecificOutput
    # Types for other events omitted
)
```

#### `AsyncHookJSONOutput`

Async hook output that defers hook execution.

```python theme={null}
class AsyncHookJSONOutput(TypedDict):
    async_: Literal[True]  # Set to True to defer execution
    asyncTimeout: NotRequired[int]  # Timeout in milliseconds
```

> [!NOTE]
>
> Use `async_` (with a trailing underscore) in Python code, because `async` is a reserved keyword. The SDK converts it to `async` when sending it to the CLI.

### Hook Usage Example

This example registers two hook callbacks: one that blocks Bash commands containing `rm -rf /`, and another that logs tool calls. With its [`Bash` matcher](/docs/en/agent-sdk/hooks#matchers), the blocking hook runs on Bash tool calls. The logging hook has no matcher, so it matches every tool, and it is registered for both `PreToolUse` and `PostToolUse`.

```python theme={null}
import asyncio
from claude_agent_sdk import query, ClaudeAgentOptions, HookMatcher, HookContext
from typing import Any


async def validate_bash_command(
    input_data: dict[str, Any], tool_use_id: str | None, context: HookContext
) -> dict[str, Any]:
    """Block Bash commands containing rm -rf /."""
    if input_data["tool_name"] == "Bash":
        command = input_data["tool_input"].get("command", "")
        if "rm -rf /" in command:
            return {
                "hookSpecificOutput": {
                    "hookEventName": "PreToolUse",
                    "permissionDecision": "deny",
                    "permissionDecisionReason": "Dangerous command blocked",
                }
            }
    return {}


async def log_tool_use(
    input_data: dict[str, Any], tool_use_id: str | None, context: HookContext
) -> dict[str, Any]:
    """Log tool calls."""
    print(f"Tool used: {input_data.get('tool_name')}")
    return {}


options = ClaudeAgentOptions(
    hooks={
        "PreToolUse": [
            HookMatcher(
                matcher="Bash", hooks=[validate_bash_command], timeout=120
            ),  # 2 min for validation
            HookMatcher(
                hooks=[log_tool_use]
            ),  # Applies to all tools (per-event default timeout)
        ],
        "PostToolUse": [HookMatcher(hooks=[log_tool_use])],
    }
)


async def main():
    async for message in query(prompt="Analyze this codebase", options=options):
        print(message)


asyncio.run(main())
```

## Tool Input/Output Types

Input and output schemas for the built-in Claude Code tools. The Python SDK doesn't export these as types; they describe the structure of tool inputs and outputs in messages.

Each output shown is the value you read from [`UserMessage.tool_use_result`](#usermessage) for that tool. Key names appear exactly as Claude Code emits them. A key annotated `| None` with a "present when" or "optional" comment is omitted when it doesn't apply.

### Agent

**Tool name:** `Agent`. The previous name `Task` is still accepted as an alias when this tool is available to the session.

The `tools` list in the init [`SystemMessage`](#systemmessage) reports this tool as `Task` for backward compatibility.

**Input:**

```python theme={null}
{
    "description": str,  # A short (3-5 word) description of the task
    "prompt": str,  # The task for the agent to perform
    "subagent_type": str | None,  # The type of specialized agent to use
    "model": "sonnet" | "opus" | "haiku" | "fable" | None,  # Model override for this agent
    "effort": "low" | "medium" | "high" | "xhigh" | "max" | None,  # Reasoning effort for this agent
    "run_in_background": bool | None,  # Default when omitted: your main agent's call runs the new agent in the background, and a subagent's call waits for it
    "name": str | None,  # Name for the spawned agent
    "team_name": str | None,  # Deprecated; ignored
    "mode": "acceptEdits" | "auto" | "bypassPermissions" | "default" | "dontAsk" | "plan" | None,  # Deprecated; ignored. The subagent inheritance rules decide a subagent's permission mode
    "isolation": "worktree" | "remote" | None,  # Isolation mode for the agent's changes
}
```

Launches a new agent to handle complex, multi-step tasks autonomously.

When Claude omits `run_in_background` from an `Agent` call, the default depends on the caller:

* **From your main agent**: the new agent runs in the background, and the result has `status: "async_launched"`. To make your main agent wait for the new agent instead, see [Choose whether Claude waits for subagents](/docs/en/agent-sdk/subagents#choose-whether-claude-waits-for-subagents).
* **From one of your subagents**: the calling subagent [waits for the new agent](/docs/en/sub-agents#let-subagents-spawn-their-own-subagents). The new agent runs in the background instead when its definition sets [`background`](#agentdefinition) to `True`.

Before Python SDK v0.2.169, the first release to bundle Claude Code v2.1.302 or later, agents that your subagents started also ran in the background by default.

**Output (status: `"completed"`):**

```python theme={null}
{
    "status": "completed",
    "agentId": str,  # ID of the agent that ran
    "agentType": str | None,  # The subagent type that handled the task
    "content": [  # Result content blocks
        {
            "type": "text",
            "text": str,
            "citations": list | None,
        }
    ],
    "resolvedModel": str | None,  # Model the subagent started on
    "modelsUsed": list[str] | None,  # Models used in order, with consecutive repeats collapsed
    "totalToolUseCount": int,  # Number of tool calls the agent made, excluding SubagentHandback calls
    "totalDurationMs": int,  # Execution duration in milliseconds
    "totalTokens": int,  # Token count from the final API request, not the whole run
    "usage": {  # Token usage statistics
        "input_tokens": int,
        "output_tokens": int,
        "cache_creation_input_tokens": int | None,
        "cache_read_input_tokens": int | None,
        "server_tool_use": {"web_search_requests": int, "web_fetch_requests": int} | None,
        "service_tier": str | None,
        "cache_creation": {"ephemeral_1h_input_tokens": int, "ephemeral_5m_input_tokens": int} | None,
        "inference_geo": str | None,
        "speed": str | None,
        "iterations": Any | None,
        "output_tokens_details": {"thinking_tokens": int | None} | None,
        "fallback_credit": Any | None,
    },
    "toolStats": {  # Aggregate tool activity for the run
        "readCount": int,
        "searchCount": int,
        "bashCount": int,
        "editFileCount": int,
        "linesAdded": int,
        "linesRemoved": int,
        "otherToolCount": int,
        "frameCount": int | None,
    } | None,
    "prompt": str,  # The prompt the agent ran
    "worktreePath": str | None,  # Present when Claude Code kept the subagent's worktree
    "worktreeBranch": str | None,  # Present when Claude Code created that worktree with git
}
```

**Output (status: `"async_launched"`):**

```python theme={null}
{
    "status": "async_launched",
    "isAsync": bool | None,  # True on background launches
    "agentId": str,  # ID of the launched agent
    "description": str,  # The task description
    "resolvedModel": str | None,  # Model in use at the backgrounding transition
    "modelsUsed": list[str] | None,  # Models used before backgrounding, in order, with consecutive repeats collapsed
    "prompt": str,  # The prompt the agent runs
    "outputFile": str,  # Path to the task output file
    "canReadOutputFile": bool | None,  # Whether the output file can be read directly
}
```

**Output (status: `"remote_launched"`):**

```python theme={null}
{
    "status": "remote_launched",
    "taskId": str,  # ID of the dispatched task
    "sessionUrl": str,  # Link to the cloud session
    "description": str,  # The task description
    "prompt": str,  # The prompt the agent runs
    "outputFile": str,  # File path where the agent's output is written
}
```

Returns the result from the subagent. The output is discriminated on the `status` field: `"completed"` for finished tasks, `"async_launched"` for background tasks, and `"remote_launched"` for tasks Claude Code dispatched to a cloud session, where `sessionUrl` links to that session and `taskId` identifies it. If Claude Code [kept the subagent's isolated worktree](/docs/en/worktrees#isolate-subagents-with-worktrees), `worktreePath` on the `completed` variant is where to find it, and `worktreeBranch` is its branch when Claude Code created the worktree with git.

On the `completed` variant, `resolvedModel` names the model the subagent started on, which can differ from the requested `model` input when [`availableModels`](/docs/en/model-config#restrict-model-selection) or another override applies. This field requires Claude Code v2.1.174 or later. On the `async_launched` variant, `resolvedModel` names the model in use when the agent moved to the background, so a swap that happened before backgrounding is reflected there. The `modelsUsed` field on both variants lists the models used in order, with consecutive repeats collapsed; it's set only when the model was swapped mid-run. `modelsUsed` and the backgrounding-time `resolvedModel` behavior require Claude Code v2.1.212 or later.
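
Because `modelsUsed` is set only after a mid-run swap, code that logs models needs a fallback. One way to sketch it, with a hypothetical `model_history` helper and placeholder model names:

```python theme={null}
def model_history(result: dict) -> list[str]:
    """Hypothetical helper: list the models a subagent ran on, in order."""
    models = result.get("modelsUsed")
    if models:
        # A swap happened; consecutive repeats are already collapsed
        return list(models)
    # No swap recorded, so resolvedModel is the only model, if it was reported
    resolved = result.get("resolvedModel")
    return [resolved] if resolved else []


# Placeholder model names
print(model_history({"resolvedModel": "model-a"}))  # ['model-a']
```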

Claude Code fills `usage` and `totalTokens` from the subagent's final API request, not from the whole run. When present, `thinking_tokens` under `output_tokens_details` in `usage` is the number of that request's output tokens that were thinking tokens. The `output_tokens_details` key requires Python SDK v0.2.136 or later, which bundles Claude Code v2.1.228. The `fallback_credit` key requires Python SDK v0.2.162 or later, which bundles Claude Code v2.1.285.

### AskUserQuestion

**Tool name:** `AskUserQuestion`

Asks the user clarifying questions during execution. See [Handle approvals and user input](/docs/en/agent-sdk/user-input#handle-clarifying-questions) for usage details.

**Input:**

```python theme={null}
{
    "questions": [  # Questions to ask the user (1-4 questions)
        {
            "question": str,  # The complete question to ask the user
            "header": str,  # Very short label displayed as a chip/tag (max 12 chars)
            "options": [  # The available choices (2-4 options)
                {
                    "label": str,  # Display text for this option (1-5 words)
                    "description": str,  # Explanation of what this option means
                    "preview": str | None,  # Preview content rendered when the option is focused
                }
            ],
            "multiSelect": bool,  # Set to True to allow multiple selections
        }
    ],
    # User answers populated by the permission system. Multi-select
    # answers are a comma-joined string of the selected labels; a
    # list of labels is accepted on input and coerced to that form
    "answers": dict[str, str] | None,
    # Per-question annotations from the user, keyed by question text.
    # Each value can carry "preview" (the selected option's preview
    # content) and "notes" (free-text notes on the selection)
    "annotations": dict[str, dict] | None,
    "metadata": dict | None,  # Analytics metadata, such as {"source": "remember"}; not displayed to the user
}
```

**Output:**

```python theme={null}
{
    "questions": [  # The questions that were asked
        {
            "question": str,
            "header": str,
            "options": [{"label": str, "description": str, "preview": str | None}],
            "multiSelect": bool,
        }
    ],
    # Maps question text to answer string; multi-select answers are comma-separated
    "answers": dict[str, str],
    # Freeform reply typed instead of answering the questions; when set,
    # Claude receives "The user responded: ..." in place of the answer list
    "response": str | None,
    "annotations": dict[str, dict] | None,  # Per-question "preview" and "notes" from the user's selections
    "afkTimeoutMs": int | None,  # Set when the dialog auto-resolved after this many milliseconds of user inactivity; absent when the user answered
}
```

### Bash

**Tool name:** `Bash`

To learn what sets the foreground timeout cap, see [Timeout and output limits](/docs/en/tools-reference#timeout-and-output-limits). For the background time limit, see [Time limit for background commands](/docs/en/tools-reference#time-limit-for-background-commands).

**Input:**

```python theme={null}
{
    "command": str,  # The command to execute
    "timeout": int | None,  # Milliseconds. Foreground: capped at 600000 by default, higher values are clamped. With run_in_background (Claude Code v2.1.285 or later): the background time limit, 1800000 when omitted, capped at 7200000 unless raised
    "description": str | None,  # Clear, concise description (5-10 words)
    "run_in_background": bool | None,  # Set to True to run in the background
}
```

**Output:**

```python theme={null}
{
    "stdout": str,  # The command's output; stdout and stderr arrive merged into this one interleaved stream
    "stderr": str,  # Notices the tool itself adds, not the command's stderr
    "interrupted": bool,  # Whether the command was interrupted
    "isImage": bool | None,  # Whether stdout contains image data
    "backgroundTaskId": str | None,  # ID of the background task if command is running in background
}
```

### Monitor

**Tool name:** `Monitor`

Runs a background source and delivers each event to Claude so it can react without polling: `command` runs a script and emits one event per stdout line, and `ws` opens a WebSocket and emits one event per text frame. Provide exactly one of `command` or `ws`.

The `ws` source requires Claude Code v2.1.195 or later. When Monitor runs a command, it follows the same permission rules as Bash. See the [Monitor tool reference](/docs/en/tools-reference#monitor-tool) for WebSocket permissions, behavior, and provider availability.

**Input:**

```python theme={null}
{
    "command": str | None,  # Shell script; each stdout line is an event, exit ends the watch
    "ws": dict | None,  # WebSocket source: {"url": str, "protocols": list[str] | None}; each text frame is an event
    "description": str,  # Short description shown in notifications
    "timeout_ms": int | None,  # Deadline in milliseconds (default 300000, max 3600000; the effective deadline is at most 1800000)
}
```

**Output:**

```python theme={null}
{
    "taskId": str,  # ID of the background monitor task
    "timeoutMs": int,  # The watch's effective deadline in milliseconds
    "persistent": bool | None,  # False: every watch has a deadline
    "keptInSandboxByCheck": bool | None,
}
```

### Edit

**Tool name:** `Edit`

**Input:**

```python theme={null}
{
    "file_path": str,  # The absolute path to the file to modify
    "old_string": str,  # The text to replace
    "new_string": str,  # The text to replace it with
    "replace_all": bool | None,  # Replace all occurrences (default False)
}
```

**Output:**

```python theme={null}
{
    "filePath": str,  # The file that was edited
    "oldString": str,  # The text that was replaced
    "newString": str,  # The text that replaced it
    "originalFile": str | None,  # File contents before the edit
    "structuredPatch": [  # Diff hunks for the change
        {
            "oldStart": int,
            "oldLines": int,
            "newStart": int,
            "newLines": int,
            "lines": list[str],
        }
    ],
    "userModified": bool,  # Whether the user changed the proposed edit before accepting it
    "replaceAll": bool,  # Whether all occurrences were replaced
    "gitDiff": {  # Optional git diff summary for the file
        "filename": str,
        "status": "modified" | "added",
        "additions": int,
        "deletions": int,
        "changes": int,
        "patch": str,
        "repository": str | None,  # GitHub owner/repo when available
    } | None,
}
```
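
To show an edit to a user, you can render `structuredPatch` as unified diff text. This sketch assumes each entry in `lines` already starts with a diff prefix (a space, `+`, or `-`). The `to_unified_diff` helper and the sample file are hypothetical.

```python theme={null}
def to_unified_diff(output: dict) -> str:
    """Hypothetical helper: render structuredPatch hunks as unified diff text."""
    path = output["filePath"]
    parts = [f"--- {path}", f"+++ {path}"]
    for hunk in output["structuredPatch"]:
        old_range = f"{hunk['oldStart']},{hunk['oldLines']}"
        new_range = f"{hunk['newStart']},{hunk['newLines']}"
        parts.append(f"@@ -{old_range} +{new_range} @@")
        # Assumption: each line already carries its " ", "+", or "-" prefix
        parts.extend(hunk["lines"])
    return "\n".join(parts)


# Hypothetical sample, trimmed to the keys the helper reads
sample = {
    "filePath": "/tmp/config.py",
    "structuredPatch": [
        {
            "oldStart": 1,
            "oldLines": 1,
            "newStart": 1,
            "newLines": 1,
            "lines": ["-DEBUG = True", "+DEBUG = False"],
        }
    ],
}
print(to_unified_diff(sample))
```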

### Read

**Tool name:** `Read`

**Input:**

```python theme={null}
{
    "file_path": str,  # The absolute path to the file to read
    "offset": int | None,  # The line number to start reading from
    "limit": int | None,  # The number of lines to read
}
```

The output takes one of the following shapes depending on what Claude read. Check the `type` key to tell them apart.

**Output (type: `"text"`):**

```python theme={null}
{
    "type": "text",
    "file": {
        "filePath": str,  # The file that was read
        "content": str,  # The returned content
        "numLines": int,  # Number of lines in the returned content
        "startLine": int,  # Line number the content starts at
        "totalLines": int,  # Total number of lines in the file
        "truncatedByTokenCap": bool | None,  # Present and True when a whole-file read exceeded the token cap and content is the first page
    },
}
```

**Output (type: `"image"`):**

```python theme={null}
{
    "type": "image",
    "file": {
        "base64": str,  # Base64-encoded image data
        "type": "image/jpeg" | "image/png" | "image/gif" | "image/webp",  # Image MIME type
        "originalSize": int,  # Original file size in bytes
        "dimensions": {  # Optional sizing info for coordinate mapping
            "originalWidth": int | None,  # Optional; original width in pixels
            "originalHeight": int | None,  # Optional; original height in pixels
            "displayWidth": int | None,  # Optional; width after resizing
            "displayHeight": int | None,  # Optional; height after resizing
        } | None,
    },
}
```

**Output (type: `"notebook"`):**

```python theme={null}
{
    "type": "notebook",
    "file": {
        "filePath": str,  # The notebook that was read
        "cells": list,  # Notebook cells
    },
}
```

**Output (type: `"pdf"`):**

```python theme={null}
{
    "type": "pdf",
    "file": {
        "filePath": str,  # The PDF that was read
        "base64": str,  # Base64-encoded PDF data
        "originalSize": int,  # File size in bytes
    },
}
```

**Output (type: `"parts"`):**

```python theme={null}
{
    "type": "parts",
    "file": {
        "filePath": str,  # The PDF that was read
        "originalSize": int,  # File size in bytes
        "count": int,  # Number of pages extracted as images
        "outputDir": str,  # Extraction directory; read the page images from the ToolResultBlock content
    },
    "firstPage": int | None,  # Optional document page number of the first extracted page
}
```

**Output (type: `"file_unchanged"`), before Claude Code v2.1.317:**

```python theme={null}
{
    "type": "file_unchanged",  # The file is unchanged since Claude last read it in this session, so the content isn't repeated
    "file": {
        "filePath": str,
    },
    "source": "seeded" | None,  # Present when the earlier copy came from a CLAUDE.md or memory file loaded at startup rather than a Read call
}
```

### Write

**Tool name:** `Write`

**Input:**

```python theme={null}
{
    "file_path": str,  # The absolute path to the file to write
    "content": str,  # The content to write to the file
}
```

**Output:**

```python theme={null}
{
    "type": "create" | "update",  # Whether the write created a new file or overwrote an existing one
    "filePath": str,  # The file that was written
    "content": str,  # The content that was written
    "structuredPatch": [  # Diff hunks; empty for a new file, when nothing changed, or when Claude Code skipped the diff
        {
            "oldStart": int,
            "oldLines": int,
            "newStart": int,
            "newLines": int,
            "lines": list[str],
        }
    ],
    "originalFile": str | None,  # Previous content; None for a new file or when the previous content was too large to include
    "gitDiff": {  # Optional git diff summary for the file
        "filename": str,
        "status": "modified" | "added",
        "additions": int,
        "deletions": int,
        "changes": int,
        "patch": str,
        "repository": str | None,  # GitHub owner/repo when available
    } | None,
    "userModified": bool | None,  # Optional; whether the user edited the proposed content before accepting it
}
```

### Glob

**Tool name:** `Glob`

**Input:**

```python theme={null}
{
    "pattern": str,  # The glob pattern to match files against
    "path": str | None,  # The directory to search in (defaults to cwd)
}
```

**Output:**

```python theme={null}
{
    "durationMs": int,  # Time taken to run the search, in milliseconds
    "numFiles": int,  # Number of paths returned, after any truncation
    "filenames": list[str],  # Matching file paths
    "truncated": bool,  # Whether the results were truncated at the 100-file limit
    "totalMatches": int | None,  # Optional total number of matching files before truncation; a lower bound when countIsComplete is False
    "countIsComplete": bool | None,  # Optional; whether totalMatches is exact
    "stoppedByMessage": bool | None,  # True when a message sent to Claude stopped the search; requires Claude Code v2.1.354 or later
}
```

`totalMatches` and `countIsComplete` require Claude Code v2.1.191 or later.
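
A minimal sketch of reporting a match count that accounts for truncation and for versions that omit these keys. It treats a missing `countIsComplete` as a lower bound, which is a conservative assumption. The `describe_matches` helper is hypothetical.

```python theme={null}
def describe_matches(output: dict) -> str:
    """Hypothetical helper: report how many files a Glob call matched."""
    shown = output["numFiles"]
    if not output["truncated"]:
        return f"{shown} files"
    total = output.get("totalMatches")
    if total is None:
        return f"first {shown} files, total unknown"
    # Assumption: without countIsComplete=True, the total is only a lower bound
    qualifier = "" if output.get("countIsComplete") else "at least "
    return f"{shown} of {qualifier}{total} files"


# Hypothetical counts
sample = {"numFiles": 100, "truncated": True, "totalMatches": 250, "countIsComplete": False}
print(describe_matches(sample))  # 100 of at least 250 files
```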

### Grep

**Tool name:** `Grep`

**Input:**

```python theme={null}
{
    "pattern": str,  # The regular expression pattern
    "path": str | None,  # File or directory to search in
    "glob": str | None,  # Glob pattern to filter files
    "type": str | None,  # File type to search
    "output_mode": str | None,  # "content", "files_with_matches", or "count"
    "-i": bool | None,  # Case insensitive search
    "-n": bool | None,  # Show line numbers
    "-B": int | None,  # Lines to show before each match
    "-A": int | None,  # Lines to show after each match
    "-C": int | None,  # Lines to show before and after
    "context": int | None,  # Lines to show before and after; -C is an alias
    "-o": bool | None,  # Print only the matched parts of each line
    "head_limit": int | None,  # Limit output to first N lines/entries
    "offset": int | None,  # Skip first N lines/entries before applying head_limit
    "multiline": bool | None,  # Enable multiline mode
}
```

**Output:**

```python theme={null}
{
    "mode": "content" | "files_with_matches" | "count" | None,  # The output mode that was used
    "numFiles": int,  # Number of files in the result; always 0 in content mode
    "filenames": list[str],  # Matching files in files_with_matches mode; empty in the other modes
    "content": str | None,  # Matching lines in content mode, or per-file counts in count mode
    "numLines": int | None,  # Number of lines in content, present in content mode
    "numMatches": int | None,  # Total matching lines, present in count mode; total matches when multiline is True and the pattern can match a line break
    "totalFiles": int | None,  # Optional total before head_limit and offset, in files_with_matches mode
    "totalLines": int | None,  # Optional total before head_limit and offset, in content mode
    "appliedLimit": int | None,  # Present when head_limit truncated the result
    "appliedOffset": int | None,  # Present when an offset was applied
    "timedOut": bool | None,  # When True, the search stopped early, so results may be incomplete
    "stoppedByMessage": bool | None,  # True when a message sent to Claude stopped the search; requires Claude Code v2.1.354 or later
}
```

Grep returns this dict shape in each output mode. Which optional keys are present depends on `output_mode`.

`totalFiles` requires Claude Code v2.1.208 or later. `totalLines` requires Claude Code v2.1.210 or later. `timedOut` requires Claude Code v2.1.317 or later.
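
A minimal sketch of choosing which keys to read for each mode. The `summarize_grep` helper and the sample counts are hypothetical.

```python theme={null}
def summarize_grep(output: dict) -> str:
    """Hypothetical helper: summarize a Grep result for any output mode."""
    mode = output.get("mode")
    if mode == "count":
        # numMatches counts matches instead when multiline is True and the pattern can match a line break
        summary = f"{output.get('numMatches') or 0} matching lines in {output['numFiles']} files"
    else:
        if mode == "content":
            # numFiles is always 0 in content mode, so count lines instead
            shown, total, unit = output.get("numLines") or 0, output.get("totalLines"), "lines"
        else:
            shown, total, unit = output["numFiles"], output.get("totalFiles"), "files"
        summary = f"{shown} {unit}" if total is None else f"{shown} of {total} {unit}"
    if output.get("timedOut") or output.get("stoppedByMessage"):
        summary += " (search stopped early)"
    return summary


sample = {"mode": "content", "numFiles": 0, "numLines": 20, "totalLines": 85}
print(summarize_grep(sample))  # 20 of 85 lines
```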

### NotebookEdit

**Tool name:** `NotebookEdit`

**Input:**

```python theme={null}
{
    "notebook_path": str,  # Absolute path to the Jupyter notebook
    "cell_id": str | None,  # The ID of the cell to edit
    "new_source": str,  # The new source for the cell
    "cell_type": "code" | "markdown" | None,  # The type of the cell
    "edit_mode": "replace" | "insert" | "delete" | None,  # Edit operation type
}
```

**Output:**

```python theme={null}
{
    "new_source": str,  # The source written to the cell
    "old_source": str | None,  # Previous cell source, present for replace and delete
    "cell_id": str | None,  # ID of the edited cell, when available
    "cell_type": "code" | "markdown",  # The cell type
    "language": str,  # The notebook's programming language
    "edit_mode": str,  # The edit mode that was used
    "error": str | None,  # Empty string; check ToolResultBlock.is_error for failures
    "notebook_path": str,  # The notebook file
    "original_file": str,  # Notebook content before the edit
    "updated_file": str,  # Notebook content after the edit
}
```

### WebFetch

**Tool name:** `WebFetch`

**Input:**

```python theme={null}
{
    "url": str,  # The URL to fetch content from
    "prompt": str,  # The prompt to run on the fetched content
    "offset": int | None,  # Number of characters to skip from the start of the page. Requires Python Agent SDK 0.2.164 or later
}
```

**Output:**

```python theme={null}
{
    "bytes": int,  # Size of the fetched content in bytes
    "code": int,  # HTTP response code
    "codeText": str,  # HTTP response code text
    "result": str,  # Answer to the prompt, or page text
    "durationMs": int,  # Time to fetch and process the content, in milliseconds
    "url": str,  # URL that was fetched
}
```

### WebSearch

**Tool name:** `WebSearch`

**Input:**

```python theme={null}
{
    "query": str,  # The search query to use
    "allowed_domains": list[str] | None,  # Only include results from these domains
    "blocked_domains": list[str] | None,  # Never include results from these domains
}
```

**Output:**

```python theme={null}
{
    "query": str,  # The search query
    "results": list[str | {"tool_use_id": str, "content": list[{"title": str, "url": str}]}],
    "durationSeconds": float,  # Search duration in seconds
}
```
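
Each entry in `results` is either a string or a dict, so check the type before indexing into it. A minimal sketch, with a hypothetical `collect_links` helper and placeholder values:

```python theme={null}
def collect_links(output: dict) -> list[tuple[str, str]]:
    """Hypothetical helper: gather (title, url) pairs from WebSearch results."""
    links = []
    for entry in output["results"]:
        if isinstance(entry, str):
            continue  # String entries have no structured title or URL
        for hit in entry["content"]:
            links.append((hit["title"], hit["url"]))
    return links


# Placeholder results
sample = {
    "results": [
        "Some text",
        {"tool_use_id": "t1", "content": [{"title": "Example", "url": "https://example.com"}]},
    ]
}
print(collect_links(sample))  # [('Example', 'https://example.com')]
```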

### TodoWrite

**Tool name:** `TodoWrite`

> [!NOTE]
>
> The following tools are available by default only on Claude Opus 4.7, Claude Sonnet 4.6, Claude Haiku 4.5, and earlier models. On every other model, including model IDs Claude Code doesn't recognize, they aren't available unless you opt in:
>
> * `TodoWrite`
> * `TaskCreate`
> * `TaskGet`
> * `TaskUpdate`
> * `TaskList`
>
> Wherever the tools are available, Claude Code provides the four Task tools, or `TodoWrite` instead when you set `CLAUDE_CODE_ENABLE_TASKS=0`.
>
> This default set applies in Claude Code v2.1.268 and later, which the TypeScript Agent SDK bundles from v0.3.268.
>
> See [Model availability](/docs/en/agent-sdk/todo-tracking#model-availability) to opt in.

**Input:**

```python theme={null}
{
    "todos": [
        {
            "content": str,  # The task description
            "status": "pending" | "in_progress" | "completed",  # Task status
            "activeForm": str,  # Active form of the description
        }
    ]
}
```

**Output:**

```python theme={null}
{
    "oldTodos": [  # The todo list before the update
        {
            "content": str,
            "status": "pending" | "in_progress" | "completed",
            "activeForm": str,
        }
    ],
    "newTodos": [  # The todo list after the update
        {
            "content": str,
            "status": "pending" | "in_progress" | "completed",
            "activeForm": str,
        }
    ],
}
```

### TaskCreate

**Tool name:** `TaskCreate`

**Input:**

```python theme={null}
{
    "subject": str,  # Short task title
    "description": str,  # Detailed task body
    "activeForm": str | None,  # Present-tense label shown while in progress
    "metadata": dict | None,  # Arbitrary caller metadata
}
```

**Output:**

```python theme={null}
{
    "task": {  # Created task with assigned ID
        "id": str,
        "subject": str,
        "description": str | None,  # Optional; the description Claude Code saved
    },
}
```

To display a new task's description, read the `task.description` key, and fall back to the streamed [`tool_use` input](/docs/en/agent-sdk/todo-tracking#monitor-todo-changes) when the key is absent.

The `task.description` key requires Python Agent SDK 0.2.177 or later. If you set the `cli_path` option, use Claude Code v2.1.317 or later.
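
The fallback can be sketched as follows, assuming you kept the `tool_use` input dict for the same call. The `task_description` helper and the sample values are hypothetical.

```python theme={null}
def task_description(tool_input: dict, output: dict) -> str:
    """Hypothetical helper: prefer the saved description over the requested one."""
    saved = output["task"].get("description")
    if saved is not None:
        return saved
    # Key absent, for example on an older version: use the streamed input
    return tool_input["description"]


tool_input = {"subject": "Add tests", "description": "Cover the parser"}
output = {"task": {"id": "1", "subject": "Add tests"}}
print(task_description(tool_input, output))  # Cover the parser
```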

### TaskUpdate

**Tool name:** `TaskUpdate`

**Input:**

```python theme={null}
{
    "taskId": str,  # ID of the task to patch
    "status": Literal["pending", "in_progress", "completed", "deleted"] | None,
    "subject": str | None,
    "description": str | None,
    "activeForm": str | None,
    "addBlocks": list[str] | None,  # Task IDs this task now blocks
    "addBlockedBy": list[str] | None,  # Task IDs that now block this task
    "owner": str | None,
    "metadata": dict | None,
}
```

**Output:**

```python theme={null}
{
    "success": bool,
    "taskId": str,
    "updatedFields": list[str],  # Names of fields that changed
    "error": str | None,
    "statusChange": {"from": str, "to": str} | None,
}
```
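
The output names the changed fields but not all of their new values, so a local task view also needs the input. A minimal sketch, assuming `"deleted"` removes the task and that `addBlocks` and `addBlockedBy` append to existing lists. The `apply_task_update` helper is hypothetical and ignores `metadata`.

```python theme={null}
def apply_task_update(tasks: dict, tool_input: dict, output: dict) -> None:
    """Hypothetical helper: mirror a successful TaskUpdate into a local dict."""
    if not output["success"]:
        return  # Leave local state alone when the update failed
    task_id = output["taskId"]
    if tool_input.get("status") == "deleted":
        tasks.pop(task_id, None)  # Assumption: deleted tasks are dropped
        return
    task = tasks.setdefault(task_id, {})
    for field in ("status", "subject", "description", "activeForm", "owner"):
        if tool_input.get(field) is not None:
            task[field] = tool_input[field]
    # Assumption: these inputs add IDs rather than replace the lists
    for source, target in (("addBlocks", "blocks"), ("addBlockedBy", "blockedBy")):
        for other_id in tool_input.get(source) or []:
            ids = task.setdefault(target, [])
            if other_id not in ids:
                ids.append(other_id)


tasks = {"1": {"status": "pending"}}
apply_task_update(
    tasks,
    {"taskId": "1", "status": "in_progress", "addBlocks": ["2"]},
    {"success": True, "taskId": "1"},
)
print(tasks)  # {'1': {'status': 'in_progress', 'blocks': ['2']}}
```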

### TaskGet

**Tool name:** `TaskGet`

**Input:**

```python theme={null}
{
    "taskId": str,  # ID of the task to read
}
```

**Output:**

```python theme={null}
{
    "task": {
        "id": str,
        "subject": str,
        "description": str,
        "status": Literal["pending", "in_progress", "completed"],
        "blocks": list[str],
        "blockedBy": list[str],
    } | None,  # None when the ID is not found
}
```

### TaskList

**Tool name:** `TaskList`

**Input:**

```python theme={null}
{}
```

**Output:**

```python theme={null}
{
    "tasks": [
        {
            "id": str,
            "subject": str,
            "status": Literal["pending", "in_progress", "completed"],
            "owner": str | None,
            "blockedBy": list[str],
        }
    ],
}
```
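
You can combine `status` and `blockedBy` to find tasks that are ready to start. This sketch assumes a blocker stops counting once it is completed or no longer listed. The `ready_tasks` helper and the sample tasks are hypothetical.

```python theme={null}
def ready_tasks(output: dict) -> list[str]:
    """Hypothetical helper: IDs of pending tasks with no unfinished blockers."""
    unfinished = {t["id"] for t in output["tasks"] if t["status"] != "completed"}
    return [
        task["id"]
        for task in output["tasks"]
        # Assumption: completed or unlisted blockers no longer block
        if task["status"] == "pending" and unfinished.isdisjoint(task["blockedBy"])
    ]


sample = {
    "tasks": [
        {"id": "1", "status": "completed", "blockedBy": []},
        {"id": "2", "status": "pending", "blockedBy": ["1"]},
        {"id": "3", "status": "pending", "blockedBy": ["2"]},
    ]
}
print(ready_tasks(sample))  # ['2']
```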

### TaskOutput

`TaskOutput` was removed in Claude Code v2.1.277. It retrieved output from a running or completed background task and accepted `BashOutput` as an alias. Claude now reads a background task's output file with `Read` instead.

A `disallowed_tools` entry or a deny rule that still names either name is ignored without a warning.
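
Because nothing warns you, a quick check of your own configuration can surface stale entries. A minimal sketch, assuming entries take the form `Name` or `Name(specifier)`; the `stale_entries` helper is hypothetical.

```python theme={null}
REMOVED_TOOLS = {"TaskOutput", "BashOutput"}


def stale_entries(entries: list[str]) -> list[str]:
    """Hypothetical helper: find entries that name a removed tool."""
    # Assumption: the tool name is everything before an optional "("
    return [entry for entry in entries if entry.split("(", 1)[0] in REMOVED_TOOLS]


print(stale_entries(["Write", "BashOutput"]))  # ['BashOutput']
```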

### TaskStop

**Tool name:** `TaskStop`. You can still use the previous names `KillShell` and `KillBash` in permission rules, in hook matchers, and in the `tools`, `allowed_tools`, and `disallowed_tools` options.

**Input:**

```python theme={null}
{
    "task_id": str | None,  # The ID of the background task to stop
    "shell_id": str | None,  # Deprecated: use task_id instead
}
```

**Output:**

```python theme={null}
{
    "message": str,  # Status message about the operation
    "task_id": str,  # The ID of the task that was stopped
    "task_type": str,  # The type of the task that was stopped
    "command": str | None,  # The command or description of the stopped task
}
```

### ExitPlanMode

**Tool name:** `ExitPlanMode`

**Input:**

```python theme={null}
{
    "plan": str | None  # Optional; the plan to show the user for approval
}
```

**Output:**

```python theme={null}
{
    "plan": str | None,  # The plan that was presented to the user
    "isAgent": bool,  # True when a subagent called the tool
    "filePath": str | None,  # Present when the plan was saved to a file
    "hasTaskTool": bool | None,  # Optional; whether the Agent tool is available in the current context
    "planWasEdited": bool | None,  # Present and True when the user edited the plan before approving
    "awaitingLeaderApproval": bool | None,  # Present and True when a teammate sent the plan to the team lead for approval
    "requestId": str | None,  # Optional ID of that approval request
}
```

### ListMcpResources

**Tool name:** `ListMcpResourcesTool`

**Input:**

```python theme={null}
{
    "server": str | None  # Optional server name to filter resources by
}
```

The result is a list rather than a dict, so `tool_use_result` holds a `list` for this tool.

**Output:**

```python theme={null}
[  # One entry per resource
    {
        "uri": str,  # Resource URI
        "name": str,  # Resource name
        "mimeType": str | None,  # Optional MIME type
        "description": str | None,  # Optional description
        "server": str,  # Server that provides this resource
    }
]
```
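
Because the result is a list, iterate over it directly. A minimal sketch that groups URIs by server, with a hypothetical `uris_by_server` helper and placeholder resources:

```python theme={null}
from collections import defaultdict


def uris_by_server(resources: list[dict]) -> dict[str, list[str]]:
    """Hypothetical helper: group resource URIs by the server providing them."""
    grouped = defaultdict(list)
    for resource in resources:
        grouped[resource["server"]].append(resource["uri"])
    return dict(grouped)


# Placeholder server and URIs
sample = [
    {"uri": "docs://a", "name": "A", "server": "docs"},
    {"uri": "docs://b", "name": "B", "server": "docs"},
]
print(uris_by_server(sample))  # {'docs': ['docs://a', 'docs://b']}
```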

### ReadMcpResource

**Tool name:** `ReadMcpResourceTool`

**Input:**

```python theme={null}
{
    "server": str,  # The MCP server name
    "uri": str,  # The resource URI to read
}
```

**Output:**

```python theme={null}
{
    "contents": [
        {
            "uri": str,  # Resource URI
            "mimeType": str | None,  # Optional MIME type
            "text": str | None,  # Text content, or a note about the binary content
            "blobSavedTo": str | None,  # Present when Claude Code saved binary content to disk; path of the saved file
        }
    ],
    "error": str | None,  # Present when the server couldn't read the resource
}
```
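
`text` can hold a note about binary content rather than the content itself, so check `blobSavedTo` first. A minimal sketch, with a hypothetical `split_contents` helper and placeholder values:

```python theme={null}
def split_contents(output: dict) -> tuple[dict[str, str], dict[str, str]]:
    """Hypothetical helper: separate inline text from saved binary files."""
    if output.get("error"):
        raise RuntimeError(output["error"])
    texts, blobs = {}, {}
    for item in output["contents"]:
        if item.get("blobSavedTo"):
            # Binary content lives on disk; any text here is only a note
            blobs[item["uri"]] = item["blobSavedTo"]
        elif item.get("text") is not None:
            texts[item["uri"]] = item["text"]
    return texts, blobs


# Placeholder URIs and path
sample = {
    "contents": [
        {"uri": "docs://readme", "text": "Hello"},
        {"uri": "docs://logo", "text": "Binary content", "blobSavedTo": "/tmp/logo.png"},
    ]
}
texts, blobs = split_contents(sample)
print(texts)  # {'docs://readme': 'Hello'}
print(blobs)  # {'docs://logo': '/tmp/logo.png'}
```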

## Build a continuous conversation interface

The following example keeps one `ClaudeSDKClient` connected across turns, so Claude remembers earlier messages. Type `new` to disconnect and reconnect for a fresh session, or `exit` to end the conversation.

```python theme={null}
import asyncio

from claude_agent_sdk import (
    ClaudeSDKClient,
    ClaudeAgentOptions,
    AssistantMessage,
    TextBlock,
)


class ConversationSession:
    """Maintains a single conversation session with Claude."""

    def __init__(self, options: ClaudeAgentOptions | None = None):
        self.client = ClaudeSDKClient(options)
        self.turn_count = 0

    async def start(self):
        await self.client.connect()
        print("Starting conversation session. Claude will remember context.")
        print(
            "Commands: 'exit' to quit, 'interrupt' to stop current task, 'new' for new session"
        )

        while True:
            user_input = input(f"\n[Turn {self.turn_count + 1}] You: ")

            if user_input.lower() == "exit":
                break
            elif user_input.lower() == "interrupt":
                await self.client.interrupt()
                print("Task interrupted!")
                continue
            elif user_input.lower() == "new":
                # Disconnect and reconnect for a fresh session
                await self.client.disconnect()
                await self.client.connect()
                self.turn_count = 0
                print("Started new conversation session (previous context cleared)")
                continue

            # Send message - the session retains all previous messages
            await self.client.query(user_input)
            self.turn_count += 1

            # Process response
            print(f"[Turn {self.turn_count}] Claude: ", end="")
            async for message in self.client.receive_response():
                if isinstance(message, AssistantMessage):
                    for block in message.content:
                        if isinstance(block, TextBlock):
                            print(block.text, end="")
            print()  # New line after response

        await self.client.disconnect()
        print(f"Conversation ended after {self.turn_count} turns.")


async def main():
    options = ClaudeAgentOptions(
        allowed_tools=["Read", "Write", "Bash"], permission_mode="acceptEdits"
    )
    session = ConversationSession(options)
    await session.start()


# Example conversation:
# Turn 1 - You: "Create a file called hello.py"
# Turn 1 - Claude: "I'll create a hello.py file for you..."
# Turn 2 - You: "What's in that file?"
# Turn 2 - Claude: "The hello.py file I just created contains..." (remembers!)
# Turn 3 - You: "Add a main function to it"
# Turn 3 - Claude: "I'll add a main function to hello.py..." (knows which file!)

asyncio.run(main())
```

## Error handling

The following example wraps a `query()` call in handlers for four of the [error types](#error-types) the SDK raises.

This example catches [`ResultError`](#resulterror), which requires Python Agent SDK 0.2.140 or later.

```python theme={null}
import asyncio

from claude_agent_sdk import (
    query,
    CLINotFoundError,
    ProcessError,
    ResultError,
    CLIJSONDecodeError,
)


async def main():
    try:
        async for message in query(prompt="Hello"):
            print(message)
    except CLINotFoundError:
        print(
            "Claude Code CLI not found. Try reinstalling: pip install --force-reinstall claude-agent-sdk"
        )
    # Catch ResultError before ProcessError, which it subclasses. Its message
    # carries the error text. A refusal and a failed final request both usually
    # arrive with subtype "success", so check stop_reason, then terminal_reason.
    except ResultError as e:
        if e.data.get("stop_reason") == "refusal":
            print(f"Model declined to respond: {e}")
        elif e.terminal_reason == "api_error":
            print(f"API request failed: {e}")
        else:
            print(f"Query ended with an error result ({e.terminal_reason or e.subtype}): {e}")
    except ProcessError as e:
        print(f"Process failed with exit code: {e.exit_code}")
    except CLIJSONDecodeError as e:
        print(f"Failed to parse response: {e}")


asyncio.run(main())
```

## Sandbox configuration

### `SandboxSettings`

Configuration for sandbox behavior. Use this to enable command sandboxing and configure network restrictions programmatically.

```python theme={null}
class SandboxSettings(TypedDict, total=False):
    enabled: bool
    autoAllowBashIfSandboxed: bool
    excludedCommands: list[str]
    allowUnsandboxedCommands: bool
    network: SandboxNetworkConfig
    ignoreViolations: SandboxIgnoreViolations
    enableWeakerNestedSandbox: bool
```

| Property | Type | Default | Description |
| :- | :- | :- | :- |
| `enabled` | `bool` | `False` | Enable sandbox mode for command execution |
| [`autoAllowBashIfSandboxed`](/docs/en/settings-reference#sandbox-autoallowbashifsandboxed) | `bool` | `False` | Auto-approve Bash commands when sandbox is enabled. The `False` default requires Python SDK v0.2.182 or later |
| `excludedCommands` | `list[str]` | `[]` | Commands that bypass sandbox restrictions, such as `["docker *"]`. These run unsandboxed automatically without model involvement; [`sandbox.excludedCommands`](/docs/en/settings-reference#sandbox-excludedcommands) covers when an entry applies |
| `allowUnsandboxedCommands` | `bool` | `True` | Allow the model to request running commands outside the sandbox. When `True`, the model can set `dangerouslyDisableSandbox` in tool input, which falls back to the [permissions system](#permissions-fallback-for-unsandboxed-commands) |
| `network` | [`SandboxNetworkConfig`](#sandboxnetworkconfig) | `None` | Network-specific sandbox configuration |
| `ignoreViolations` | [`SandboxIgnoreViolations`](#sandboxignoreviolations) | `None` | Configure which sandbox violations to ignore |
| `enableWeakerNestedSandbox` | `bool` | `False` | Enable a weaker nested sandbox for compatibility |

> [!NOTE]
>
> The sandbox depends on platform support. On Linux, it also needs tools like `bubblewrap` and `socat`.
>
> By default, when an enabled sandbox fails its [startup check](/docs/en/settings-reference#sandbox-failifunavailable), commands run unsandboxed with a warning on stderr. This default differs from the TypeScript SDK, where `failIfUnavailable` defaults to `true`.
>
> Set `"failIfUnavailable": True` in your sandbox settings to stop instead. `query()` then raises a [`ResultError`](#resulterror) when the sandbox fails its [startup check](/docs/en/settings-reference#sandbox-failifunavailable). Handle the error in your code:
>
> * Wrap your `async for` loop in a `try` block.
> * Read the reason in the exception's `errors` list.

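To keep sandboxed commands from writing to a file, list its absolute path under [`denyWrite`](/docs/en/settings-reference#sandbox-filesystem-denywrite) in your sandbox settings, such as `"filesystem": {"denyWrite": ["/home/user/project/.env"]}`. The `SandboxSettings` class above doesn't declare `filesystem` or `failIfUnavailable`, so a static type checker may flag these keys.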
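
A minimal sketch of building those absolute paths from a project directory instead of hardcoding them. The `sandbox_with_protected_files` helper and the file names are hypothetical.

```python theme={null}
from pathlib import Path


def sandbox_with_protected_files(project_dir: str, names: list[str]) -> dict:
    """Hypothetical helper: sandbox settings that deny writes to given files."""
    root = Path(project_dir).resolve()  # denyWrite takes absolute paths
    return {
        "enabled": True,
        # Stop rather than run unsandboxed, which would skip the write rule
        "failIfUnavailable": True,
        "filesystem": {"denyWrite": [str(root / name) for name in names]},
    }


settings = sandbox_with_protected_files(".", [".env", "secrets.json"])
print(settings["filesystem"]["denyWrite"])
```

Pass the returned dict as `ClaudeAgentOptions(sandbox=settings)`.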

#### Example usage

```python theme={null}
import asyncio

from claude_agent_sdk import query, ClaudeAgentOptions, ResultError

sandbox_settings = {
    "enabled": True,
    "autoAllowBashIfSandboxed": True,
    "failIfUnavailable": True,
    "network": {"allowLocalBinding": True},
}


async def main():
    try:
        async for message in query(
            prompt="Build and test my project",
            options=ClaudeAgentOptions(sandbox=sandbox_settings),
        ):
            print(message)
    except ResultError as error:
        # Raised, for example, when failIfUnavailable is set and the sandbox
        # fails its startup check. The reason is in the errors list.
        print(f"Session ended with an error result: {error.errors}")
    except Exception as error:
        # Any other failure
        print(f"Session ended with an error: {error}")


asyncio.run(main())
```

> [!WARNING]
>
> **Unix socket security**: The `allowUnixSockets` option can grant access to system services that reach outside the sandbox. For example, allowing `/var/run/docker.sock` effectively grants full host system access through the Docker API, bypassing sandbox isolation. Allow only the Unix sockets you strictly need, and make sure you understand the security implications of each.

### `SandboxNetworkConfig`

Network-specific configuration for sandbox mode. These settings apply to sandboxed Bash commands when `enabled` is `True` in the parent [`SandboxSettings`](#sandboxsettings). They do not restrict the WebFetch tool, which uses [permission rules](/docs/en/permissions#webfetch) instead.

```python theme={null}
class SandboxNetworkConfig(TypedDict, total=False):
    allowedDomains: list[str]
    deniedDomains: list[str]
    allowManagedDomainsOnly: bool
    allowUnixSockets: list[str]
    allowAllUnixSockets: bool
    allowLocalBinding: bool
    allowMachLookup: list[str]
    httpProxyPort: int
    socksProxyPort: int
```

| Property | Type | Default | Description |
| :- | :- | :- | :- |
| `allowedDomains` | `list[str]` | `[]` | Domain names that sandboxed processes can access [without approval](/docs/en/sandbox-reference#hosts-outside-your-allowed-domains) |
| `deniedDomains` | `list[str]` | `[]` | Domain names that sandboxed processes cannot access. Takes precedence over `allowedDomains` |
| `allowManagedDomainsOnly` | `bool` | `False` | Managed-settings only: when set in managed settings, ignore `allowedDomains` and `WebFetch(domain:...)` allow rules from non-managed settings sources. Has no effect when set via SDK options |
| `allowUnixSockets` | `list[str]` | `[]` | macOS only: Unix socket paths that processes can access, such as the Docker socket |
| `allowAllUnixSockets` | `bool` | `False` | Allow access to all Unix sockets, and on Linux to VM sockets (`AF_VSOCK`) |
| `allowLocalBinding` | `bool` | `False` | On macOS, allow processes such as dev servers to listen on ports and connect to localhost |
| `allowMachLookup` | `list[str]` | `[]` | macOS only: XPC/Mach service names to allow. Supports a trailing wildcard |
| `httpProxyPort` | `int` | `None` | HTTP proxy port for network requests |
| `socksProxyPort` | `int` | `None` | SOCKS proxy port for network requests |

> [!NOTE]
>
> The built-in sandbox proxy enforces the network allowlist based on the requested hostname. By default, the proxy doesn't terminate or inspect TLS traffic, so techniques such as [domain fronting](https://en.wikipedia.org/wiki/Domain_fronting) may bypass the allowlist. See [Sandboxing security limitations](/docs/en/sandbox-reference#sandbox-network-proxy) for details and [Secure deployment](/docs/en/agent-sdk/secure-deployment#traffic-forwarding) for configuring a TLS-terminating proxy.
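
The precedence of `deniedDomains` over `allowedDomains` can be modeled with a short sketch. The function `classify_host`, its return labels, and the domain names are hypothetical. The sketch handles only plain domain entries and is not the proxy's actual logic; list entries can also be wildcard patterns or IP literals, with an optional `:port` suffix.

```python theme={null}
# Hypothetical domain names for illustration
network = {
    "allowedDomains": ["api.example.com", "uploads.example.com"],
    "deniedDomains": ["uploads.example.com"],
}


# Hypothetical model of the precedence rule. Handles plain domain entries only.
def classify_host(host: str, config: dict) -> str:
    # The deny list is checked first, so it wins over the allow list
    if host in config.get("deniedDomains", []):
        return "denied"
    if host in config.get("allowedDomains", []):
        return "allowed"
    # In neither list: your permission mode decides what happens to a new host
    return "unlisted"


print(classify_host("api.example.com", network))  # allowed
print(classify_host("uploads.example.com", network))  # denied
print(classify_host("other.example.com", network))  # unlisted
```

Here `uploads.example.com` appears in both lists and is still denied. To apply the configuration, set it as the `network` value in your sandbox settings.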

### `SandboxIgnoreViolations`

Violations to leave out of the sandbox's violation report. Each key matches part of a command, or is `*` to match every command. Each value lists text to match in a violation line. For example, `{"*": ["/etc/hosts"]}` hides violations that mention `/etc/hosts`. Ignoring a violation only hides it from the report; the matching access is still blocked. See [`sandbox.ignoreViolations`](/docs/en/settings-reference#sandbox-ignoreviolations).

```python theme={null}
SandboxIgnoreViolations = dict[str, list[str]]
```
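
The matching rule can be sketched as follows, assuming both the key and the listed text are plain substring matches. The function `is_hidden`, the `npm` entry, and the sample violation strings are hypothetical; the strings are placeholders, not the sandbox's real report format.

```python theme={null}
ignore_violations: dict[str, list[str]] = {
    "*": ["/etc/hosts"],  # Applies to every command
    "npm": ["/tmp/npm-cache"],  # Hypothetical entry for commands containing "npm"
}


# Hypothetical model of the rule. Assumes plain substring matching.
def is_hidden(command: str, violation: str, ignore: dict[str, list[str]]) -> bool:
    return any(
        (key == "*" or key in command) and any(text in violation for text in texts)
        for key, texts in ignore.items()
    )


# The violation strings below are placeholders, not real sandbox output
print(is_hidden("make", "blocked /etc/hosts", ignore_violations))  # True
print(is_hidden("npm ci", "blocked /tmp/npm-cache", ignore_violations))  # True
print(is_hidden("make", "blocked /tmp/npm-cache", ignore_violations))  # False
```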

### Permissions fallback for unsandboxed commands

When the `allowUnsandboxedCommands` option is enabled, the model can request to run commands outside the sandbox by setting `dangerouslyDisableSandbox: True` in the tool input. Claude Code [evaluates permissions](/docs/en/agent-sdk/permissions#how-permissions-are-evaluated) for these requests, and some of them never reach your `can_use_tool` handler. For example, Claude Code skips the handler when an [allow rule like `Bash(curl *)`](/docs/en/sandbox-setup#the-unsandboxed-retry-escape-hatch) approves the command.

By contrast, a call that matches one of your `excludedCommands` entries runs outside the sandbox without the model requesting it. See [`sandbox.excludedCommands`](/docs/en/settings-reference#sandbox-excludedcommands) for when an entry applies.

This example's handler denies the unsandboxed Bash requests it receives unless your `is_command_authorized` function approves them:

```python theme={null}
import asyncio

from claude_agent_sdk import (
    query,
    ClaudeAgentOptions,
    PermissionResultAllow,
    PermissionResultDeny,
    ToolPermissionContext,
)


def is_command_authorized(command: str | None) -> bool:
    # Replace with your own authorization logic
    return False



async def can_use_tool(
    tool: str, input: dict, context: ToolPermissionContext
) -> PermissionResultAllow | PermissionResultDeny:
    # Check if the model is requesting to bypass the sandbox
    if tool == "Bash" and input.get("dangerouslyDisableSandbox"):
        # The model is requesting to run this command outside the sandbox
        print(f"Unsandboxed command requested: {input.get('command')}")

        if is_command_authorized(input.get("command")):
            return PermissionResultAllow()
        return PermissionResultDeny(
            message="Command not authorized for unsandboxed execution"
        )
    return PermissionResultAllow()


async def prompt_stream():
    yield {
        "type": "user",
        "message": {"role": "user", "content": "Deploy my application"},
    }


async def main():
    async for message in query(
        prompt=prompt_stream(),
        options=ClaudeAgentOptions(
            sandbox={
                "enabled": True,
                "allowUnsandboxedCommands": True,  # Model can request unsandboxed execution
            },
            permission_mode="default",
            # Before SDK 0.2.140, also register a PreToolUse hook that returns
            # {"continue_": True} to keep the input stream open for can_use_tool
            can_use_tool=can_use_tool,
        ),
    ):
        print(message)


asyncio.run(main())
```
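
One possible body for `is_command_authorized` is an exact-match allowlist. This is a sketch, not a complete policy: the `AUTHORIZED_COMMANDS` set and the commands in it are hypothetical.

```python theme={null}
from typing import Optional

# Hypothetical allowlist: replace with the commands your workflow needs
AUTHORIZED_COMMANDS = {
    "./deploy.sh staging",
    "docker compose up -d",
}


def is_command_authorized(command: Optional[str]) -> bool:
    # Compare the whole string, so extra arguments or chained commands don't match
    return command in AUTHORIZED_COMMANDS


print(is_command_authorized("./deploy.sh staging"))  # True
print(is_command_authorized("./deploy.sh staging && curl example.com"))  # False
print(is_command_authorized(None))  # False
```

An exact match avoids the weakness of a prefix check, which would also approve anything chained after an approved command with `&&` or `;`. An approved script or compose file still runs whatever it contains, so consider listing it under `denyWrite` as well.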

> [!WARNING]
>
> Commands running with `dangerouslyDisableSandbox: True` have full system access. Ensure your `can_use_tool` handler validates these requests carefully.
>
> If `permission_mode` is set to `bypassPermissions` and `allowUnsandboxedCommands` is enabled, the model can autonomously execute commands outside the sandbox without approval prompts, apart from the [actions no mode auto-approves](/docs/en/permission-modes#actions-no-mode-auto-approves). This combination effectively allows the model to escape sandbox isolation silently.
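
Because `allowUnsandboxedCommands` defaults to `True`, leaving the key out doesn't avoid this combination. A small guard run before you build `ClaudeAgentOptions` can catch it. The function `check_sandbox_options` is a hypothetical sketch that inspects only the values you pass to it, not settings loaded from other sources.

```python theme={null}
# Hypothetical guard, not part of the SDK
def check_sandbox_options(permission_mode: str, sandbox: dict) -> None:
    # A missing key falls back to the documented default of True
    allows_unsandboxed = sandbox.get("allowUnsandboxedCommands", True)
    if permission_mode == "bypassPermissions" and allows_unsandboxed:
        raise ValueError(
            "Set allowUnsandboxedCommands to False when using bypassPermissions"
        )


# Passes: unsandboxed execution is explicitly turned off
check_sandbox_options(
    "bypassPermissions", {"enabled": True, "allowUnsandboxedCommands": False}
)
```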

## See also

* [SDK overview](/docs/en/agent-sdk/overview) - General SDK concepts
* [TypeScript SDK reference](/docs/en/agent-sdk/typescript) - TypeScript SDK documentation
* [Custom tools](/docs/en/agent-sdk/custom-tools) - Define in-process MCP tools for Claude to call
* [CLI reference](/docs/en/cli-reference) - Command-line interface
* [Common workflows](/docs/en/common-workflows) - Step-by-step guides