# Quickstart
Source: https://code.claude.com/docs/en/agent-sdk/quickstart

Get started with the Python or TypeScript Agent SDK to build AI agents that work autonomously

Use the Agent SDK to build an AI agent that reads your code, finds bugs, and fixes them, all without manual intervention.

**What you'll do:**

1. Set up a project with the Agent SDK
2. Create a file with some buggy code
3. Run an agent that finds and fixes the bugs automatically

## Prerequisites

* **Node.js 18.14+** or **Python 3.10+**
* An **Anthropic account**. If you don't have one, [sign up here](https://platform.claude.com/).

## Setup

**1. Create a project folder**

Create a new directory for this quickstart:

```bash theme={null}
mkdir my-agent
cd my-agent
```

For your own projects, you can run the SDK from any folder; it will have access to files in that directory and its subdirectories by default.

**2. Install the SDK**

Install the Agent SDK package for your language:

> [tab] TypeScript (new project)
>
> ```bash theme={null}
> npm init -y
> npm pkg set type=module
> npm install @anthropic-ai/claude-agent-sdk
> npm install --save-dev tsx
> ```
>
> Setting `"type": "module"` in `package.json` lets your agent script use top-level `await`, and [tsx](https://tsx.hirok.io) runs TypeScript files directly. npm prints `added N packages` when the install succeeds.

> [tab] TypeScript (existing project)
>
> ```bash theme={null}
> npm install @anthropic-ai/claude-agent-sdk
> npm install --save-dev tsx
> ```
>
> [tsx](https://tsx.hirok.io) runs TypeScript files directly. If your project uses CommonJS, name your agent script `agent.mts` instead of `agent.ts`. The `.mts` extension makes tsx treat the file as an ES module, so top-level `await` works without converting your whole project to ES modules. Use `agent.mts` in place of `agent.ts` in the create and run steps later in this quickstart.

> [tab] Python (uv)
>
> [Install uv](https://docs.astral.sh/uv/), a fast Python package manager that handles virtual environments automatically. Then initialize a project and add the SDK:
>
> ```bash theme={null}
> uv init
> uv add claude-agent-sdk
> ```

> [tab] Python (pip)
>
> Create and activate a virtual environment, then install the package.
>
> On macOS or Linux:
>
> ```bash theme={null}
> python3 -m venv .venv
> source .venv/bin/activate
> pip install claude-agent-sdk
> ```
>
> On Windows:
>
> ```powershell theme={null}
> py -m venv .venv
> .venv\Scripts\Activate.ps1
> pip install claude-agent-sdk
> ```
>
> If PowerShell blocks `Activate.ps1` with an execution policy error, run `Set-ExecutionPolicy -Scope Process RemoteSigned` first.

> [!NOTE]
>
> Both the TypeScript and Python SDKs bundle a native Claude Code binary, so most installs need no separate Claude Code install. Some installs have no bundled binary:
>
> * If pip installs the Python SDK's source distribution instead of a platform wheel, for example on ARM64 Windows, no binary is bundled. [Install Claude Code natively](/docs/en/setup#install-claude-code). The Python SDK finds it on your `PATH`.
> * The TypeScript SDK installs its binary through npm optional dependencies, so an install that skips them, for example `npm ci --omit=optional`, gets no binary even on a supported platform. Reinstall without skipping optional dependencies, or [install Claude Code natively](/docs/en/setup#install-claude-code) and set `pathToClaudeCodeExecutable` to its path.
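
If you fall back to a native install, you can confirm that it is discoverable before running an agent. The following is a minimal sketch, assuming the native install provides an executable named `claude`; the `find_claude_binary` helper is hypothetical and not part of either SDK.

```python
import shutil


def find_claude_binary(search_path=None):
    """Hypothetical helper: return the path to a native Claude Code install, or None."""
    # Assumption: the native install's executable is named "claude".
    # With search_path=None, shutil.which searches the PATH environment variable.
    return shutil.which("claude", path=search_path)


print(find_claude_binary() or "No claude executable found on PATH")
```

This check only looks at `PATH`, so it says nothing about a binary bundled inside an SDK package.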

**3. Set your API key**

Get an API key from the [Claude Console](https://platform.claude.com/), then set it as an environment variable in the shell where you'll run your agent:

> [tab] macOS / Linux
>
> ```bash theme={null}
> export ANTHROPIC_API_KEY=your-api-key
> ```

> [tab] Windows (PowerShell)
>
> ```powershell theme={null}
> $env:ANTHROPIC_API_KEY = "your-api-key"
> ```

The SDK reads the key from the environment of the process that runs your agent; it doesn't load `.env` files automatically. If you keep the key in a `.env` file, load it yourself before calling the SDK, for example with the `dotenv` package in TypeScript or `python-dotenv` in Python.
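
Loading the file means copying its entries into the process environment before the first SDK call. Here is a minimal sketch, assuming a `.env` file of plain `KEY=value` lines in the current directory; `parse_env` and `load_env_file` are hypothetical helpers, not SDK functions.

```python
import os
from pathlib import Path


def parse_env(text):
    """Hypothetical helper: parse simple KEY=value lines into a dict."""
    values = {}
    for raw_line in text.splitlines():
        line = raw_line.strip()
        # Skip blank lines, comments, and lines without an assignment
        if not line or line.startswith("#") or "=" not in line:
            continue
        key, value = line.split("=", 1)  # Split once so values may contain "="
        values[key.strip()] = value.strip().strip("\"'")
    return values


def load_env_file(path=".env"):
    """Hypothetical helper: copy entries from the file into os.environ."""
    env_file = Path(path)  # Assumption: the file sits in the current directory
    if not env_file.is_file():
        return
    for key, value in parse_env(env_file.read_text(encoding="utf-8")).items():
        # setdefault keeps any value already exported in the shell
        os.environ.setdefault(key, value)


load_env_file()  # Call this before query()
```

This parser ignores `export` prefixes, multi-line values, and variable expansion, so prefer a dedicated package for anything beyond a single key.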

The SDK also supports authentication via third-party API providers:

* **Amazon Bedrock**: set `CLAUDE_CODE_USE_BEDROCK=1`, then configure AWS credentials
* **Claude Platform on AWS**: set `CLAUDE_CODE_USE_ANTHROPIC_AWS=1` and `ANTHROPIC_AWS_WORKSPACE_ID`, then configure AWS credentials
* **Google Cloud's Agent Platform**: set `CLAUDE_CODE_USE_VERTEX=1`, then configure Google Cloud credentials
* **Microsoft Foundry**: set `CLAUDE_CODE_USE_FOUNDRY=1`, then configure Azure credentials

See the setup guides for [Amazon Bedrock](/docs/en/amazon-bedrock), [Claude Platform on AWS](/docs/en/claude-platform-on-aws), [Google Cloud's Agent Platform](/docs/en/google-vertex-ai), or [Microsoft Foundry](/docs/en/microsoft-foundry) for details.
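
Because each provider is selected by an environment variable, you can also set it from your script. This is a rough sketch: the variable names come from the provider list, while the short provider keys and the `provider_env` helper are hypothetical.

```python
import os

# The dict keys are hypothetical labels; the values are the documented variables
PROVIDER_FLAGS = {
    "bedrock": "CLAUDE_CODE_USE_BEDROCK",
    "anthropic-aws": "CLAUDE_CODE_USE_ANTHROPIC_AWS",
    "vertex": "CLAUDE_CODE_USE_VERTEX",
    "foundry": "CLAUDE_CODE_USE_FOUNDRY",
}


def provider_env(provider, workspace_id=None):
    """Hypothetical helper: return the variables that select one provider."""
    env = {PROVIDER_FLAGS[provider]: "1"}
    if provider == "anthropic-aws":
        # Claude Platform on AWS also needs a workspace ID
        if not workspace_id:
            raise ValueError("anthropic-aws requires a workspace ID")
        env["ANTHROPIC_AWS_WORKSPACE_ID"] = workspace_id
    return env


os.environ.update(provider_env("bedrock"))  # Run this before query()
```

The helper only selects the provider. You still configure the AWS, Google Cloud, or Azure credentials separately.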

> [!NOTE]
>
> Unless previously approved, Anthropic does not allow third-party developers to offer claude.ai login or rate limits for their products, including agents built on the Claude Agent SDK. Use the API key authentication methods described in this document instead.

## Create a buggy file

This quickstart walks you through building an agent that can find and fix bugs in code. First, you need a file with some intentional bugs for the agent to fix. Create `utils.py` in the `my-agent` directory and paste the following code:

```python theme={null}
def calculate_average(numbers):
    total = 0
    for num in numbers:
        total += num
    return total / len(numbers)


def get_user_name(user):
    return user["name"].upper()
```

This code has two bugs:

1. `calculate_average([])` crashes with a `ZeroDivisionError` because `len(numbers)` is 0
2. `get_user_name(None)` crashes with a `TypeError` because `None` can't be indexed
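
To see both failures before the agent touches the file, you can reproduce them in a scratch script. This is a small sketch that copies the two functions so it runs on its own; the `crash_type` helper is hypothetical and exists only for this check.

```python
def calculate_average(numbers):
    total = 0
    for num in numbers:
        total += num
    return total / len(numbers)


def get_user_name(user):
    return user["name"].upper()


def crash_type(func, arg):
    """Hypothetical helper: name the exception func(arg) raises, or return None."""
    try:
        func(arg)
    except Exception as exc:
        return type(exc).__name__
    return None


print(crash_type(calculate_average, []))  # ZeroDivisionError
print(crash_type(get_user_name, None))  # TypeError
print(crash_type(calculate_average, [1, 2, 3]))  # None
```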

## Build an agent that finds and fixes bugs

Create `agent.py` if you're using the Python SDK, or `agent.ts` for TypeScript. Use `agent.mts` instead if your existing project uses CommonJS:

```python Python theme={null}
import asyncio
from claude_agent_sdk import query, ClaudeAgentOptions, AssistantMessage, ResultMessage


async def main():
    # Agentic loop: streams messages as Claude works
    async for message in query(
        prompt="Review utils.py for bugs that would cause crashes. Fix any issues you find.",
        options=ClaudeAgentOptions(
            allowed_tools=["Read", "Glob"],  # Auto-approve these tools
            permission_mode="acceptEdits",  # Auto-approve file edits
        ),
    ):
        # Print human-readable output
        if isinstance(message, AssistantMessage):
            for block in message.content:
                if hasattr(block, "text"):
                    print(block.text)  # Claude's reasoning
                elif hasattr(block, "name"):
                    print(f"Tool: {block.name}")  # Tool being called
        elif isinstance(message, ResultMessage):
            print(f"Done: {message.subtype}")  # Final result


asyncio.run(main())
```

```typescript TypeScript theme={null}
import { query } from "@anthropic-ai/claude-agent-sdk";

// Agentic loop: streams messages as Claude works
for await (const message of query({
  prompt: "Review utils.py for bugs that would cause crashes. Fix any issues you find.",
  options: {
    allowedTools: ["Read", "Glob"], // Auto-approve these tools
    permissionMode: "acceptEdits" // Auto-approve file edits
  }
})) {
  // Print human-readable output
  if (message.type === "assistant" && message.message?.content) {
    for (const block of message.message.content) {
      if ("text" in block) {
        console.log(block.text); // Claude's reasoning
      } else if ("name" in block) {
        console.log(`Tool: ${block.name}`); // Tool being called
      }
    }
  } else if (message.type === "result") {
    console.log(`Done: ${message.subtype}`); // Final result
  }
}
```

This code has three main parts:

1. **`query`**: the main entry point that creates the agentic loop. It returns an async iterator, so you use `async for` in Python or `for await` in TypeScript to stream messages as Claude works. See the full API in the [Python](/docs/en/agent-sdk/python#query) or [TypeScript](/docs/en/agent-sdk/typescript#query) SDK reference.

2. **`prompt`**: what you want Claude to do. Claude figures out which tools to use based on the task.

3. **`options`**: configuration for the agent. This example uses `allowedTools` to pre-approve `Read` and `Glob`, and `permissionMode: "acceptEdits"` to auto-approve file changes. Python spells the same options in snake case, such as `allowed_tools` and `permission_mode`. Other options include `systemPrompt` and `mcpServers`. See all options for [Python](/docs/en/agent-sdk/python#claudeagentoptions) or [TypeScript](/docs/en/agent-sdk/typescript#options).

The `async for` loop keeps running as Claude thinks, calls tools, observes results, and decides what to do next. Each iteration yields a message: Claude's reasoning, a tool call, a tool result, or the final outcome. The SDK handles the orchestration, tool execution, context management, and retries, so you consume the stream. The loop ends when Claude finishes the task or hits an error.

The message handling inside the loop filters for human-readable output. Without filtering, you'd see raw message objects, including system initialization and internal state, which are useful for debugging but noisy otherwise.
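
You can try this consume-and-filter pattern without an API key by swapping in a fake stream. In this sketch, `FakeMessage`, `fake_stream`, and the `debug` flag are hypothetical stand-ins; the SDK's real message types have different fields.

```python
import asyncio
from dataclasses import dataclass


@dataclass
class FakeMessage:
    """Hypothetical stand-in for the SDK's message types."""

    kind: str
    text: str


async def fake_stream():
    """Hypothetical stand-in for query(): an async iterator of messages."""
    yield FakeMessage("system", "init")
    yield FakeMessage("assistant", "Reading utils.py")
    yield FakeMessage("result", "success")


def format_message(message):
    """Return a readable line, or None for messages to filter out."""
    if message.kind == "assistant":
        return message.text
    if message.kind == "result":
        return f"Done: {message.text}"
    return None


async def render(debug=False):
    lines = []
    async for message in fake_stream():
        # Debug mode keeps every raw object; normal mode drops the system message
        line = repr(message) if debug else format_message(message)
        if line is not None:
            lines.append(line)
    return lines


print(asyncio.run(render()))  # ['Reading utils.py', 'Done: success']
```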

> [!NOTE]
>
> This example prints Claude's text and tool calls as the loop receives them. If you don't need live output, collect the messages in the loop and read them after the loop ends. To choose between a single-shot `query()` and streaming input, see [Choose single-shot or streaming input](/docs/en/agent-sdk/streaming-vs-single-mode#choose-single-shot-or-streaming-input).
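
Collecting messages instead of printing them live could look like the following minimal sketch. The `collect` helper is hypothetical, and `fake_query` stands in for `query()` so the block runs without the SDK.

```python
import asyncio


async def collect(stream):
    """Hypothetical helper: drain an async iterator into a list."""
    return [message async for message in stream]


async def fake_query():
    """Hypothetical stand-in for query(); yields strings instead of message objects."""
    for message in ("reasoning", "tool call", "result"):
        await asyncio.sleep(0)  # Yield control to the event loop between messages
        yield message


messages = asyncio.run(collect(fake_query()))
print(messages[-1])  # result
```

In your agent, pass the `query(...)` call to `collect` in place of `fake_query()`. If the stream raises partway through, this version discards the messages gathered so far.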

### Run your agent

Your agent is ready. Run it with the following command:

> [tab] TypeScript
>
> ```bash theme={null}
> npx tsx agent.ts
> ```
>
> If you named your script `agent.mts`, run `npx tsx agent.mts` instead.

> [tab] Python (uv)
>
> ```bash theme={null}
> uv run agent.py
> ```

> [tab] Python (pip)
>
> With your virtual environment still activated:
>
> ```bash theme={null}
> python agent.py
> ```

As it works, the agent prints its reasoning and each tool it calls, ending with `Done: success`. After it finishes, check `utils.py`. You should see defensive code that handles an empty list and a `None` user. Your agent autonomously:

1. **Read** `utils.py` to understand the code
2. **Analyzed** the logic and identified edge cases that would crash
3. **Edited** the file to add proper error handling

This is what makes the Agent SDK different: it executes Claude's tool calls for you, so you don't implement the tools yourself.
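
The exact edit can differ from run to run. As a point of comparison, here is one plausible fixed `utils.py`, not actual agent output; the fallback values `0.0` and `""` are assumptions, and the agent might raise a clearer exception instead.

```python
def calculate_average(numbers):
    # Assumption: an empty list averages to 0.0 rather than raising
    if not numbers:
        return 0.0
    return sum(numbers) / len(numbers)


def get_user_name(user):
    # Assumption: a missing user or missing name maps to an empty string
    if user is None or user.get("name") is None:
        return ""
    return user["name"].upper()


print(calculate_average([2, 4]))  # 3.0
print(get_user_name({"name": "ada"}))  # ADA
```

Review the agent's choice of fallback: returning a default stops the crash, but it can also hide bad input from callers.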

> [!NOTE]
>
> If you see an authentication error such as `Not logged in` or `Invalid API key`, make sure you've set the `ANTHROPIC_API_KEY` environment variable in the shell where you run your agent. The SDK doesn't load `.env` files automatically.
>
> For the causes and fixes behind these and other authentication errors, see [Authentication errors](/docs/en/errors#authentication-errors) in the Error reference.
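
To check whether the key reaches your agent's process, run a short script from the same shell. This sketch assumes API key authentication rather than a third-party provider, and `has_api_key` is a hypothetical helper.

```python
import os


def has_api_key(env):
    """Hypothetical helper: True if ANTHROPIC_API_KEY is present and not blank."""
    # Assumption: you authenticate with an API key, not a third-party provider
    return bool(env.get("ANTHROPIC_API_KEY", "").strip())


# Report presence only, so the secret is never printed
print("API key is set" if has_api_key(os.environ) else "API key is not set")
```

A key can be set and still be invalid; this check doesn't contact the API.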

### Try other prompts

Now that your agent is set up, try some different prompts:

* `"Add docstrings to all functions in utils.py"`
* `"Add type hints to all functions in utils.py"`
* `"Create a README.md documenting the functions in utils.py"`
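
Rather than editing the script for each prompt, you could read it from the command line. A minimal sketch follows; `pick_prompt` and `DEFAULT_PROMPT` are hypothetical names, and the default text is the prompt used earlier in this quickstart.

```python
import sys

# Hypothetical constant holding the quickstart's original prompt
DEFAULT_PROMPT = (
    "Review utils.py for bugs that would cause crashes. Fix any issues you find."
)


def pick_prompt(args):
    """Hypothetical helper: join CLI arguments, or fall back to the default."""
    return " ".join(args) if args else DEFAULT_PROMPT


prompt = pick_prompt(sys.argv[1:])  # Pass this as prompt=prompt to query()
print(prompt)
```

With this in `agent.py`, you can run `python agent.py "Add docstrings to all functions in utils.py"`.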

### Customize your agent

You can modify your agent's behavior by changing the options. Here are a few examples:

**Add web search capability:**

```python Python theme={null}
options = ClaudeAgentOptions(
    allowed_tools=["Read", "Glob", "WebSearch"], permission_mode="acceptEdits"
)
```

```typescript TypeScript hidelines={1,-1} theme={null}
const _ = {
  options: {
    allowedTools: ["Read", "Glob", "WebSearch"],
    permissionMode: "acceptEdits"
  }
};
```

**Give Claude a custom system prompt:**

```python Python theme={null}
options = ClaudeAgentOptions(
    allowed_tools=["Read", "Glob"],
    permission_mode="acceptEdits",
    system_prompt="You are a senior Python developer. Always follow PEP 8 style guidelines.",
)
```

```typescript TypeScript hidelines={1,-1} theme={null}
const _ = {
  options: {
    allowedTools: ["Read", "Glob"],
    permissionMode: "acceptEdits",
    systemPrompt: "You are a senior Python developer. Always follow PEP 8 style guidelines."
  }
};
```

**Run commands in the terminal:**

```python Python theme={null}
options = ClaudeAgentOptions(
    allowed_tools=["Read", "Glob", "Bash"], permission_mode="acceptEdits"
)
```

```typescript TypeScript hidelines={1,-1} theme={null}
const _ = {
  options: {
    allowedTools: ["Read", "Glob", "Bash"],
    permissionMode: "acceptEdits"
  }
};
```

With `Bash` pre-approved, try: `"Write unit tests for utils.py, run them, and fix any failures"`

Each of these snippets sets fields on the same options object. For more information, see [Configure your agent](/docs/en/agent-sdk/configuration).
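
Because the fields are independent, you can combine them. One way to do that is sketched here: the option and tool names match the snippets above, while `build_option_kwargs` and its parameters are hypothetical.

```python
def build_option_kwargs(web_search=False, shell=False, system_prompt=None):
    """Hypothetical helper: assemble keyword arguments for ClaudeAgentOptions."""
    allowed_tools = ["Read", "Glob"]  # Base set from the quickstart agent
    if web_search:
        allowed_tools.append("WebSearch")
    if shell:
        allowed_tools.append("Bash")

    kwargs = {"allowed_tools": allowed_tools, "permission_mode": "acceptEdits"}
    if system_prompt is not None:
        # Leave the field out entirely when no custom prompt is given
        kwargs["system_prompt"] = system_prompt
    return kwargs


kwargs = build_option_kwargs(web_search=True, shell=True)
print(kwargs["allowed_tools"])  # ['Read', 'Glob', 'WebSearch', 'Bash']
```

Unpack the result with `ClaudeAgentOptions(**kwargs)` and pass it to `query()` as `options`.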

## Key concepts

**Tools** control what your agent can do:

| Tools | What the agent can do |
| - | - |
| `Read`, `Glob`, `Grep` | Read-only analysis |
| `Read`, `Edit`, `Glob` | Analyze and modify code |
| `Read`, `Edit`, `Bash`, `Glob`, `Grep` | Full automation |

To limit the agent's built-in tools to one of these sets, pass the set as `tools`. If you list it in `allowedTools` (`allowed_tools` in Python) instead, you only [pre-approve those tools](/docs/en/agent-sdk/custom-tools#configure-allowed-tools); the agent can still call the others, subject to your permission mode.
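
The difference between the two options can be illustrated with a toy model. This is not the SDK's evaluation logic: `tool_status` and its return labels are hypothetical, and the sketch ignores deny rules and hooks.

```python
def tool_status(tool, tools=None, allowed_tools=()):
    """Hypothetical toy model of availability versus pre-approval."""
    # Assumption: tools=None means the built-in tool set is not restricted
    if tools is not None and tool not in tools:
        return "unavailable"
    if tool in allowed_tools:
        return "pre-approved"
    return "subject to permission mode"


read_only = ["Read", "Glob", "Grep"]

print(tool_status("Edit", tools=read_only))  # unavailable
print(tool_status("Edit", allowed_tools=read_only))  # subject to permission mode
print(tool_status("Read", allowed_tools=read_only))  # pre-approved
```

The second case matches the quickstart agent: `Edit` isn't pre-approved by name, but `acceptEdits` approves the file changes.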

**Permission modes** control how much human oversight you want. The SDK evaluates the active mode together with your allow and deny rules in a fixed order, described in [How permissions are evaluated](/docs/en/agent-sdk/permissions#how-permissions-are-evaluated). For the full list of modes, their behavior, and when to use each, see [Permission mode in How the agent loop works](/docs/en/agent-sdk/agent-loop#permission-mode).

## Next steps

Now that you've created your first agent, learn how to extend its capabilities and tailor it to your use case:

* **[Configure your agent](/docs/en/agent-sdk/configuration)**: compose the options object and find the page that covers each setting
* **[Permissions](/docs/en/agent-sdk/permissions)**: control what your agent can do and when it needs approval
* **[Hooks](/docs/en/agent-sdk/hooks)**: run custom code before or after tool calls
* **[Sessions](/docs/en/agent-sdk/sessions)**: build multi-turn agents that maintain context
* **[MCP servers](/docs/en/agent-sdk/mcp)**: connect to databases, browsers, APIs, and other external systems
* **[Hosting](/docs/en/agent-sdk/hosting)**: deploy agents to Docker, cloud, and CI/CD
* **[Example agents](https://github.com/anthropics/claude-agent-sdk-demos)**: see complete examples, including an email assistant and a research agent
* **[Troubleshooting](/docs/en/agent-sdk/troubleshooting)**: fix errors when the CLI fails to start or exits, or a result arrives without structured output