# Securely deploying AI agents
Source: https://code.claude.com/docs/en/agent-sdk/secure-deployment

A guide to securing Claude Code and Agent SDK deployments with isolation, credential management, and network controls

Claude Code and the Agent SDK can execute code, access files, and interact with external services on your behalf.

Unlike traditional software that follows predetermined code paths, these tools generate their actions dynamically based on context and goals. This flexibility makes them useful, but it also means the content they process (files, webpages, or user input) can influence their behavior. Steering an agent through such content is called prompt injection. For example, if a repository's README contains unusual instructions, Claude Code might act on them in ways the operator didn't anticipate. This guide covers practical ways to reduce this risk.

Not every deployment needs maximum security. A developer running Claude Code on their laptop has different requirements than a company processing customer data in a multi-tenant environment. This guide presents options ranging from Claude Code's built-in security features to hardened production architectures, so you can choose what fits your situation.

## Threat model

Agents can take unintended actions due to prompt injection (instructions embedded in content they process) or model error. Claude models are designed to resist prompt injection; for evaluation details, see the [model overview](https://platform.claude.com/docs/en/about-claude/models/overview) and the system card for the model you deploy.

Resistance isn't a guarantee, so defense in depth is still good practice.

## Built-in security features

Claude Code includes several security features that address common concerns. See the [security documentation](/docs/en/security) for full details.

* **Permissions system**: Permission rules decide whether a tool call runs, is blocked, or asks for approval first. For the forms a Bash rule misses and how rules combine with permission modes, see [What a Bash rule doesn't match](/docs/en/permissions#bash-rule-limits) and [Configure permissions](/docs/en/agent-sdk/permissions). Administrators can also set rules in [managed settings](/docs/en/permissions#managed-settings).
* **Critical-path removals**: With the permission mode set to `default`, an `rm` or `rmdir` command recognized as removing your working directory or another [critical path](/docs/en/permission-modes#critical-paths) needs approval. A matching allow rule doesn't skip that approval. This is a permission gate, not a sandbox. To control what the agent can write, use [filesystem controls](#filesystem-configuration).
  * Under the sandbox's [auto-allow mode](/docs/en/sandbox-setup#auto-allow-mode), some critical-path removals in [inline scripts](/docs/en/permission-modes#removals-inside-nested-commands-and-inline-scripts) run without that approval.
* **Web search summarization**: Search results are summarized rather than passed into the context as raw content, which reduces the risk of prompt injection from malicious web content.
* **Sandbox mode**: Bash commands can run in a sandboxed environment that restricts filesystem and network access. See the [sandboxing documentation](/docs/en/sandboxing) for details.

## Working directories you don't trust

When your application passes a directory in the `cwd` option, such as a repository a user picked or cloned, the session loads project configuration from that directory with no [trust dialog](/docs/en/permissions#what-runs-before-you-trust-a-folder).

> [!WARNING]
>
> If you omit the `settingSources` option or include `"project"` or `"local"` in it, a session can run commands from the working directory when it starts:
>
> * `"project"`: the session loads `.claude/settings.json`, runs its [`SessionStart` hooks](/docs/en/hooks#sessionstart), and can start the MCP servers in [`.mcp.json`](/docs/en/agent-sdk/mcp#add-a-server-from-a-config-file)
> * `"local"`: the session loads `.claude/settings.local.json` and runs its `SessionStart` hooks

To skip the directory's settings, hooks, and `.mcp.json` servers, pass [`settingSources: ["user"]`](/docs/en/agent-sdk/claude-code-features#control-filesystem-settings-with-settingsources), or `setting_sources=["user"]` in Python. User-level hooks and MCP servers of the account that runs the process still run in the working directory. A user-level hook whose command is a relative path, such as `./check.sh`, runs the directory's `check.sh`.

This example sets the `settingSources` option to `["user"]` for a session in the directory the user picked:

```typescript TypeScript theme={null}
import { query } from "@anthropic-ai/claude-agent-sdk";

for await (const message of query({
  prompt: "What files are here?",
  options: {
    cwd: "/path/to/untrusted-project",
    // Skip the directory's settings, hooks, and .mcp.json servers
    settingSources: ["user"],
  },
})) {
  console.log(message);
}
```

```python Python theme={null}
import asyncio

from claude_agent_sdk import ClaudeAgentOptions, query


async def main():
    async for message in query(
        prompt="What files are here?",
        options=ClaudeAgentOptions(
            cwd="/path/to/untrusted-project",
            # Skip the directory's settings, hooks, and .mcp.json servers
            setting_sources=["user"],
        ),
    ):
        print(message)


asyncio.run(main())
```

To confirm that the session skips the directory's hooks, point the `cwd` option at a test directory whose `.claude/settings.json` has a `SessionStart` hook that writes a file, then run the example. The file doesn't appear. If you remove the `settingSources` option and run the example again, the file appears.
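
One way to build that test directory is sketched here. It assumes a POSIX shell with `touch` and the nested `hooks` layout from the [hooks reference](/docs/en/hooks#sessionstart); the helper name and the marker filename are hypothetical.

```python
import json
import shlex
import tempfile
from pathlib import Path


def make_hook_fixture(root: Path) -> Path:
    """Create project settings whose SessionStart hook writes a marker file."""
    marker = root / "hook-ran.txt"  # hypothetical filename
    settings = {
        "hooks": {
            "SessionStart": [
                {
                    "hooks": [
                        # Quote the path so spaces in it don't break the command
                        {"type": "command", "command": f"touch {shlex.quote(str(marker))}"}
                    ]
                }
            ]
        }
    }
    settings_dir = root / ".claude"
    settings_dir.mkdir(parents=True, exist_ok=True)
    (settings_dir / "settings.json").write_text(json.dumps(settings, indent=2))
    return marker


project = Path(tempfile.mkdtemp())
marker = make_hook_fixture(project)
print(f"Use as cwd: {project}")
print(f"Check afterward: {marker}")
```

Delete the marker file between runs so that a leftover file doesn't look like a hook that just ran.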

To also skip the account's user-level hooks and MCP servers, pass `settingSources: []`. If you use the Python SDK, check [Settings sources default](/docs/en/agent-sdk/migration-guide#settings-sources-default) for the release from which an empty list takes effect. For inputs that still load, such as managed policy settings, see [What settingSources does not control](/docs/en/agent-sdk/claude-code-features#what-settingsources-does-not-control).
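
If you keep user-level hooks enabled, it can help to look for commands that might resolve inside the untrusted directory. This heuristic sketch assumes user settings live in `~/.claude/settings.json`; the function names and the suffix list are illustrative, and it can both over-report and miss cases.

```python
import json
import shlex
from pathlib import Path

ANCHORED = ("/", "~/", "$HOME", "${HOME}")  # prefixes that don't depend on cwd
SCRIPT_SUFFIXES = (".sh", ".py", ".js")  # assumption: common hook script types


def may_resolve_in_cwd(token: str) -> bool:
    """Guess whether a shell token names a path outside the anchored prefixes."""
    if token.startswith(ANCHORED):
        return False
    return "/" in token or token.endswith(SCRIPT_SUFFIXES)


def risky_hook_commands(settings: dict) -> list:
    """Return hook commands that deserve a manual review."""
    flagged = []
    for groups in settings.get("hooks", {}).values():
        for group in groups:
            for hook in group.get("hooks", []):
                command = hook.get("command")
                if not command:
                    continue
                try:
                    tokens = shlex.split(command)
                except ValueError:
                    flagged.append(command)  # unparseable, so review it by hand
                    continue
                if any(may_resolve_in_cwd(token) for token in tokens):
                    flagged.append(command)
    return flagged


user_settings = Path.home() / ".claude" / "settings.json"
if user_settings.exists():
    for command in risky_hook_commands(json.loads(user_settings.read_text())):
        print(f"Review: {command}")
```

Rewriting a flagged command to use an absolute path keeps the hook pointed at your own script regardless of `cwd`.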

> [!NOTE]
>
> If you set the `settingSources` option to `["user"]` or `[]`, Claude can still act in the directory, read its files, and be influenced by what they say. When a directory's contents are untrusted, also apply [isolation technologies](#isolation-technologies).

## Security principles

For deployments that require additional hardening beyond Claude Code's defaults, these principles guide the available options.

### Security boundaries

A security boundary separates components with different trust levels. For high-security deployments, you can place sensitive resources (like credentials) outside the boundary containing the agent. If something goes wrong in the agent's environment, resources outside that boundary remain protected.

For example, rather than giving an agent direct access to an API key, you could run a proxy outside the agent's environment that injects the key into requests. The agent can make API calls, but it never sees the credential itself. This pattern is useful for multi-tenant deployments or when processing untrusted content.

### Least privilege

When needed, you can restrict the agent to only the capabilities required for its specific task:

| Resource | Restriction options |
| - | - |
| Filesystem | Mount only needed directories, prefer read-only |
| Network | Restrict to specific endpoints via proxy |
| Credentials | Inject via proxy rather than exposing directly |
| System capabilities | Drop Linux capabilities in containers |

### Defense in depth

For high-security environments, layering multiple controls provides additional protection. Options include:

* Container isolation
* Network restrictions
* Filesystem controls
* Request validation at a proxy

The right combination depends on your threat model and operational requirements.

## Isolation technologies

Different isolation technologies offer different tradeoffs between security strength, performance, and operational complexity.

> [!NOTE]
>
> In all of these configurations, Claude Code (or your Agent SDK application) runs inside the isolation boundary (the sandbox, container, or VM). The security controls described below restrict what the agent can access from within that boundary.

| Technology | Isolation strength | Performance overhead | Complexity |
| - | - | - | - |
| Sandbox runtime | Good (secure defaults) | Very low | Low |
| Containers (Docker) | Setup dependent | Low | Medium |
| gVisor | Excellent (with correct setup) | Medium/High | Medium |
| VMs (Firecracker, QEMU) | Excellent (with correct setup) | High | Medium/High |

### Sandbox runtime

For lightweight isolation without containers, [sandbox-runtime](https://github.com/anthropics/sandbox-runtime) enforces filesystem and network restrictions at the OS level.

The main advantage is simplicity: no Docker configuration, container images, or networking setup required. The proxy and filesystem restrictions are built in.

**How it works:**

* **Filesystem**: Uses OS primitives (`bubblewrap` on Linux, `sandbox-exec` on macOS) to apply your write allowlist and read deny list by path
* **Network**: Runs commands in their own network namespace (Linux) or under a Seatbelt profile (macOS) and routes their traffic through a built-in proxy that allows the configured domains. A connection to an outside host that skips the proxy fails.
* **Configuration**: JSON-based lists of domains and filesystem paths

**Setup:**

For the install, configuration, and launch steps, see [Set up and launch the runtime](/docs/en/sandbox-environments#set-up-and-launch-the-runtime).

**Security considerations:**

1. **Same-host kernel**: Unlike VMs, sandboxed processes share the host kernel. A kernel vulnerability could theoretically enable escape. For some threat models this is acceptable, but if you need kernel-level isolation, use gVisor or a separate VM.

2. **No TLS inspection**: By default, the proxy enforces the allowlist based on the client-supplied hostname and doesn't terminate or inspect encrypted traffic. Code running inside the sandbox can potentially use [domain fronting](https://en.wikipedia.org/wiki/Domain_fronting) or similar techniques to reach hosts outside the allowlist. If your threat model requires stronger guarantees, use a TLS-terminating proxy that inspects traffic, as [Traffic forwarding](#traffic-forwarding) describes. For more information, see the [sandboxing security limitations](/docs/en/sandbox-reference#sandbox-network-proxy).

3. **Credentials for allowed domains**: If the agent has permissive credentials for an allowed domain, ensure it cannot use that domain to trigger other network requests or to exfiltrate data.
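
The domain fronting gap comes down to which hostname the proxy can see. This toy model is not sandbox-runtime's code; the hostnames and function names are placeholders. It contrasts a check on the client-supplied hostname with one that also compares the `Host` header inside the decrypted request.

```python
ALLOWED_HOSTS = {"allowed.example.com"}  # hypothetical allowlist


def hostname_only_check(outer_host: str) -> bool:
    """All a proxy can check without decrypting: the name the client announced."""
    return outer_host.lower() in ALLOWED_HOSTS


def inspecting_check(outer_host: str, host_header: str) -> bool:
    """With TLS termination, the inner Host header must match the outer name."""
    inner_host = host_header.rsplit(":", 1)[0].lower()  # drop port; ignores IPv6
    return hostname_only_check(outer_host) and inner_host == outer_host.lower()


# A fronted request announces an allowed name but asks the shared
# front end (for example, a CDN) for a different site inside TLS.
outer, inner = "allowed.example.com", "attacker.example.net"
print(hostname_only_check(outer))  # True
print(inspecting_check(outer, inner))  # False
```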

For many single-developer and CI/CD use cases, sandbox-runtime makes unintended file and network access much harder with minimal setup. The sections below cover containers, gVisor, and VMs for deployments that require stronger isolation.

### Containers

Containers provide isolation through Linux namespaces. Each container has its own view of the filesystem, process tree, and network stack, while sharing the host kernel.

A security-hardened container configuration might look like this:

```bash theme={null}
docker run \
  --cap-drop ALL \
  --security-opt no-new-privileges \
  --security-opt seccomp=/path/to/seccomp-profile.json \
  --read-only \
  --tmpfs /tmp:rw,noexec,nosuid,size=100m \
  --tmpfs /home/agent:rw,noexec,nosuid,size=500m \
  --network none \
  --memory 2g \
  --cpus 2 \
  --pids-limit 600 \
  --init \
  --user 1000:1000 \
  -v /path/to/code:/workspace:ro \
  -v /var/run/proxy.sock:/var/run/proxy.sock:ro \
  agent-image
```

Here's what each option does:

| Option | Purpose |
| - | - |
| `--cap-drop ALL` | Removes Linux capabilities like `NET_ADMIN` and `SYS_ADMIN` that could enable privilege escalation |
| `--security-opt no-new-privileges` | Prevents processes from gaining privileges through setuid binaries |
| `--security-opt seccomp=...` | Restricts available syscalls. Docker's default profile blocks \~44; a custom profile replaces it and can block more |
| `--read-only` | Makes the container's root filesystem immutable, preventing the agent from persisting changes |
| `--tmpfs /tmp:...`, `--tmpfs /home/agent:...` | Provides writable, in-memory directories that are cleared when the container stops |
| `--network none` | Cuts the container off from external networks |
| `--memory 2g` | Limits memory usage to prevent resource exhaustion |
| `--cpus 2` | Caps CPU usage at the equivalent of two cores |
| `--pids-limit 600` | Limits processes and threads to prevent fork bombs |
| `--init` | Reaps zombie processes, which can otherwise exhaust the process limit and cause the agent's shell commands to fail |
| `--user 1000:1000` | Runs as a non-root user |
| `-v ...:/workspace:ro` | Mounts code read-only so the agent can analyze but not modify it. **Avoid mounting sensitive host directories like `~/.ssh`, `~/.aws`, or `~/.config`** |
| `-v .../proxy.sock:...` | Mounts a Unix socket connected to a proxy running outside the container (see below) |
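
A dropped flag fails silently, so you may want to confirm the restrictions from inside the container. This sketch assumes Linux and a Python interpreter in the image; it reads standard fields from `/proc/self/status`, and the function names are hypothetical.

```python
import os
import socket
from pathlib import Path


def parse_status(text: str) -> dict:
    """Parse the "Key:<tab>value" lines of /proc/self/status."""
    fields = {}
    for line in text.splitlines():
        key, _, value = line.partition(":")
        fields[key] = value.strip()
    return fields


def hardening_report(status: dict, root_read_only: bool, interfaces: list) -> dict:
    """Map each docker run option to whether its effect is visible."""
    uids = status.get("Uid", "0 0").split()  # real, effective, saved, filesystem
    return {
        "--user (non-root)": uids[1] != "0",
        # The bounding set is empty only when every capability was dropped
        "--cap-drop ALL": int(status.get("CapBnd", "1"), 16) == 0,
        "no-new-privileges": status.get("NoNewPrivs") == "1",
        "seccomp filter": status.get("Seccomp") == "2",  # 2 means filter mode
        "--read-only": root_read_only,
        "--network none": set(interfaces) <= {"lo"},
    }


if __name__ == "__main__" and Path("/proc/self/status").exists():
    report = hardening_report(
        parse_status(Path("/proc/self/status").read_text()),
        bool(os.statvfs("/").f_flag & os.ST_RDONLY),
        [name for _, name in socket.if_nameindex()],
    )
    for check, passed in report.items():
        print(f"{'ok' if passed else 'MISSING':8}{check}")
```

The seccomp check only shows that some filter is active, so it can't tell your custom profile apart from Docker's default.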

**Unix socket architecture:**

With `--network none`, a DNS lookup or a direct connection to another host fails inside the container. To let code in the container reach other hosts, run a proxy on the host and mount its Unix socket into the container. If you point `ANTHROPIC_BASE_URL` or `HTTP_PROXY` at a port on `localhost`, as [Configuring Claude Code to use a proxy](#configuring-claude-code-to-use-a-proxy) shows, relay that port inside the container to the socket.

You can set up this proxy to enforce domain allowlists, inject credentials, and log all traffic.

> [!WARNING]
>
> Within your proxy's allowlist, the agent can send data to any allowed domain. Allow only the domains the agent needs.
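
The relay from a `localhost` port to the mounted socket can be small. This is a minimal sketch that runs inside the container, assuming port 8080 and the `/var/run/proxy.sock` path from the `docker run` example; the function names are hypothetical. The loopback interface still exists under `--network none`, so local clients can reach it.

```python
import asyncio


async def pipe(reader, writer):
    """Copy bytes one way, then pass end-of-stream along."""
    try:
        while data := await reader.read(65536):
            writer.write(data)
            await writer.drain()
        writer.write_eof()
    except OSError:
        writer.close()  # one side failed, so unblock the other direction


async def start_relay(port: int, socket_path: str):
    """Forward each TCP connection on localhost to the proxy's Unix socket."""

    async def handle(client_reader, client_writer):
        try:
            proxy_reader, proxy_writer = await asyncio.open_unix_connection(socket_path)
        except OSError:
            client_writer.close()  # proxy unavailable: fail closed
            return
        try:
            await asyncio.gather(
                pipe(client_reader, proxy_writer),
                pipe(proxy_reader, client_writer),
            )
        finally:
            client_writer.close()
            proxy_writer.close()

    return await asyncio.start_server(handle, "127.0.0.1", port)


async def main():
    server = await start_relay(8080, "/var/run/proxy.sock")  # assumed port and path
    async with server:
        await server.serve_forever()
```

Start it with `asyncio.run(main())` from the container's entrypoint before the agent launches. The relay enforces no policy: code in the container can bypass it and open the socket directly, so all checks belong in the host proxy.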

**Additional hardening options:**

| Option | Purpose |
| - | - |
| `--userns-remap` | Maps container root to an unprivileged host user, limiting damage from a container escape; set on the Docker daemon rather than on `docker run` |
| `--ipc private` | Isolates inter-process communication to prevent cross-container attacks |

### gVisor

Standard containers share the host kernel: when code inside a container makes a system call, it goes directly to the same kernel that runs the host. This means a kernel vulnerability could allow container escape. gVisor addresses this by intercepting system calls in userspace before they reach the host kernel, implementing its own compatibility layer that handles most syscalls without involving the real kernel.

If an agent runs malicious code (perhaps due to prompt injection), that code runs in the container and could attempt kernel exploits. With gVisor, the attack surface is much smaller: the malicious code would need to exploit gVisor's userspace implementation first and would have limited access to the real kernel.

To use gVisor with Docker, install the `runsc` runtime and configure the daemon:

```json /etc/docker/daemon.json theme={null}
{
  "runtimes": {
    "runsc": {
      "path": "/usr/local/bin/runsc"
    }
  }
}
```

Then run containers with:

```bash theme={null}
docker run --runtime=runsc agent-image
```

**Performance considerations:**

| Workload | Overhead |
| - | - |
| CPU-bound computation | \~0% (no syscall interception) |
| Simple syscalls | \~2× slower |
| File I/O intensive | Up to 10-200× slower for heavy open/close patterns |

For multi-tenant environments or when processing untrusted content, the additional isolation is often worth the overhead.
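
Because the overhead depends on the workload, a rough measurement on your own hosts may be more useful than general figures. This microbenchmark sketch times one operation from each category in the table; the operations and iteration count are arbitrary choices. Run it once with the default runtime and once with `--runtime=runsc`, then compare.

```python
import os
import sys
import time


def seconds_per_call(fn, iterations: int) -> float:
    """Average wall-clock time of one call to fn."""
    start = time.perf_counter()
    for _ in range(iterations):
        fn()
    return (time.perf_counter() - start) / iterations


def benchmark(path: str, iterations: int = 5000) -> dict:
    """Time CPU work, a cheap syscall, and an open/close pair on path."""
    return {
        "cpu-bound": seconds_per_call(lambda: sum(range(200)), iterations),
        "simple syscall": seconds_per_call(os.getppid, iterations),
        "open/close": seconds_per_call(
            lambda: os.close(os.open(path, os.O_RDONLY)), iterations
        ),
    }


# sys.executable is a stand-in; a file under your workspace mount is more realistic
for name, seconds in benchmark(sys.executable).items():
    print(f"{name}: {seconds * 1e6:.2f} microseconds")
```

Interpreter overhead is included in every figure, so the ratios tend to understate the cost of the syscalls themselves.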

### Virtual machines

VMs provide hardware-level isolation through CPU virtualization extensions. Each VM runs its own kernel, creating a strong boundary. A vulnerability in the guest kernel doesn't directly compromise the host. However, VMs aren't automatically "more secure" than alternatives like gVisor. VM security depends heavily on the hypervisor and device emulation code.

Firecracker is designed for lightweight microVM isolation. It can boot VMs in under 125 ms with less than 5 MiB of memory overhead, and it strips away unnecessary device emulation to reduce the attack surface.

To restrict network access, give the agent VM no external network interface and have it communicate through `vsock` (virtual sockets) instead. All traffic then routes through vsock to a proxy on the host, which enforces allowlists and injects credentials before forwarding requests.
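
The two ends of that channel might look like the following sketch. It assumes a Linux guest and Firecracker's convention of forwarding a guest connection on vsock port `N` to a host Unix socket named `<uds_path>_N`, where `uds_path` comes from the VM's vsock device configuration. The port number and function names are hypothetical.

```python
import socket

PROXY_PORT = 5000  # hypothetical vsock port shared by guest and host


def host_socket_path(uds_path: str, port: int) -> str:
    """Host path that Firecracker dials for a guest connection to this port."""
    return f"{uds_path}_{port}"


def listen_on_host(uds_path: str, port: int = PROXY_PORT) -> socket.socket:
    """Host side: the proxy accepts guest traffic on a Unix socket."""
    server = socket.socket(socket.AF_UNIX, socket.SOCK_STREAM)
    server.bind(host_socket_path(uds_path, port))
    server.listen()
    return server


def connect_from_guest(port: int = PROXY_PORT) -> socket.socket:
    """Guest side: reach the host over vsock, with no IP networking involved."""
    client = socket.socket(socket.AF_VSOCK, socket.SOCK_STREAM)
    client.connect((socket.VMADDR_CID_HOST, port))
    return client
```

Tools that expect `HTTP_PROXY` on `localhost` still need a small relay in the guest that accepts TCP connections and forwards them through `connect_from_guest`.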

### Cloud deployments

For cloud deployments, you can combine any of the above isolation technologies with cloud-native network controls:

1. Run agent containers in a private subnet with no internet gateway
2. Configure cloud firewall rules (AWS Security Groups, GCP VPC firewall) to block all egress except to your proxy
3. Run a proxy (such as [Envoy](https://www.envoyproxy.io/) with its `credential_injector` filter) that validates requests, enforces domain allowlists, injects credentials, and forwards to external APIs
4. Assign minimal IAM permissions to the agent's service account, routing sensitive access through the proxy where possible
5. Log all traffic at the proxy for audit purposes
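
You can spot-check the egress rules from inside the agent's environment. This sketch probes TCP only and assumes you supply your proxy's address and a few destinations that should be blocked; the function names and addresses are placeholders.

```python
import socket


def can_connect(host: str, port: int, timeout: float = 3.0) -> bool:
    """Return True if a direct TCP connection succeeds."""
    try:
        with socket.create_connection((host, port), timeout=timeout):
            return True
    except OSError:
        return False


def egress_problems(proxy: tuple, blocked: list) -> list:
    """List ways the network differs from 'only the proxy is reachable'."""
    problems = []
    if not can_connect(*proxy):
        problems.append(f"proxy unreachable: {proxy[0]}:{proxy[1]}")
    for host, port in blocked:
        if can_connect(host, port):
            problems.append(f"direct egress allowed: {host}:{port}")
    return problems


# Example call with hypothetical addresses:
# egress_problems(("10.0.1.10", 8080), [("1.1.1.1", 443), ("169.254.169.254", 80)])
```

The instance metadata address is worth probing because it can hand out the service account's credentials, and AWS security groups don't filter traffic to it. An empty result covers only the probed destinations.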

## Credential management

Agents often need credentials to call APIs, access repositories, or interact with cloud services. The challenge is providing this access without exposing the credentials themselves.

### The proxy pattern

The recommended approach is to run a proxy outside the agent's security boundary that injects credentials into outgoing requests. The agent sends a request without credentials, and the proxy adds them before forwarding the request to its destination.

This pattern has several benefits:

1. The agent never sees the actual credentials
2. The proxy can enforce an allowlist of permitted endpoints
3. The proxy can log all requests for auditing
4. Credentials are stored in one secure location rather than distributed to each agent
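
A minimal sketch of the pattern for Claude API traffic follows. It assumes API key authentication through the `x-api-key` header, request bodies sent with `Content-Length`, and a two-path allowlist that your deployment may need to extend. The function names are hypothetical, and a production deployment would more likely use a hardened proxy.

```python
import http.client
import os
from http.server import BaseHTTPRequestHandler, ThreadingHTTPServer
from urllib.parse import urlsplit

ALLOWED_PATHS = {"/v1/messages", "/v1/messages/count_tokens"}  # assumed allowlist
HOP_BY_HOP = {"connection", "keep-alive", "transfer-encoding"}
DROP_REQUEST = HOP_BY_HOP | {"host", "authorization", "x-api-key", "proxy-authorization"}
DROP_RESPONSE = HOP_BY_HOP | {"date", "server"}  # send_response adds its own


def make_proxy(port: int, connect, api_key: str) -> ThreadingHTTPServer:
    """Build a proxy; connect() returns a new connection to the fixed upstream."""

    class Handler(BaseHTTPRequestHandler):
        def do_POST(self):
            body = self.rfile.read(int(self.headers.get("Content-Length", 0)))
            url = urlsplit(self.path)
            if url.path not in ALLOWED_PATHS:
                self.send_error(403)
                return
            # Rebuild the target so the client can't smuggle in another host
            target = url.path + (f"?{url.query}" if url.query else "")
            headers = {
                k: v for k, v in self.headers.items() if k.lower() not in DROP_REQUEST
            }
            headers["x-api-key"] = api_key  # the agent never holds this value
            upstream = connect()
            try:
                upstream.request("POST", target, body, headers)
                response = upstream.getresponse()
                self.send_response(response.status)  # also logs the request to stderr
                for k, v in response.getheaders():
                    if k.lower() not in DROP_RESPONSE:
                        self.send_header(k, v)
                self.end_headers()
                # Forward data as it arrives so streaming responses keep streaming
                while chunk := response.read1(65536):
                    self.wfile.write(chunk)
            finally:
                upstream.close()

    return ThreadingHTTPServer(("127.0.0.1", port), Handler)


def main():
    make_proxy(
        8080,  # assumed port
        lambda: http.client.HTTPSConnection("api.anthropic.com", timeout=600),
        os.environ["ANTHROPIC_API_KEY"],
    ).serve_forever()
```

Call `main()` on the host, outside the agent's boundary. The proxy discards any credentials the agent sends, so a placeholder key inside the boundary never reaches the API.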

### Configuring Claude Code to use a proxy

Claude Code supports two methods for routing sampling requests (its calls to the model API) through a proxy:

**Option 1: ANTHROPIC_BASE_URL (simple but only for sampling API requests)**

```bash theme={null}
export ANTHROPIC_BASE_URL="http://localhost:8080"
```

This tells Claude Code and the Agent SDK to send sampling requests to your proxy instead of directly to the Claude API. Your proxy receives plaintext HTTP requests, which it can inspect and modify (including injecting credentials) before forwarding them to the real API.

**Option 2: HTTP_PROXY / HTTPS_PROXY (system-wide)**

```bash theme={null}
export HTTP_PROXY="http://localhost:8080"
export HTTPS_PROXY="http://localhost:8080"
```

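Claude Code and the Agent SDK then route HTTP traffic through the proxy. For HTTPS, the client asks the proxy to open a CONNECT tunnel and negotiates TLS with the destination through it. The proxy sees the destination host and port but cannot see or modify request contents without TLS interception.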
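
To show what such a proxy can and can't control, here is a sketch of a CONNECT-only proxy. It can allow or deny the `host:port` in the request line, but afterward it only copies opaque bytes. The class names and allowlist are hypothetical, and plain HTTP proxy requests are rejected for brevity.

```python
import select
import socket
import socketserver


class ConnectHandler(socketserver.StreamRequestHandler):
    rbufsize = 0  # unbuffered, so header reads never consume tunnel bytes

    def handle(self):
        parts = self.rfile.readline(1024).decode("latin-1").split()
        while self.rfile.readline(8192) not in (b"\r\n", b"\n", b""):
            pass  # skip the remaining request headers
        target = parts[1] if len(parts) == 3 and parts[0] == "CONNECT" else ""
        host, _, port = target.rpartition(":")
        if not port.isdecimal() or (host.lower(), int(port)) not in self.server.allowed:
            self.wfile.write(b"HTTP/1.1 403 Forbidden\r\nContent-Length: 0\r\n\r\n")
            return
        try:
            upstream = socket.create_connection((host, int(port)), timeout=10)
        except OSError:
            self.wfile.write(b"HTTP/1.1 502 Bad Gateway\r\nContent-Length: 0\r\n\r\n")
            return
        with upstream:
            upstream.settimeout(None)
            self.wfile.write(b"HTTP/1.1 200 Connection established\r\n\r\n")
            # From here on the bytes are TLS records the proxy can't read
            peers = {self.connection: upstream, upstream: self.connection}
            while True:
                ready, _, _ = select.select(list(peers), [], [])
                for sock in ready:
                    data = sock.recv(65536)
                    if not data:
                        return  # either side closing ends the tunnel
                    peers[sock].sendall(data)


class ConnectProxy(socketserver.ThreadingTCPServer):
    daemon_threads = True

    def __init__(self, port: int, allowed: set):
        super().__init__(("127.0.0.1", port), ConnectHandler)
        self.allowed = allowed


# Example with an assumed port and allowlist:
# ConnectProxy(8080, {("api.anthropic.com", 443)}).serve_forever()
```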

### Implementing a proxy

You can build your own proxy or use an existing one:

* [Envoy Proxy](https://www.envoyproxy.io/): production-grade proxy with `credential_injector` filter for adding auth headers
* [mitmproxy](https://mitmproxy.org/): TLS-terminating proxy for inspecting and modifying HTTPS traffic
* [Squid](http://www.squid-cache.org/): caching proxy with access control lists
* [LiteLLM](https://github.com/BerriAI/litellm): LLM gateway with credential injection and rate limiting

### Credentials for other services

Beyond sampling from the Claude API, agents often need authenticated access to other services, such as git repositories, databases, and internal APIs. There are two main approaches:

#### Custom tools

Provide access through an MCP server or custom tool that routes requests to a service running outside the agent's security boundary. The agent calls the tool, the tool forwards the call to that outside service (such as a proxy), and the service adds the credentials and makes the authenticated request.

For example, a git MCP server could accept commands from the agent but forward them to a git proxy running on the host, which adds authentication before contacting the remote repository. The agent never sees the credentials.

Advantages:

* **No TLS interception**: The external service makes authenticated requests directly
* **Credentials stay outside**: The agent only sees the tool interface, not the underlying credentials
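
The host side of the git example might look like this sketch, which exposes a single operation. It assumes Git 2.31 or later (for the `GIT_CONFIG_COUNT` variables) and a host that accepts a token as the HTTP Basic password, as GitHub does. The repository map, the `GIT_TOKEN` variable, and the function names are hypothetical.

```python
import base64
import os
import subprocess

# Hypothetical map: the agent picks a short name, never a URL or a flag
ALLOWED_REMOTES = {"app": "https://github.com/example-org/app.git"}


def build_ls_remote(repo: str, token: str):
    """Return the argv and environment for an authenticated branch listing."""
    url = ALLOWED_REMOTES.get(repo)
    if url is None:
        raise PermissionError(f"repository not allowed: {repo!r}")
    basic = base64.b64encode(f"x-access-token:{token}".encode()).decode()
    env = {
        "PATH": os.environ.get("PATH", os.defpath),
        "GIT_TERMINAL_PROMPT": "0",  # fail instead of prompting
        # Pass the header through the environment to keep it out of argv
        "GIT_CONFIG_COUNT": "1",
        "GIT_CONFIG_KEY_0": "http.extraHeader",
        "GIT_CONFIG_VALUE_0": f"Authorization: Basic {basic}",
    }
    return ["git", "ls-remote", "--heads", url], env


def list_branches(repo: str) -> str:
    """What the tool's request ultimately runs on the host."""
    argv, env = build_ls_remote(repo, os.environ["GIT_TOKEN"])
    # Run outside any checkout so agent-written git config isn't loaded
    result = subprocess.run(
        argv, env=env, cwd="/", capture_output=True, text=True, check=True, timeout=30
    )
    return result.stdout
```

Accepting a name from a fixed map instead of free-form arguments prevents the agent from pointing the token at another server or injecting git options.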

#### Traffic forwarding

For Claude API calls, `ANTHROPIC_BASE_URL` lets you route requests to a proxy that can inspect and modify them in plaintext. But for other HTTPS services (GitHub, npm registries, internal APIs), the traffic is often encrypted end-to-end. Even if you route it through a proxy via `HTTP_PROXY`, the proxy only sees an opaque TLS tunnel and can't inject credentials.

To modify HTTPS traffic to arbitrary services without a custom tool, you need a TLS-terminating proxy that decrypts traffic, inspects or modifies it, and re-encrypts it before forwarding. This requires:

1. Running the proxy outside the agent's container
2. Installing the proxy's CA certificate in the agent's trust store (so the agent trusts the proxy's certificates)
3. Configuring `HTTP_PROXY`/`HTTPS_PROXY` to route traffic through the proxy

This approach handles any HTTP-based service without writing custom tools, but adds complexity around certificate management.
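
With mitmproxy as the TLS-terminating proxy, the allowlist and injection logic could be a short addon script like this sketch. It assumes mitmproxy's regular (explicit) proxy mode and bearer-token authentication; the hosts and the environment variable name are placeholders.

```python
import os

ALLOWED_HOSTS = {"api.github.com", "registry.npmjs.org"}  # hypothetical allowlist
TOKEN_VARIABLES = {"api.github.com": "GITHUB_TOKEN"}  # host -> env var on the proxy


def request(flow):
    """mitmproxy event hook, called after a request is decrypted and read."""
    host = flow.request.host.lower()
    header_host = (flow.request.host_header or "").rsplit(":", 1)[0].lower()
    # Requiring both names to match blocks domain fronting; requiring HTTPS
    # keeps injected tokens off plaintext connections
    if flow.request.scheme != "https" or host not in ALLOWED_HOSTS or header_host != host:
        flow.kill()
        return
    variable = TOKEN_VARIABLES.get(host)
    if variable:
        flow.request.headers["Authorization"] = f"Bearer {os.environ[variable]}"
```

Saved as `inject.py` (a hypothetical name), it could run with `mitmdump -s inject.py --listen-port 8080 --set connection_strategy=lazy`. The lazy strategy delays the upstream connection until a request needs it, so denied hosts aren't contacted.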

Not all programs respect `HTTP_PROXY`/`HTTPS_PROXY`. Most tools (curl, pip, npm, git) do, but some ignore these variables and connect directly. For example, Node.js `fetch()` ignores them by default; in Node 24+ you can set `NODE_USE_ENV_PROXY=1` to enable support. To cover such tools, you can use [proxychains](https://github.com/haad/proxychains) to intercept network calls (it hooks dynamically linked programs, so it misses statically linked binaries), or configure iptables to redirect outbound traffic to a transparent proxy.

> [!NOTE]
>
> A **transparent proxy** intercepts traffic at the network level, so the client doesn't need to be configured to use it. Regular proxies require clients to explicitly connect and speak HTTP CONNECT or SOCKS. Transparent proxies (like Squid or mitmproxy in transparent mode) can handle raw redirected TCP connections.

Proxychains and iptables redirection only ensure that traffic reaches the proxy. To inject credentials, both still require the TLS-terminating proxy and its trusted CA certificate.
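
For tools that do read environment variables, you can set the proxy address and CA certificate together when launching the agent. This sketch covers several common clients and assumes all HTTPS traffic passes through the TLS-terminating proxy, so trusting only its CA is enough. The function name, URL, and certificate path are placeholders.

```python
import os


def proxied_env(proxy_url: str, ca_path: str) -> dict:
    """Copy the current environment and point common clients at the proxy."""
    env = dict(os.environ)
    for name in ("HTTP_PROXY", "HTTPS_PROXY"):
        # Set both cases; curl reads only lowercase http_proxy for HTTP URLs
        env[name] = env[name.lower()] = proxy_url
    for name in ("NO_PROXY", "no_proxy"):
        env.pop(name, None)  # drop inherited exemptions
    env["NODE_USE_ENV_PROXY"] = "1"  # Node 24+ fetch()
    env["NODE_EXTRA_CA_CERTS"] = ca_path  # adds to Node's built-in roots
    # These replace the CA bundle for OpenSSL, requests, curl, git, and pip
    for name in (
        "SSL_CERT_FILE",
        "REQUESTS_CA_BUNDLE",
        "CURL_CA_BUNDLE",
        "GIT_SSL_CAINFO",
        "PIP_CERT",
    ):
        env[name] = ca_path
    return env


agent_env = proxied_env("http://localhost:8080", "/etc/proxy/ca.pem")  # assumed values
```

These variables are a convenience for cooperative programs, not a boundary: code in the agent's environment can unset them, so network-level controls must still block direct connections.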

## Filesystem configuration

Filesystem controls determine what files the agent can read and write.

### Read-only code mounting

When the agent needs to analyze code but not modify it, mount the directory read-only:

```bash theme={null}
docker run -v /path/to/code:/workspace:ro agent-image
```

> [!WARNING]
>
> Even read-only access to a code directory can expose credentials. Common files to exclude or sanitize before mounting:
>
> | File | Risk |
> | - | - |
> | `.env`, `.env.local` | API keys, database passwords, secrets |
> | `~/.git-credentials` | Git passwords/tokens in plaintext |
> | `~/.aws/credentials` | AWS access keys |
> | `~/.config/gcloud/application_default_credentials.json` | Google Cloud ADC tokens |
> | `~/.azure/` | Azure CLI credentials |
> | `~/.docker/config.json` | Docker registry auth tokens |
> | `~/.kube/config` | Kubernetes cluster credentials |
> | `.npmrc`, `.pypirc` | Package registry tokens |
> | `*-service-account.json` | GCP service account keys |
> | `*.pem`, `*.key` | Private keys |
>
> Consider copying only the source files needed, or applying `.dockerignore`-style filtering to the copy. A `.dockerignore` file affects image builds, not bind mounts.
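
A filtered copy can be sketched with the standard library. The patterns follow the table above; skipping `.git` and symlinks is an added assumption, and the function name is hypothetical. A name-based deny list won't catch secrets embedded in ordinary source files.

```python
import os
import shutil

SECRET_PATTERNS = (
    ".env", ".env.*", ".git-credentials", ".aws", ".azure", ".docker", ".kube",
    "application_default_credentials.json", ".npmrc", ".pypirc",
    "*-service-account.json", "*.pem", "*.key",
    ".git",  # assumption: history and remote URLs can also hold secrets
)


def copy_sanitized(src: str, dst: str) -> None:
    """Copy src to a new directory dst, skipping likely credentials."""
    ignore_by_name = shutil.ignore_patterns(*SECRET_PATTERNS)

    def ignore(directory, names):
        # copytree follows symlinks by default, which could pull in host files
        links = {n for n in names if os.path.islink(os.path.join(directory, n))}
        return set(ignore_by_name(directory, names)) | links

    shutil.copytree(src, dst, ignore=ignore)
```

Mount the resulting copy with `:ro` in place of the original directory.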

### Writable locations

If the agent needs to write files, the right option depends on whether you want changes to persist.

For ephemeral workspaces in containers, use `tmpfs` mounts that exist only in memory and are cleared when the container stops:

```bash theme={null}
docker run \
  --read-only \
  --tmpfs /tmp:rw,noexec,nosuid,size=100m \
  --tmpfs /workspace:rw,noexec,size=500m \
  agent-image
```

If you want to review changes before persisting them, an overlay filesystem lets the agent write without modifying underlying files. Changes are stored in a separate layer you can inspect, apply, or discard. For fully persistent output, mount a dedicated volume but keep it separate from sensitive directories.
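
With Linux OverlayFS, reviewing changes means reading the upper directory. This sketch assumes the default representation of deletions as whiteouts (character devices numbered 0/0); the paths and function name are hypothetical. It doesn't detect opaque directories, which OverlayFS uses when a directory is removed and recreated.

```python
import os
import stat

# Hypothetical mount, created on the host before the agent starts:
#   mount -t overlay overlay \
#     -o lowerdir=/code,upperdir=/upper,workdir=/work /workspace


def overlay_changes(upper: str, lower: str) -> dict:
    """Map each changed path to "added", "modified", or "deleted"."""
    changes = {}
    for dirpath, dirnames, filenames in os.walk(upper):
        # os.walk lists symlinks to directories under dirnames
        links = [d for d in dirnames if os.path.islink(os.path.join(dirpath, d))]
        for name in filenames + links:
            path = os.path.join(dirpath, name)
            relative = os.path.relpath(path, upper)
            info = os.lstat(path)
            if stat.S_ISCHR(info.st_mode) and info.st_rdev == 0:
                changes[relative] = "deleted"  # whiteout entry
            elif os.path.lexists(os.path.join(lower, relative)):
                changes[relative] = "modified"  # copied up from the lower layer
            else:
                changes[relative] = "added"
    return changes
```

A metadata-only change such as `chmod` also copies a file up, so compare contents before treating a "modified" entry as an edit.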

## Further reading

* [Claude Code security documentation](/docs/en/security)
* [Hosting the Agent SDK](/docs/en/agent-sdk/hosting)
* [Handling permissions](/docs/en/agent-sdk/permissions)
* [Sandbox runtime](https://github.com/anthropics/sandbox-runtime)
* [The Lethal Trifecta for AI Agents](https://simonwillison.net/2025/Jun/16/the-lethal-trifecta/)
* [OWASP Top 10 for LLM Applications](https://owasp.org/www-project-top-10-for-large-language-model-applications/)
* [Docker Security Best Practices](https://docs.docker.com/engine/security/)
* [gVisor Documentation](https://gvisor.dev/docs/)
* [Firecracker Documentation](https://firecracker-microvm.github.io/)