# Persist sessions to external storage
Source: https://code.claude.com/docs/en/agent-sdk/session-storage

Mirror Agent SDK session transcripts to your own object store, key-value store, or database so other hosts can resume your sessions.

By default, the SDK writes session transcripts to JSONL files under `~/.claude/projects/` on the local filesystem. A `SessionStore` adapter lets you mirror those transcripts to your own backend, such as an object store, a key-value store, or a database, so a session created on one host can be resumed on another host running from a matching working directory.

Common reasons to use a session store:

* **Multi-host deployments.** Serverless functions, autoscaled workers, and CI runners don't share a filesystem. A shared store lets replicas resume each other's sessions.
* **Durability.** Local containers are ephemeral. An external store survives restarts and redeploys.
* **Compliance and audit.** Keep transcripts in storage you already govern, with your own retention rules, encryption, and access controls.

## The `SessionStore` interface

A `SessionStore` is an object with two required methods, `append` and `load`, and four optional methods. The SDK calls `append` to write transcript entries during a query and `load` to read them back for resume.

```typescript TypeScript theme={null}
// Exported from @anthropic-ai/claude-agent-sdk as
// SessionStore, SessionKey, SessionStoreEntry, SessionSummaryEntry.

type SessionKey = {
  projectKey: string;
  sessionId: string;
  subpath?: string;
};

type SessionStore = {
  // Required
  append(key: SessionKey, entries: SessionStoreEntry[]): Promise<void>;
  load(key: SessionKey): Promise<SessionStoreEntry[] | null>;

  // Optional
  listSessions?(
    projectKey: string,
  ): Promise<Array<{ sessionId: string; mtime: number }>>;
  listSessionSummaries?(projectKey: string): Promise<SessionSummaryEntry[]>;
  delete?(key: SessionKey): Promise<void>;
  listSubkeys?(key: {
    projectKey: string;
    sessionId: string;
  }): Promise<string[]>;
};

type SessionSummaryEntry = {
  sessionId: string;
  mtime: number;
  data: Record<string, unknown>;
};
```

```python Python theme={null}
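# Exported from claude_agent_sdk as
# SessionStore, SessionKey, SessionStoreEntry, SessionSummaryEntry.

# Deferred annotations let these signatures name types defined later or elsewhere.
from __future__ import annotations

from typing import Any, NotRequired, Protocol, TypedDict  # NotRequired: Python 3.11+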

class SessionKey(TypedDict):
    project_key: str
    session_id: str
    subpath: NotRequired[str]

class SessionStore(Protocol):
    # Required
    async def append(
        self, key: SessionKey, entries: list[SessionStoreEntry]
    ) -> None: ...
    async def load(self, key: SessionKey) -> list[SessionStoreEntry] | None: ...

    # Optional: omit these methods or raise NotImplementedError
    async def list_sessions(
        self, project_key: str
    ) -> list[SessionStoreListEntry]: ...
    async def list_session_summaries(
        self, project_key: str
    ) -> list[SessionSummaryEntry]: ...
    async def delete(self, key: SessionKey) -> None: ...
    async def list_subkeys(self, key: SessionListSubkeysKey) -> list[str]: ...

class SessionSummaryEntry(TypedDict):
    session_id: str
    mtime: int
    data: dict[str, Any]
```

`SessionKey` addresses one transcript. `projectKey` is a stable, filesystem-safe encoding of the working directory, `sessionId` is the session UUID, and `subpath` is set when the entry belongs to a subagent transcript or sidecar file rather than the main conversation.

Because `projectKey` encodes the working directory, a run that resumes or continues from the store must use a working directory that matches the original run's. In TypeScript, if you set [`CLAUDE_CODE_PROJECT_DIR_NAME`](/docs/en/sessions#name-the-project-directory-yourself) alongside `CLAUDE_CONFIG_DIR` in a query's [`env` option](/docs/en/agent-sdk/typescript#options), the SDK keys that query's entries, and its `resume` and `continue` lookups, by that name instead. Standalone helpers such as `listSessions` and `deleteSession` take no `env` and read the process environment, so set `CLAUDE_CONFIG_DIR` and the same name in the host process environment too. This behavior requires Agent SDK v0.3.234 or later.

Treat `subpath` as an opaque key suffix; it follows the on-disk layout, for example `subagents/agent-<id>`. When `subpath` is undefined the key refers to the main transcript.
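
One way to flatten a `SessionKey` into a single backend key is sketched here. The `storage_key` helper, the `transcripts` prefix, the `main` and `sub` segments, and the sample key values are hypothetical choices for illustration, not a layout the SDK requires.

```python Python theme={null}
from urllib.parse import quote


def storage_key(key: dict[str, str], prefix: str = "transcripts") -> str:
    """Hypothetical helper: map a SessionKey to one backend key string."""
    parts = [prefix, key["project_key"], key["session_id"]]
    subpath = key.get("subpath")
    if subpath is None:
        # No subpath means the main transcript.
        parts.append("main")
    else:
        # Percent-encode the subpath so it stays a single, uninterpreted segment.
        parts += ["sub", quote(subpath, safe="")]
    return "/".join(parts)


# Hypothetical key values.
main_key = {"project_key": "my-project", "session_id": "s1"}
agent_key = {**main_key, "subpath": "subagents/agent-1"}

print(storage_key(main_key))   # transcripts/my-project/s1/main
print(storage_key(agent_key))  # transcripts/my-project/s1/sub/subagents%2Fagent-1
```

Separate `main` and `sub` segments keep a subpath from colliding with the main transcript, and the shared project and session prefix lets you find everything a session owns with one prefix scan.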

| Method | Required | Called when |
| :- | :- | :- |
| `append` | Yes | While a query runs, with batches of transcript entries. Entries are JSON-safe objects, one per line in the local JSONL. |
| `load` | Yes | Before the subprocess spawns when `resume` is set or `continue: true` resolves the newest store session, and once per session when listing falls back from `listSessionSummaries`. Return `null` if the session is unknown. |
| `listSessions` | No | By `listSessions({ sessionStore })` and by `query()`/`startup()` with `continue: true`. If undefined, `continue: true` throws, and `listSessions({ sessionStore })` throws unless `listSessionSummaries` is implemented. |
| `listSessionSummaries` | No | By `listSessions({ sessionStore })` to read metadata for all sessions in one call. Maintain the summaries inside `append`. If undefined, listing falls back to `listSessions` plus a per-session `load`. |
| `delete` | No | By `deleteSession({ sessionStore })`. Deleting the main key (no `subpath`) must cascade to all subkeys for that session and also remove the session's summary entry, so a deleted session stops appearing in `listSessionSummaries`. If undefined, deletion is a no-op, which suits append-only backends. |
| `listSubkeys` | No | During resume, to discover subagent transcripts. If undefined, only the main transcript is restored. |
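
The cascade rule for `delete` is easy to miss, so here is a minimal sketch of it over in-memory dictionaries. The `DictStore` class and its tuple keys are hypothetical, and the sketch assumes that deleting a key with a `subpath` removes only that one transcript.

```python Python theme={null}
class DictStore:
    """Hypothetical store that shows only the delete cascade."""

    def __init__(self) -> None:
        # (project_key, session_id, subpath or None) -> transcript entries
        self.transcripts: dict[tuple, list[dict]] = {}
        # (project_key, session_id) -> summary entry
        self.summaries: dict[tuple, dict] = {}

    async def delete(self, key: dict[str, str]) -> None:
        session = (key["project_key"], key["session_id"])
        subpath = key.get("subpath")
        if subpath is not None:
            # Assumption: a subkey delete removes only that transcript.
            self.transcripts.pop((*session, subpath), None)
            return
        # Main key: remove the main transcript and every subkey of the session.
        for stored in [k for k in self.transcripts if k[:2] == session]:
            del self.transcripts[stored]
        # Drop the summary so the session disappears from summary listings.
        self.summaries.pop(session, None)
```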

In a `SessionSummaryEntry`, `mtime` is the time your backend wrote the summary sidecar, and it must come from the same clock as the `mtime` values `listSessions` returns. `data` is opaque SDK-owned state; persist it verbatim without interpreting it.

Build summary entries by calling the exported `foldSessionSummary` helper (`fold_session_summary` in Python) on each batch inside `append`. Skip batches whose key has a `subpath`; subagent transcripts must not contribute to the main session's summary. The fold never sets `mtime`: stamp it at persist time, through the `options.mtime` argument in TypeScript or by overwriting the field on the returned entry in Python. The fold itself is pure, but concurrent `append` calls for the same session can race on the sidecar, so serialize the read-fold-write sequence with a transaction, a compare-and-swap, or a per-session lock.
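
A minimal sketch of the per-session lock approach follows. `stand_in_fold` is a hypothetical replacement for the SDK's fold helper that only counts entries, so check the SDK reference before you swap in the real function.

```python Python theme={null}
import asyncio
import time
from collections import defaultdict


def stand_in_fold(previous, key, entries):
    """Hypothetical pure fold; the SDK's real helper owns the contents of `data`."""
    count = previous["data"]["count"] if previous else 0
    return {
        "session_id": key["session_id"],
        "mtime": 0,
        "data": {"count": count + len(entries)},
    }


class SummarizingStore:
    """Hypothetical store that maintains a summary inside append."""

    def __init__(self, fold) -> None:
        self._fold = fold
        self._locks = defaultdict(asyncio.Lock)  # one lock per session
        self.transcripts = defaultdict(list)
        self.summaries = {}

    async def append(self, key, entries) -> None:
        session = (key["project_key"], key["session_id"])
        subpath = key.get("subpath")
        async with self._locks[session]:
            self.transcripts[(*session, subpath)].extend(entries)
            if subpath is not None:
                return  # subagent batches never touch the main summary
            previous = self.summaries.get(session)
            await asyncio.sleep(0)  # stands in for backend I/O between read and write
            summary = self._fold(previous, key, entries)
            # Stamp mtime at persist time (epoch milliseconds).
            summary["mtime"] = int(time.time() * 1000)
            self.summaries[session] = summary
```

An `asyncio.Lock` serializes calls within one process only. If several hosts can append to the same session, use a transaction or a compare-and-swap in the backend instead.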

For what the SDK does with the transcript `load` returns, see [Resume from the store](#resume-from-the-store).

## Quick start

The SDK ships an `InMemorySessionStore` for development and testing. The example below runs a query with the store attached, captures the session ID from the result message, then resumes from the store in a second `query()` call. The second call passes the same store instance plus `resume`, so the SDK loads the transcript from the store instead of the local filesystem:

```typescript TypeScript theme={null}
import { query, InMemorySessionStore } from "@anthropic-ai/claude-agent-sdk";

const store = new InMemorySessionStore();

let sessionId: string | undefined;
try {
  for await (const message of query({
    prompt: "List the TypeScript files under src/",
    options: { sessionStore: store },
  })) {
    if (message.type === "result") {
      sessionId = message.session_id;
    }
  }
} catch (error) {
  // A single-shot query() throws after yielding an error result. If the
  // failure was an error result, sessionId was already captured by the loop
  // above; connection or process failures yield no result message.
  console.error(`Session ended with an error: ${error}`);
}

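// Without a session ID there is nothing to resume.
if (!sessionId) {
  throw new Error("The first query did not produce a session ID");
}

// Resume from the store. The agent has full context from the first call.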
for await (const message of query({
  prompt: "Summarize what those files do",
  options: { sessionStore: store, resume: sessionId },
})) {
  if (message.type === "result" && message.subtype === "success") {
    console.log(message.result);
  }
}
```

```python Python theme={null}
import asyncio
from claude_agent_sdk import (
    ClaudeAgentOptions,
    InMemorySessionStore,
    ResultMessage,
    query,
)

store = InMemorySessionStore()


async def main():
    session_id = None
    try:
        async for message in query(
            prompt="List the Python files under src/",
            options=ClaudeAgentOptions(session_store=store),
        ):
            if isinstance(message, ResultMessage):
                session_id = message.session_id
    except Exception as error:
        # A single-shot query() raises after yielding an error result. If the
        # failure was an error result, session_id was already captured by the
        # loop above; connection or process failures yield no result message.
        print(f"Session ended with an error: {error}")

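    # Without a session ID there is nothing to resume.
    if session_id is None:
        raise RuntimeError("The first query did not produce a session ID")

    # Resume from the store. The agent has full context from the first call.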
    async for message in query(
        prompt="Summarize what those files do",
        options=ClaudeAgentOptions(session_store=store, resume=session_id),
    ):
        if isinstance(message, ResultMessage) and message.subtype == "success":
            print(message.result)


asyncio.run(main())
```

The second query prints a summary of the files from the first query, which shows the agent resumed with full context from the store.

## Write your own adapter

Implement `append` and `load` against your backend. Add `listSessions`, `listSessionSummaries`, `delete`, and `listSubkeys` if you want `listSessions()`, one-call metadata reads, `deleteSession()`, and subagent resume to work against the store.

Entries passed to `append` are typed as `SessionStoreEntry` (a `{ type: string; ... }` object). Treat them as opaque JSON-safe values: persist them in order and return them from `load` in the same order. Each entry you return must be deep-equal to the one that was appended.

## Reference implementations

Both SDK repositories include runnable reference adapters under [`examples/session-stores/`](https://github.com/anthropics/claude-agent-sdk-typescript/tree/main/examples/session-stores) in TypeScript and [`examples/session_stores/`](https://github.com/anthropics/claude-agent-sdk-python/tree/main/examples/session_stores) in Python. There is one adapter per storage type, and each shows how `append` and `load` map onto that kind of backend. They are not published as packages; copy the adapter for the type closest to your backend into your project, install your backend's client, and adapt it.

| Storage type | Storage model | Example adapter |
| :- | :- | :- |
| Object store | One part file per `append()`; `load()` lists the parts, sorts them, and concatenates. | S3 ([TypeScript](https://github.com/anthropics/claude-agent-sdk-typescript/tree/main/examples/session-stores/s3), [Python](https://github.com/anthropics/claude-agent-sdk-python/blob/main/examples/session_stores/s3_session_store.py)) |
| Key-value store | One list per transcript that `append()` pushes to and `load()` reads in range, plus a sorted index of sessions. | Redis ([TypeScript](https://github.com/anthropics/claude-agent-sdk-typescript/tree/main/examples/session-stores/redis), [Python](https://github.com/anthropics/claude-agent-sdk-python/blob/main/examples/session_stores/redis_session_store.py)) |
| Relational database or document store | One row or document per entry, stored as JSON and ordered by a key assigned on insert. | Postgres ([TypeScript](https://github.com/anthropics/claude-agent-sdk-typescript/tree/main/examples/session-stores/postgres), [Python](https://github.com/anthropics/claude-agent-sdk-python/blob/main/examples/session_stores/postgres_session_store.py)) |

Each adapter takes a pre-configured client instance, so you control credentials, TLS, region, and pooling. The following example wires the object-store adapter into `query()` and then resumes from it on another host:

```typescript TypeScript theme={null}
import { query } from "@anthropic-ai/claude-agent-sdk";
import { S3Client } from "@aws-sdk/client-s3";
import { S3SessionStore } from "./S3SessionStore"; // copied from examples/session-stores/s3

const bucket = process.env.TRANSCRIPT_BUCKET;
if (!bucket) {
  throw new Error(
    "Set the TRANSCRIPT_BUCKET environment variable to the name of an S3 bucket your AWS account owns"
  );
}

const store = new S3SessionStore({
  bucket,
  prefix: "transcripts",
  client: new S3Client({ region: "us-east-1" }),
});

for await (const message of query({
  prompt: "Hello!",
  options: { sessionStore: store },
})) {
  if (message.type === "result" && message.subtype === "success") {
    console.log(message.result);
  }
}

// Later, possibly on a different host. Replace "previous-session-id" with the
// session_id from the earlier run's result message.
for await (const message of query({
  prompt: "Continue where we left off",
  options: { sessionStore: store, resume: "previous-session-id" },
})) {
  // ...
}
```

### Validate your adapter

Both SDKs ship a conformance suite that asserts the behavioral contract `append`, `load`, and the optional methods must satisfy. Tests for optional methods skip automatically when those methods are not implemented.

To run the TypeScript suite, import the `runSessionStoreConformance` function from `@anthropic-ai/claude-agent-sdk/testing` and call it in a test file as `runSessionStoreConformance(() => new MyStore(), { test })`. The first argument is a factory that returns an empty store, and the `test` function comes from your test runner. The TypeScript suite requires Agent SDK v0.3.345 or later.

To run the Python suite with pytest, install pytest first:

```bash theme={null}
pip install pytest
```

Then pass your adapter to the suite in a test file as a zero-argument factory, which `run_session_store_conformance` calls once per contract to build a fresh store:

```python Python theme={null}
import pytest
from claude_agent_sdk.testing import run_session_store_conformance

from my_redis_store import MyRedisStore  # hypothetical module that holds your adapter


@pytest.mark.anyio
async def test_my_store_conformance():
    await run_session_store_conformance(MyRedisStore)
```

Passing the `MyRedisStore` class itself, as this example does, works when the constructor takes no arguments. For an adapter that takes a pre-configured client, pass a lambda that constructs the store instead. Because the contracts reuse the same session keys, each store the factory returns must start with empty storage, so have the lambda provision isolated backing storage per call, such as a fresh in-memory fake, a unique key prefix, or a new test database.

## Behavior notes

### Dual-write architecture

The Claude Code subprocess writes transcript entries to local disk first, and the SDK then forwards them to your store's `append()`. Which copy outlives the run depends on how the run started:

* **Fresh session, or a resume when the store has nothing for the session**: the local transcript under your config directory outlives the run, and the store receives a copy.
* **Run [resumed from the store](#resume-from-the-store)**: the local copy is deleted at run end, so the store holds the only durable copy.

If you don't want a fresh session to leave a transcript on local disk, set `CLAUDE_CONFIG_DIR` to a new, private temp directory in `options.env`. A run resumed from the store already deletes its local copy, so it needs no such setting. In TypeScript, spread `process.env` into `env` as well, since the [`env` option](/docs/en/agent-sdk/typescript#options) replaces the subprocess environment.

If you set `CLAUDE_CONFIG_DIR` to a temp directory and sign in with a [claude.ai login](/docs/en/authentication#credential-management) or an [`apiKeyHelper`](/docs/en/settings-reference#apikeyhelper) in your user `settings.json`, the run fails with `Not logged in`. To authenticate the run, set a long-lived token, set an API key, or copy your config files:

* **Long-lived token**: if you run the agent yourself under your own Claude subscription, set `CLAUDE_CODE_OAUTH_TOKEN` in `env` to a token from [`claude setup-token`](/docs/en/authentication#generate-a-long-lived-token).
* **API key**: set `ANTHROPIC_API_KEY` in `env`.
* **Config files**: if you sign in through files in your usual config directory, such as OAuth credentials or an `apiKeyHelper` in your user `settings.json`, copy them into the temp directory.
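
For the token and API key options, a small context manager can build the `env` values and clean up afterward. This is a sketch: the `ephemeral_env` helper and its preference for the token over the API key are hypothetical choices.

```python Python theme={null}
import tempfile
from collections.abc import Iterator, Mapping
from contextlib import contextmanager

# Assumption: prefer the long-lived token when both variables are set.
AUTH_VARS = ("CLAUDE_CODE_OAUTH_TOKEN", "ANTHROPIC_API_KEY")


@contextmanager
def ephemeral_env(environ: Mapping[str, str]) -> Iterator[dict[str, str]]:
    """Hypothetical helper: yield env values for a run with a throwaway config dir."""
    credential = next((name for name in AUTH_VARS if environ.get(name)), None)
    if credential is None:
        # Fail early rather than let the run fail with "Not logged in".
        raise RuntimeError(f"Set one of {', '.join(AUTH_VARS)}")
    # The directory is accessible only to the creating user and is removed on exit.
    with tempfile.TemporaryDirectory(prefix="claude-config-") as config_dir:
        yield {"CLAUDE_CONFIG_DIR": config_dir, credential: environ[credential]}
```

Run the query inside `with ephemeral_env(os.environ) as env:` and pass `env` to the query's options, so the directory and the local transcript in it are removed once the query finishes.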

Two options conflict with the mirror, and the SDK throws at startup if you combine either with a store:

* **`persistSession: false`** in TypeScript: turns off the local writes the mirror is built from. The Python SDK has no equivalent option.
* **File checkpointing**, `enableFileCheckpointing` in TypeScript or `enable_file_checkpointing` in Python: writes its file backups straight to local disk, and the SDK doesn't mirror them to the store.

### Resume from the store

When you pass `resume`, or `continue: true` in TypeScript or `continue_conversation=True` in Python, together with a store, the SDK asks the store for a transcript before it spawns the subprocess:

* **`resume`**: the SDK asks for the session whose ID you passed.
* **`continue: true`** or **`continue_conversation=True`**: the SDK asks for the store's newest session.

When the store returns the transcript, the SDK writes it into a temporary config directory, runs the subprocess with `CLAUDE_CONFIG_DIR` pointing there, and deletes the directory when the run ends. The local transcript that run writes is deleted with it, which is why the store holds the only durable copy on this path.

The SDK also seeds the temporary directory with files from your real config directory. What it copies differs by language:

* **TypeScript**: credentials, `.claude.json`, and your user `settings.json`. From `settings.json` it strips the keys that misbehave under a temporary config directory: `enabledPlugins`, `extraKnownMarketplaces`, its [`additionalMarketplaces`](/docs/en/settings-reference#extraknownmarketplaces) alias, and any `CLAUDE_CONFIG_DIR` in the file's `env` block. Before Agent SDK v0.3.232, the SDK didn't strip the alias. Auth configured in settings, such as [`apiKeyHelper`](/docs/en/settings-reference#apikeyhelper), works when you resume from the store. Before Agent SDK v0.3.222, the TypeScript SDK copied only credentials and `.claude.json`.
* **Python**: credentials and `.claude.json` only, so an app that authenticates through `apiKeyHelper` in your user `settings.json` fails with `Not logged in` when resuming from a store. An `apiKeyHelper` in managed or project settings still works, because Claude Code reads those files from locations that `CLAUDE_CONFIG_DIR` doesn't affect.

When the store has nothing for the session, the SDK runs under your real config directory instead, and the outcome depends on which option you passed:

* **`resume`**: both SDKs pass the ID through to the subprocess, which resumes the local transcript exactly as `resume` does without a store.
* **`continue: true`** in TypeScript: the SDK starts a fresh session.
* **`continue_conversation=True`** in Python: the SDK continues from the newest local session.
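
These cases can be summarized as one decision function. It is a hypothetical restatement of the rules in this section, not SDK code, and its argument values and return strings are illustrative.

```python Python theme={null}
def resume_outcome(option: str, sdk: str, store_has_transcript: bool) -> tuple[str, str]:
    """Hypothetical summary: return (config directory, what the run starts from).

    option is "resume" or "continue"; sdk is "typescript" or "python".
    """
    if store_has_transcript:
        # The temporary directory is deleted when the run ends.
        return "temporary", "transcript from the store"
    if option == "resume":
        return "real", "local transcript with the given ID"
    # With continue and an empty store, the two SDKs differ.
    if sdk == "typescript":
        return "real", "fresh session"
    return "real", "newest local session"


print(resume_outcome("continue", "typescript", False))  # ('real', 'fresh session')
print(resume_outcome("continue", "python", False))      # ('real', 'newest local session')
```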

### Mirror writes are best-effort

If `append()` rejects, the SDK retries the batch up to two more times with a short backoff, for at most three attempts in total. A call that times out isn't retried, since the original call may still land. Because a retried batch can re-deliver entries that already landed, deduplicate by `entry.uuid` in your `append()` implementation, and keep every entry that has no `uuid`.

If the batch still fails, the SDK logs the error, emits a `{ type: "system", subtype: "mirror_error" }` message into the iterator, drops the batch, and continues the query. A store outage doesn't interrupt the agent, since the subprocess writes locally first. Monitor for `mirror_error` to detect store data loss. On a run [resumed from the store](#resume-from-the-store), a dropped batch has no surviving copy once the run ends.
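
One way to monitor for this is a pass-through wrapper around the message stream. The `watch_mirror_errors` and `fake_stream` functions are hypothetical. In Python, check message types with `isinstance()` against classes imported from `claude_agent_sdk`.

```python Python theme={null}
import asyncio
from collections.abc import AsyncIterator, Callable

from claude_agent_sdk import Message, SystemMessage


async def watch_mirror_errors(
    messages: AsyncIterator[Message], on_error: Callable[[SystemMessage], None]
) -> AsyncIterator[Message]:
    """Hypothetical wrapper: report mirror errors and forward every message."""
    async for message in messages:
        if isinstance(message, SystemMessage) and message.subtype == "mirror_error":
            on_error(message)
        yield message


async def fake_stream() -> AsyncIterator[Message]:
    # Stands in for the iterator that query() returns.
    yield SystemMessage(subtype="init", data={})
    yield SystemMessage(subtype="mirror_error", data={})


async def main() -> list[SystemMessage]:
    dropped: list[SystemMessage] = []
    async for _ in watch_mirror_errors(fake_stream(), dropped.append):
        pass  # handle messages as usual
    return dropped


print(len(asyncio.run(main())))  # 1
```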

### `getSessionMessages` returns the post-compaction chain

`getSessionMessages({ sessionStore })` returns the linked message chain the agent would see on resume. After auto-compaction, earlier turns are replaced by a summary, so a session whose store holds 503 raw entries may return 18 messages from `getSessionMessages`. For the full raw history, including pre-compaction turns and metadata entries, call `store.load(key)` directly.
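
For example, an audit job could read the raw history and tally it by entry type. The `raw_entry_counts` helper, the `StubStore` class, and the `type` values in it are hypothetical.

```python Python theme={null}
import asyncio
from collections import Counter


async def raw_entry_counts(store, key: dict[str, str]) -> Counter:
    """Hypothetical helper: count every stored entry by its type field."""
    entries = await store.load(key)  # full history, not the post-compaction chain
    return Counter(entry["type"] for entry in entries or [])


class StubStore:
    """Stands in for a real adapter; the type values are illustrative."""

    async def load(self, key):
        if key["session_id"] != "s1":
            return None
        return [{"type": "user"}, {"type": "assistant"}, {"type": "user"}]


counts = asyncio.run(raw_entry_counts(StubStore(), {"project_key": "p", "session_id": "s1"}))
print(counts["user"], counts["assistant"])  # 2 1
```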

### `forkSession` is not a byte copy

`forkSession({ sessionStore })` reads the source entries, rewrites every `sessionId` field and remaps message UUIDs, then appends the transformed entries under a new key. An adapter-level copy or `CopyObject` shortcut would produce a transcript that still references the old session ID, so the SDK does not use one.
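
The kind of transformation involved can be sketched as follows. This is not the SDK's implementation: `fork_entries` is hypothetical, and it rewrites top-level fields only.

```python Python theme={null}
import copy
import uuid


def fork_entries(entries: list[dict], new_session_id: str) -> list[dict]:
    """Hypothetical fork: new session ID, new UUIDs, same links between messages."""
    # Assign every new UUID first so links resolve regardless of entry order.
    remap = {entry["uuid"]: str(uuid.uuid4()) for entry in entries if "uuid" in entry}
    forked = []
    for entry in entries:
        clone = copy.deepcopy(entry)  # leave the source transcript untouched
        if "sessionId" in clone:
            clone["sessionId"] = new_session_id
        # Remap every top-level field that holds an old message UUID.
        for field, value in list(clone.items()):
            if isinstance(value, str) and value in remap:
                clone[field] = remap[value]
        forked.append(clone)
    return forked
```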

### Subagent transcripts

Subagent transcripts are mirrored under `subpath: "subagents/agent-<id>"`. `listSubagents({ sessionStore })` requires the adapter to implement `listSubkeys`; `getSubagentMessages({ sessionStore })` uses it when available but falls back to the direct subpath when it is undefined. Resume also calls `listSubkeys` to restore subagent files; without it, only the main transcript is materialized.
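
A minimal sketch of `list_subkeys` over an in-memory index follows. The `SubkeyStore` class is hypothetical, and it assumes the Python key carries `project_key` and `session_id` and that the method returns each `subpath` string exactly as it was appended.

```python Python theme={null}
class SubkeyStore:
    """Hypothetical adapter that shows how append and list_subkeys relate."""

    def __init__(self) -> None:
        # (project_key, session_id, subpath or None) -> transcript entries
        self._transcripts: dict[tuple, list[dict]] = {}

    async def append(self, key: dict[str, str], entries: list[dict]) -> None:
        slot = (key["project_key"], key["session_id"], key.get("subpath"))
        self._transcripts.setdefault(slot, []).extend(entries)

    async def list_subkeys(self, key: dict[str, str]) -> list[str]:
        # Assumption: return stored subpaths verbatim, excluding the main transcript.
        session = (key["project_key"], key["session_id"])
        return sorted(
            subpath
            for project, session_id, subpath in self._transcripts
            if (project, session_id) == session and subpath is not None
        )
```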

### Retention

The SDK never deletes from your store on its own. Retention is the adapter's responsibility: use your backend's expiry or lifecycle mechanism, or run scheduled cleanup, according to your compliance requirements.
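
A scheduled cleanup can be sketched against an adapter that implements `list_sessions` and `delete`. The `sweep_expired` function is hypothetical, and it assumes each listing entry has `session_id` and `mtime` keys, with `mtime` in epoch milliseconds.

```python Python theme={null}
import time

MS_PER_DAY = 24 * 60 * 60 * 1000


async def sweep_expired(store, project_key: str, max_age_days: int, now_ms=None) -> list[str]:
    """Hypothetical job: delete sessions older than max_age_days, return their IDs."""
    if now_ms is None:
        # Use the same clock that stamps mtime in your adapter.
        now_ms = int(time.time() * 1000)
    cutoff = now_ms - max_age_days * MS_PER_DAY
    deleted = []
    for session in await store.list_sessions(project_key):
        # Assumption: mtime is epoch milliseconds.
        if session["mtime"] < cutoff:
            # No subpath, so the adapter cascades to subkeys and the summary.
            await store.delete(
                {"project_key": project_key, "session_id": session["session_id"]}
            )
            deleted.append(session["session_id"])
    return deleted
```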

Local transcripts under `CLAUDE_CONFIG_DIR` are swept independently by the `cleanupPeriodDays` setting, following the [retention sweep rules](/docs/en/claude-directory#cleaned-up-automatically). A run [resumed from the store](#resume-from-the-store) leaves no local transcript, so for those runs your store's retention is the only retention there is.

## Supported on

The following TypeScript SDK functions accept a `sessionStore` option and operate against the store instead of the local filesystem when it is provided:

* [`query()`](/docs/en/agent-sdk/typescript#query)
* [`startup()`](/docs/en/agent-sdk/typescript#startup)
* [`listSessions()`](/docs/en/agent-sdk/typescript#listsessions)
* [`getSessionInfo()`](/docs/en/agent-sdk/typescript#getsessioninfo)
* [`getSessionMessages()`](/docs/en/agent-sdk/typescript#getsessionmessages)
* [`renameSession()`](/docs/en/agent-sdk/typescript#renamesession)
* [`tagSession()`](/docs/en/agent-sdk/typescript#tagsession)
* [`deleteSession()`](/docs/en/agent-sdk/typescript)
* [`forkSession()`](/docs/en/agent-sdk/typescript#forksession)
* [`listSubagents()`](/docs/en/agent-sdk/typescript)
* [`getSubagentMessages()`](/docs/en/agent-sdk/typescript)

In the Python SDK, set `session_store` in [`ClaudeAgentOptions`](/docs/en/agent-sdk/python#claudeagentoptions) to run `query()` against a store. The remaining operations each have a store-backed Python function that takes the store as an argument:

* `list_sessions_from_store()`
* `get_session_info_from_store()`
* `get_session_messages_from_store()`
* `list_subagents_from_store()`
* `get_subagent_messages_from_store()`
* `rename_session_via_store()`
* `tag_session_via_store()`
* `delete_session_via_store()`
* `fork_session_via_store()`

`startup()` has no Python equivalent. The standalone functions documented in the [Python SDK reference](/docs/en/agent-sdk/python#functions), such as `list_sessions()`, read local session files.

## Related resources

* [Work with sessions](/docs/en/agent-sdk/sessions): Continue, resume, and fork without a custom store
* [Host the SDK](/docs/en/agent-sdk/hosting): Deployment patterns for multi-host environments
* [TypeScript `Options`](/docs/en/agent-sdk/typescript#options): Full option reference
* [Reference implementations](#reference-implementations): Runnable example adapters for an object store, a key-value store, and a database, in both SDK repositories