# Work with sessions
Source: https://code.claude.com/docs/en/agent-sdk/sessions

How sessions persist agent conversation history, and when to use continue, resume, and fork to return to a prior run.

A session is the conversation history the SDK accumulates while your agent works. It contains your prompt, every tool call the agent made, every tool result, and every response. The SDK writes it to disk automatically so you can return to it later.

Returning to a session means the agent has full context from before: files it already read, analysis it already performed, decisions it already made. You can ask a follow-up question, recover from an interruption, or branch off to try a different approach.

> [!NOTE]
>
> Sessions persist the **conversation**, not the filesystem. To snapshot and revert file changes the agent made, use [file checkpointing](/docs/en/agent-sdk/file-checkpointing).

This guide covers how to pick the right approach for your app, the SDK interfaces that track sessions automatically, how to capture session IDs and use `resume` and `fork` manually, and what to know about resuming sessions across hosts.

## Choose an approach

You need to manage sessions only when you send multiple prompts that should share context.

This table shows what to use for each kind of app:

| What you're building | What to use |
| :- | :- |
| One-shot task: single prompt, no follow-up | Nothing extra. One `query()` call handles it. |
| Multi-turn chat in one process | [`ClaudeSDKClient` (Python) or `continue: true` (TypeScript)](#automatic-session-management). The SDK tracks the session for you with no ID handling. |
| Pick up where you left off after a process restart | `continue_conversation=True` (Python) / `continue: true` (TypeScript). Resumes the most recent session in the directory, no ID needed. |
| Resume a specific past session (not the most recent) | Capture the session ID and pass it to `resume`. |
| Try an alternative approach without losing the original | [Fork the session](#fork-to-explore-alternatives). |
| Task with no local transcript | To skip the transcript, set the [`persistSession`](/docs/en/agent-sdk/typescript#options) option to `false` in TypeScript, or set the [`CLAUDE_CODE_SKIP_PROMPT_HISTORY`](/docs/en/env-vars) variable to `1` in the `env` option in Python. You then can't resume the session, and some session files are [still saved to disk](/docs/en/claude-directory#plaintext-storage). |
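
The `query()` rows of this table can be sketched as a small lookup that returns keyword arguments for `ClaudeAgentOptions` in Python. The `session_kwargs` helper and its scenario names are hypothetical and not part of the SDK; the option names come from this page. The `ClaudeSDKClient` row is left out because the client tracks the session itself.

```python
from typing import Any, Optional


# Hypothetical helper: the function and scenario names are illustrative only.
def session_kwargs(scenario: str, session_id: Optional[str] = None) -> dict[str, Any]:
    """Return the session-related ClaudeAgentOptions fields for a scenario."""
    if scenario == "one_shot":
        return {}
    if scenario == "continue_latest":
        # Picks up the most recent session in the directory, so no ID is needed
        return {"continue_conversation": True}
    if scenario == "no_transcript":
        # The resulting session can't be resumed
        return {"env": {"CLAUDE_CODE_SKIP_PROMPT_HISTORY": "1"}}
    if scenario in ("resume", "fork"):
        if not session_id:
            raise ValueError(f"{scenario} requires a session ID")
        kwargs: dict[str, Any] = {"resume": session_id}
        if scenario == "fork":
            # A fork resumes the original ID and branches into a new session
            kwargs["fork_session"] = True
        return kwargs
    raise ValueError(f"unknown scenario: {scenario}")


print(session_kwargs("fork", "abc"))  # {'resume': 'abc', 'fork_session': True}
```

You could then unpack the result with `ClaudeAgentOptions(**session_kwargs(...))`, alongside other options such as `allowed_tools`.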

### Continue, resume, and fork

Continue, resume, and fork are option fields you pass to `query()`: `continue_conversation`, `resume`, and `fork_session` on [`ClaudeAgentOptions`](/docs/en/agent-sdk/python#claudeagentoptions) in Python, or `continue`, `resume`, and `forkSession` on [`Options`](/docs/en/agent-sdk/typescript#options) in TypeScript.

**Continue** and **resume** both pick up an existing session and add to it. The difference is how they find that session:

* **Continue** finds the most recent session in the current directory. You don't track anything. Works well when your app runs one conversation at a time.
* **Resume** takes a specific session ID. You track the ID. Required when you have multiple sessions (for example, one per user in a multi-user app) or want to return to one that isn't the most recent.

**Fork** is different: it creates a new session that starts with a copy of the original's history. The original stays unchanged. Use fork to try a different direction while keeping the option to go back.
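
The toy model below illustrates how the three options treat history. It is a sketch of the behavior described above, not the SDK's implementation: `ToySessionStore` and its parameter names are hypothetical, and it records only prompts.

```python
import uuid
from typing import Optional


class ToySessionStore:
    """Hypothetical in-memory model of continue, resume, and fork."""

    def __init__(self) -> None:
        self.histories: dict[str, list[str]] = {}
        self.most_recent: Optional[str] = None

    def send(
        self,
        prompt: str,
        *,
        continue_latest: bool = False,
        resume: Optional[str] = None,
        fork: bool = False,
    ) -> str:
        # Continue looks up the session for you; resume uses the ID you supply
        source = self.most_recent if continue_latest else resume
        if source is None:
            target = str(uuid.uuid4())
            self.histories[target] = []
        elif fork:
            # Copy the history so later prompts don't modify the original
            target = str(uuid.uuid4())
            self.histories[target] = list(self.histories[source])
        else:
            target = source
        self.histories[target].append(prompt)
        self.most_recent = target
        return target


store = ToySessionStore()
auth = store.send("Analyze auth")
billing = store.send("Analyze billing")
store.send("Add tests", continue_latest=True)  # Appends to billing
store.send("Use JWT", resume=auth)  # Appends to auth
branch = store.send("Use OAuth2", resume=auth, fork=True)  # New session

print(store.histories[billing])  # ['Analyze billing', 'Add tests']
print(store.histories[auth])  # ['Analyze auth', 'Use JWT']
print(store.histories[branch])  # ['Analyze auth', 'Use JWT', 'Use OAuth2']
```

With two conversations in play, continue reaches only the latest one, which is why returning to `auth` needs its ID.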

## Automatic session management

Both SDKs offer a way to carry a session across calls without passing IDs around manually. Use it for multi-turn conversations within a single process.

### Python: `ClaudeSDKClient`

[`ClaudeSDKClient`](/docs/en/agent-sdk/python#claudesdkclient) handles session IDs internally. Each call to `client.query()` automatically continues the same session. Call [`client.receive_response()`](/docs/en/agent-sdk/python#claudesdkclient) to iterate over the messages for the current query. Use the client as an async context manager so connection setup and teardown are handled for you, or call `connect()` and `disconnect()` manually.

This example runs two queries against the same `client`. The first asks the agent to analyze a module; the second asks it to refactor that module. Because both calls go through the same client instance, the second query has full context from the first without any explicit `resume` or session ID:

```python Python theme={null}
import asyncio
from claude_agent_sdk import (
    ClaudeSDKClient,
    ClaudeAgentOptions,
    AssistantMessage,
    ResultMessage,
    TextBlock,
)


def print_response(message):
    """Print only the human-readable parts of a message."""
    if isinstance(message, AssistantMessage):
        for block in message.content:
            if isinstance(block, TextBlock):
                print(block.text)
    elif isinstance(message, ResultMessage):
        cost = (
            f"${message.total_cost_usd:.4f}"
            if message.total_cost_usd is not None
            else "N/A"
        )
        print(f"[done: {message.subtype}, cost: {cost}]")


async def main():
    options = ClaudeAgentOptions(
        allowed_tools=["Read", "Edit", "Glob", "Grep"],
    )

    async with ClaudeSDKClient(options=options) as client:
        # First query: client captures the session ID internally
        await client.query("Analyze the auth module")
        async for message in client.receive_response():
            print_response(message)

        # Second query: automatically continues the same session
        await client.query("Now refactor it to use JWT")
        async for message in client.receive_response():
            print_response(message)


asyncio.run(main())
```

Each query prints the agent's text response followed by a status line from the result message, such as `[done: success, cost: $0.0042]`.

See the [Python SDK reference](/docs/en/agent-sdk/python#choosing-between-query-and-claudesdkclient) for details on when to use `ClaudeSDKClient` instead of the standalone `query()` function.

### TypeScript: `continue: true`

The TypeScript SDK doesn't have a session-holding client object like Python's `ClaudeSDKClient`. Instead, pass `continue: true` on each subsequent `query()` call and the SDK picks up the most recent session in the current directory. No ID tracking required.

This example makes two separate `query()` calls. The first creates a fresh session; the second sets `continue: true`, which tells the SDK to find and resume the most recent session on disk. The agent has full context from the first call:

```typescript TypeScript theme={null}
import { query } from "@anthropic-ai/claude-agent-sdk";

// First query: creates a new session
try {
  for await (const message of query({
    prompt: "Analyze the auth module",
    options: { allowedTools: ["Read", "Glob", "Grep"] }
  })) {
    if (message.type === "result" && message.subtype === "success") {
      console.log(message.result);
    }
  }
} catch (error) {
  // A single-shot query() throws after yielding an error result.
  // Catching the error here lets the follow-up query below still run.
  console.error(`Session ended with an error: ${error}`);
}

// Second query: continue: true resumes the most recent session
for await (const message of query({
  prompt: "Now refactor it to use JWT",
  options: {
    continue: true,
    allowedTools: ["Read", "Edit", "Write", "Glob", "Grep"]
  }
})) {
  if (message.type === "result" && message.subtype === "success") {
    console.log(message.result);
  }
}
```

> [!NOTE]
>
> The experimental [V2 session API](/docs/en/agent-sdk/typescript-v2-preview), which provided `createSession()` with a `send` / `stream` pattern, was removed in TypeScript Agent SDK 0.3.142. Use the `query()` function and the session options described on this page instead.

## Use session options with `query()`

### Capture the session ID

Resume and fork require a session ID. Read it from the `session_id` field on the result message ([`ResultMessage`](/docs/en/agent-sdk/python#resultmessage) in Python, [`SDKResultMessage`](/docs/en/agent-sdk/typescript#sdkresultmessage) in TypeScript), which is present on every result regardless of success or error. In TypeScript the ID is also available earlier as a direct field on the init `SystemMessage`; in Python it's nested inside `SystemMessage.data`.

```python Python theme={null}
import asyncio
from claude_agent_sdk import query, ClaudeAgentOptions, ResultMessage


async def main():
    session_id = None

    try:
        async for message in query(
            prompt="Analyze the auth module and suggest how to refactor it to use JWT",
            options=ClaudeAgentOptions(
                allowed_tools=["Read", "Glob", "Grep"],
            ),
        ):
            if isinstance(message, ResultMessage):
                session_id = message.session_id
                if message.subtype == "success":
                    print(message.result)
    except Exception as error:
        # A single-shot query() raises after yielding an error result. If the
        # failure was an error result, the loop above already captured session_id;
        # connection or process failures yield no result message, so session_id stays None.
        print(f"Session ended with an error: {error}")

    print(f"Session ID: {session_id}")
    return session_id


session_id = asyncio.run(main())
```

```typescript TypeScript theme={null}
import { query } from "@anthropic-ai/claude-agent-sdk";

let sessionId: string | undefined;

try {
  for await (const message of query({
    prompt: "Analyze the auth module and suggest how to refactor it to use JWT",
    options: { allowedTools: ["Read", "Glob", "Grep"] }
  })) {
    if (message.type === "result") {
      sessionId = message.session_id;
      if (message.subtype === "success") {
        console.log(message.result);
      }
    }
  }
} catch (error) {
  // A single-shot query() throws after yielding an error result. If the
  // failure was an error result, the loop above already captured sessionId;
  // connection or process failures yield no result message, so sessionId stays undefined.
  console.error(`Session ended with an error: ${error}`);
}

console.log(`Session ID: ${sessionId}`);
```

When the query completes, the script prints the agent's response followed by a line such as `Session ID: 5b3f2c1a-8d4e-4f6b-9a7c-2e1d0f9b8a6c`. In the next sections, you pass this ID to `resume`.
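
If you want the ID before the result arrives in Python (for example, to save it in case the process dies mid-run), you can read it from the init message. The sketch below uses a hypothetical `extract_session_id` helper and stand-in objects in place of real SDK messages. It assumes the init `SystemMessage` has `subtype == "init"` and stores the ID under the `"session_id"` key of `data`.

```python
from types import SimpleNamespace
from typing import Any, Optional


# Hypothetical helper: checks attributes rather than SDK message classes.
def extract_session_id(message: Any) -> Optional[str]:
    """Return the session ID carried by a message, or None if it has none."""
    if getattr(message, "subtype", None) == "init":
        # Assumption: the init message nests the ID under data["session_id"]
        data = getattr(message, "data", None) or {}
        return data.get("session_id")
    # Result messages expose session_id as a direct field
    return getattr(message, "session_id", None)


# Stand-ins for the messages a query() stream might yield
stream = [
    SimpleNamespace(subtype="init", data={"session_id": "abc"}),
    SimpleNamespace(content=[]),
    SimpleNamespace(subtype="success", session_id="abc"),
]

captured_id = None
for item in stream:
    # Keep the first ID seen
    captured_id = captured_id or extract_session_id(item)

print(captured_id)  # abc
```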

### Resume by ID

Pass a session ID to `resume` to return to that specific session. The agent picks up with full context from wherever the session left off. Common reasons to resume:

* **Follow up on a completed task.** The agent already analyzed something; now you want it to act on that analysis without re-reading files.
* **Recover from a limit.** The first run ended with `error_max_turns` or `error_max_budget_usd` (see [Handle the result](/docs/en/agent-sdk/agent-loop#handle-the-result)); resume with a higher limit. In a single-shot `query()` call, the SDK raises an error after yielding that error result, so catch it before resuming.
* **Restart your process.** You captured the ID before shutdown and want to restore the conversation.
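
Restoring a conversation after a restart means the ID has to live somewhere durable. A minimal sketch, assuming one session per user, a single writer process, and a JSON file as storage; the `SessionIndex` class and the file name are hypothetical:

```python
import json
import os
import tempfile
from pathlib import Path
from typing import Optional


class SessionIndex:
    """Hypothetical user-to-session map stored in a JSON file."""

    def __init__(self, path: Path) -> None:
        self.path = path

    def _load(self) -> dict[str, str]:
        try:
            return json.loads(self.path.read_text(encoding="utf-8"))
        except FileNotFoundError:
            return {}

    def get(self, user_id: str) -> Optional[str]:
        return self._load().get(user_id)

    def save(self, user_id: str, session_id: str) -> None:
        # Assumption: only one process writes to this file at a time
        index = self._load()
        index[user_id] = session_id
        # Write to a temporary file, then swap it in, so an interrupted
        # write doesn't leave a half-written index behind
        tmp_path = self.path.with_suffix(".tmp")
        tmp_path.write_text(json.dumps(index), encoding="utf-8")
        os.replace(tmp_path, self.path)


with tempfile.TemporaryDirectory() as tmp_dir:
    index_path = Path(tmp_dir) / "sessions.json"  # Hypothetical file name
    SessionIndex(index_path).save("alice", "abc")

    # A new instance stands in for a restarted process
    restored = SessionIndex(index_path).get("alice")
    print(restored)  # abc
```

Pass the stored value to `resume` when it exists, and start a new session when `get()` returns `None`. An app with concurrent writers would likely use a database instead.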

This example resumes the session from [Capture the session ID](#capture-the-session-id) with a follow-up prompt. Because you're resuming, the agent already has the prior analysis in context:

```python Python theme={null}
import asyncio
from claude_agent_sdk import query, ClaudeAgentOptions, ResultMessage

session_id = "..."  # The ID from "Capture the session ID"


async def main():
    # Earlier session analyzed the code; now build on that analysis
    async for message in query(
        prompt="Now implement the refactoring you suggested",
        options=ClaudeAgentOptions(
            resume=session_id,
            allowed_tools=["Read", "Edit", "Write", "Glob", "Grep"],
        ),
    ):
        if isinstance(message, ResultMessage) and message.subtype == "success":
            print(message.result)


asyncio.run(main())
```

```typescript TypeScript theme={null}
import { query } from "@anthropic-ai/claude-agent-sdk";

const sessionId = "..."; // The ID from "Capture the session ID"

// Earlier session analyzed the code; now build on that analysis
for await (const message of query({
  prompt: "Now implement the refactoring you suggested",
  options: {
    resume: sessionId,
    allowedTools: ["Read", "Edit", "Write", "Glob", "Grep"]
  }
})) {
  if (message.type === "result" && message.subtype === "success") {
    console.log(message.result);
  }
}
```

You should see a response that builds on the earlier analysis instead of starting fresh. That confirms the agent resumed the session with its prior context intact.
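
Recovering from a turn limit follows the same pattern inside a loop. This sketch assumes a hypothetical `run_once` wrapper that calls `query()` with the given `resume` and `max_turns`, catches the error, and returns the session ID and result subtype. The follow-up prompt, the doubling policy, and the attempt cap are illustrative choices, and a fake wrapper stands in for the SDK.

```python
import asyncio
from typing import Awaitable, Callable, Optional

# Hypothetical wrapper type: (prompt, resume, max_turns) -> (session_id, subtype)
RunOnce = Callable[[str, Optional[str], int], Awaitable[tuple[Optional[str], str]]]


async def run_until_done(
    run_once: RunOnce, prompt: str, max_turns: int = 5, max_attempts: int = 3
) -> tuple[Optional[str], str]:
    """Resume the same session with a higher turn limit after error_max_turns."""
    session_id: Optional[str] = None
    subtype = ""
    for _ in range(max_attempts):
        new_id, subtype = await run_once(prompt, session_id, max_turns)
        session_id = new_id or session_id
        # Stop on success, on any other error, or when there is no ID to resume
        if subtype != "error_max_turns" or session_id is None:
            break
        # Assumption: a short nudge is enough because the context is preserved
        prompt = "Continue from where you left off"
        max_turns *= 2
    return session_id, subtype


calls = []


async def fake_run_once(prompt: str, resume: Optional[str], max_turns: int):
    """Stand-in for the SDK that succeeds once max_turns reaches 10."""
    calls.append((resume, max_turns))
    return "abc", ("success" if max_turns >= 10 else "error_max_turns")


outcome = asyncio.run(run_until_done(fake_run_once, "Refactor the auth module"))
print(outcome)  # ('abc', 'success')
print(calls)  # [(None, 5), ('abc', 10)]
```

The attempt cap keeps a task that never finishes from raising its own limit indefinitely.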

> [!TIP]
>
> Claude Code stores sessions under `~/.claude/projects/<encoded-cwd>/*.jsonl`. If you set the `CLAUDE_CONFIG_DIR` environment variable, look under `$CLAUDE_CONFIG_DIR/projects/` instead.
>
> To find your session's directory, replace every non-alphanumeric character in the absolute working directory with `-`: `/Users/me/proj` becomes `-Users-me-proj`. For a working directory whose converted name exceeds 200 characters, Claude Code [truncates the name and appends a hash](/docs/en/sessions#where-transcripts-are-stored), so match the first 200 characters of the converted name when you list `projects/`.
>
> If you set [`CLAUDE_CODE_PROJECT_DIR_NAME`](/docs/en/sessions#name-the-project-directory-yourself) alongside `CLAUDE_CONFIG_DIR`, look under that name in `projects/` instead. This requires TypeScript Agent SDK v0.3.234 or later, or Python Agent SDK v0.2.140 or later.
>
> You can resume from any working directory:
>
> * **Cross-directory lookup**: Claude Code searches beyond the current project directory to find the ID; see [Resume a session](/docs/en/sessions#where-the-session-picker-looks) for the exact lookup order and how duplicate copies are handled.
> * **Same machine only**: the session file still needs to exist on the current machine.
>
> Before Claude Code v2.1.223, the lookup was scoped to the current project directory and its git worktrees; SDK versions that bundle an older CLI still behave this way.
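
The directory rules in the tip above can be sketched as a lookup function. The helper names are hypothetical, and the sketch assumes "alphanumeric" means ASCII letters and digits. It matches long names by prefix rather than recomputing the hash, so it may return more than one candidate.

```python
import os
import re
from pathlib import Path
from typing import Mapping


# Hypothetical helpers, not SDK functions.
def encode_cwd(cwd: str) -> str:
    """Replace every non-alphanumeric character with a hyphen."""
    # Assumption: only ASCII letters and digits count as alphanumeric
    return re.sub(r"[^A-Za-z0-9]", "-", cwd)


def find_project_dirs(cwd: str, env: Mapping[str, str] = os.environ) -> list[Path]:
    """Return existing directories that may hold sessions for an absolute cwd."""
    config_dir = env.get("CLAUDE_CONFIG_DIR")
    root = Path(config_dir) if config_dir else Path.home() / ".claude"
    projects = root / "projects"
    if not projects.is_dir():
        return []

    # Use the explicit name when it is set alongside CLAUDE_CONFIG_DIR
    override = env.get("CLAUDE_CODE_PROJECT_DIR_NAME")
    if config_dir and override:
        candidate = projects / override
        return [candidate] if candidate.is_dir() else []

    name = encode_cwd(cwd)
    if len(name) <= 200:
        candidate = projects / name
        return [candidate] if candidate.is_dir() else []

    # Long names are truncated and hashed, so match the first 200 characters
    prefix = name[:200]
    return sorted(
        path for path in projects.iterdir()
        if path.is_dir() and path.name.startswith(prefix)
    )


print(encode_cwd("/Users/me/proj"))  # -Users-me-proj
```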

To resume sessions across machines or in serverless environments, mirror transcripts to shared storage with a [`SessionStore` adapter](/docs/en/agent-sdk/session-storage).

### Fork to explore alternatives

Forking creates a new session that starts with a copy of the original's history but diverges from that point. The fork gets its own session ID; the original's ID and history stay unchanged. You end up with two independent sessions you can resume separately.

> [!NOTE]
>
> Forking branches the conversation history, not the filesystem. If a forked agent edits files, those changes are real and visible to any session working in the same directory. To branch and revert file changes, use [file checkpointing](/docs/en/agent-sdk/file-checkpointing).

This example builds on [Capture the session ID](#capture-the-session-id): you've already analyzed an auth module in `session_id` and want to explore OAuth2 without losing the JWT-focused thread. The first query forks the session and captures the fork's ID (`forked_id` in Python, `forkedId` in TypeScript); the second query resumes the original session to continue down the JWT path. Afterward, you have two session IDs pointing at two separate histories:

```python Python theme={null}
import asyncio
from claude_agent_sdk import query, ClaudeAgentOptions, ResultMessage

session_id = "..."  # The ID from "Capture the session ID"


async def main():
    # Fork: branch from session_id into a new session
    forked_id = None
    try:
        async for message in query(
            prompt="Instead of JWT, outline how OAuth2 would work for the auth module",
            options=ClaudeAgentOptions(
                resume=session_id,
                fork_session=True,
                max_turns=5,
            ),
        ):
            if isinstance(message, ResultMessage):
                forked_id = message.session_id  # The fork's ID, distinct from session_id
                if message.subtype == "success":
                    print(message.result)
    except Exception as error:
        # A single-shot query() raises after yielding an error result. If the
        # failure was an error result, forked_id was already captured by the
        # loop above; connection or process failures yield no result message.
        print(f"Session ended with an error: {error}")

    print(f"Forked session: {forked_id}")

    # Original session is untouched; resuming it continues the JWT thread
    try:
        async for message in query(
            prompt="Continue with the JWT approach",
            options=ClaudeAgentOptions(resume=session_id),
        ):
            if isinstance(message, ResultMessage) and message.subtype == "success":
                print(message.result)
    except Exception as error:
        # A single-shot query() raises after yielding an error result.
        print(f"Session ended with an error: {error}")


asyncio.run(main())
```

```typescript TypeScript theme={null}
import { query } from "@anthropic-ai/claude-agent-sdk";

const sessionId = "..."; // The ID from "Capture the session ID"

// Fork: branch from sessionId into a new session
let forkedId: string | undefined;

try {
  for await (const message of query({
    prompt: "Instead of JWT, outline how OAuth2 would work for the auth module",
    options: {
      resume: sessionId,
      forkSession: true,
      maxTurns: 5
    }
  })) {
    if (message.type === "system" && message.subtype === "init") {
      forkedId = message.session_id; // The fork's ID, distinct from sessionId
    }
    if (message.type === "result" && message.subtype === "success") {
      console.log(message.result);
    }
  }
} catch (error) {
  // A single-shot query() throws after yielding an error result. The loop
  // above reads forkedId from the init message, so it stays undefined only
  // if the failure happened before that message arrived.
  console.error(`Session ended with an error: ${error}`);
}

console.log(`Forked session: ${forkedId}`);

// Original session is untouched; resuming it continues the JWT thread
try {
  for await (const message of query({
    prompt: "Continue with the JWT approach",
    options: { resume: sessionId }
  })) {
    if (message.type === "result" && message.subtype === "success") {
      console.log(message.result);
    }
  }
} catch (error) {
  // A single-shot query() throws after yielding an error result.
  console.error(`Session ended with an error: ${error}`);
}
```

You should see that the fork's ID (`forked_id` in Python, `forkedId` in TypeScript) differs from the original session ID. Resuming the original session still continues the JWT thread, which confirms the fork did not modify the original history.

## Resume across hosts

Session files are local to the machine that created them. To resume a session on a different host (CI workers, ephemeral containers, serverless), pass a session store or move the session file. Alternatively, skip resuming and pass the results into a fresh session:

* **Pass a session store.** Attach a [`sessionStore` / `session_store` adapter](/docs/en/agent-sdk/session-storage) so the SDK mirrors transcripts to your own backend and another host can resume them. The store lookup key derives from the working directory, so resume from a `cwd` matching the original run's.

* **Move the session file.** Persist `~/.claude/projects/<encoded-cwd>/<session-id>.jsonl` from the first run and restore it inside any directory under `~/.claude/projects/` on the new host before calling `resume`.

  Claude Code searches beyond the current project directory to find the ID; see [Resume a session](/docs/en/sessions#where-the-session-picker-looks) for the exact lookup order and how duplicate copies are handled. Before Claude Code v2.1.223, the lookup was scoped to the current project directory and its git worktrees; SDK versions that bundle an older CLI still behave this way.

* **Don't rely on session resume.** Capture the results you need (analysis output, decisions, file diffs) as application state and pass them into a fresh session's prompt. This is often more robust than shipping transcript files around.
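
The last two options can be sketched without the SDK. Both helpers below are hypothetical: `copy_session` moves a transcript between two directory trees, assuming the archive is a path both hosts can reach (such as a CI cache), and `handoff_prompt` packs saved results into a fresh prompt using an illustrative layout.

```python
import json
import shutil
import tempfile
from pathlib import Path
from typing import Any


# Hypothetical helper: works for both export and restore.
def copy_session(session_id: str, source_root: Path, target_root: Path) -> Path:
    """Copy <dir>/<session_id>.jsonl between roots, keeping the <dir> name."""
    matches = list(source_root.glob(f"*/{session_id}.jsonl"))
    if len(matches) != 1:
        raise LookupError(f"expected one transcript, found {len(matches)}")
    source = matches[0]
    target = target_root / source.parent.name / source.name
    target.parent.mkdir(parents=True, exist_ok=True)
    shutil.copy2(source, target)
    return target


# Hypothetical helper: the prompt layout is an illustrative choice.
def handoff_prompt(results: dict[str, Any], task: str) -> str:
    """Build a fresh-session prompt from results saved as application state."""
    saved = json.dumps(results, indent=2)
    return f"Results from an earlier run:\n{saved}\n\nNext task: {task}"


with tempfile.TemporaryDirectory() as tmp_dir:
    # Temporary stand-ins for each host's projects directory and the archive
    old_host, archive, new_host = (
        Path(tmp_dir) / name for name in ("old", "archive", "new")
    )
    (old_host / "-Users-me-proj").mkdir(parents=True)
    (old_host / "-Users-me-proj" / "abc.jsonl").write_text("{}\n", encoding="utf-8")

    copy_session("abc", old_host, archive)  # After the first run
    restored = copy_session("abc", archive, new_host)  # Before calling resume
    restored_name = restored.relative_to(new_host).as_posix()

print(restored_name)  # -Users-me-proj/abc.jsonl
print(handoff_prompt({"decision": "use JWT"}, "Implement the refactor"))
```

Keeping the original directory name should also suit older CLI versions, provided the new host uses the same working directory.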

Both SDKs expose functions for enumerating sessions on disk and reading their messages: [`listSessions()`](/docs/en/agent-sdk/typescript#listsessions) and [`getSessionMessages()`](/docs/en/agent-sdk/typescript#getsessionmessages) in TypeScript, [`list_sessions()`](/docs/en/agent-sdk/python#list_sessions) and [`get_session_messages()`](/docs/en/agent-sdk/python#get_session_messages) in Python. Use them to build custom session pickers, cleanup logic, or transcript viewers.
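
A session picker mostly needs sorting and formatting. The sketch below assumes each entry from `list_sessions()` exposes `session_id`, `summary`, and `last_modified` (milliseconds since the epoch); check those names against the reference before relying on them. The `picker_rows` helper and the sample entries are hypothetical.

```python
from datetime import datetime, timezone
from types import SimpleNamespace
from typing import Any, Iterable


# Hypothetical helper. Assumed fields: session_id, summary, last_modified (ms).
def picker_rows(sessions: Iterable[Any], limit: int = 10) -> list[str]:
    """Format the newest sessions as numbered rows for a picker."""
    newest_first = sorted(sessions, key=lambda s: s.last_modified, reverse=True)
    rows = []
    for number, session in enumerate(newest_first[:limit], start=1):
        # Convert milliseconds to seconds and display the time in UTC
        when = datetime.fromtimestamp(session.last_modified / 1000, tz=timezone.utc)
        rows.append(
            f"{number}. {when:%Y-%m-%d %H:%M} {session.summary} ({session.session_id})"
        )
    return rows


# Stand-ins for entries returned by list_sessions()
sample = [
    SimpleNamespace(session_id="abc", summary="JWT refactor", last_modified=1_700_000_000_000),
    SimpleNamespace(session_id="def", summary="OAuth2 outline", last_modified=1_700_003_600_000),
]

for row in picker_rows(sample):
    print(row)
```

The ID of the chosen row is what you would pass to `resume`.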

Both SDKs also expose functions for looking up and mutating individual sessions: [`get_session_info()`](/docs/en/agent-sdk/python#get_session_info), [`rename_session()`](/docs/en/agent-sdk/python#rename_session), and [`tag_session()`](/docs/en/agent-sdk/python#tag_session) in Python, and [`getSessionInfo()`](/docs/en/agent-sdk/typescript#getsessioninfo), [`renameSession()`](/docs/en/agent-sdk/typescript#renamesession), and [`tagSession()`](/docs/en/agent-sdk/typescript#tagsession) in TypeScript. Use them to organize sessions by tag or give them human-readable titles.

## Related resources

* [How the agent loop works](/docs/en/agent-sdk/agent-loop): Understand turns, messages, and context accumulation within a session
* [File checkpointing](/docs/en/agent-sdk/file-checkpointing): Snapshot and revert file changes the agent made within a session
* [Python `ClaudeAgentOptions`](/docs/en/agent-sdk/python#claudeagentoptions): Full session option reference for Python
* [TypeScript `Options`](/docs/en/agent-sdk/typescript#options): Full session option reference for TypeScript