# Extend agents with skills
Source: https://code.claude.com/docs/en/agent-sdk/skills

Control which skills Claude can invoke in Claude Agent SDK sessions, dispatch commands by name, and author skills your sessions discover

Agent Skills extend Claude with specialized capabilities that Claude invokes when relevant. Skills are packaged as `SKILL.md` files containing instructions, descriptions, and optional supporting resources. This page also covers [commands in Agent SDK sessions](#commands-in-agent-sdk-sessions).

For more information about skills, including benefits, architecture, and authoring guidelines, see the [Agent Skills overview](https://platform.claude.com/docs/en/agents-and-tools/agent-skills/overview).

## How skills work with the Agent SDK

When using the Claude Agent SDK, skills are:

* **Defined as filesystem artifacts**: you create each skill as a `SKILL.md` file in its own directory, such as `.claude/skills/<name>/SKILL.md`
* **Loaded from filesystem**: the SDK loads skills from the filesystem locations governed by `settingSources` (TypeScript) or `setting_sources` (Python)
* **Automatically discovered**: once filesystem settings load, the SDK discovers skill metadata at startup from user and project directories, and loads the full content when Claude invokes the skill
* **Model-invoked**: Claude autonomously chooses when to use them based on context
* **User-invoked**: you dispatch a skill directly by sending `/<name>` in a prompt. See [Commands in Agent SDK sessions](#commands-in-agent-sdk-sessions)
* **Scoped via the `skills` option**: discovered skills are enabled by default. Pass a list of skill names, `"all"`, or `[]` to control which skills Claude can invoke

Unlike subagents, which you can define in the [`agents` option](/docs/en/agent-sdk/subagents#programmatic-definition-recommended), you create skills as files on disk. The SDK doesn't provide a programmatic API for registering them.

> [!NOTE]
>
> Skills are discovered through the filesystem setting sources. With default `query()` options, the SDK loads user and project sources, so skills in `~/.claude/skills/`, `<cwd>/.claude/skills/`, and `.claude/skills/` in any parent directory of `<cwd>` up to the repository root are available.
>
> The project source also covers `<dir>/.claude/skills/` in each directory you pass through `additionalDirectories` (TypeScript) or `add_dirs` (Python), because the SDK passes those directories to Claude Code as [`--add-dir`](/docs/en/skills#skills-from-additional-directories).
>
> If you set `settingSources` explicitly, include `'project'` to keep project and added-directory skills and `'user'` to keep your personal skills, or use the [`plugins` option](/docs/en/agent-sdk/plugins) to load skills from a specific path.
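
The locations in the note above can be sketched as a directory walk. This is a minimal model, not the SDK's discovery code: `candidate_skill_dirs` is a hypothetical helper, it assumes a `.git` entry marks the repository root, and the order of the returned paths says nothing about precedence.

```python
from pathlib import Path


def candidate_skill_dirs(cwd, home, add_dirs=(), sources=("user", "project")):
    """Hypothetical helper: list directories where skills may be found."""
    dirs = []
    if "user" in sources:
        dirs.append(Path(home) / ".claude" / "skills")
    if "project" in sources:
        start = Path(cwd).resolve()
        for directory in (start, *start.parents):
            dirs.append(directory / ".claude" / "skills")
            # Assumption: a .git entry marks the repository root.
            # Without one, this sketch walks up to the filesystem root.
            if (directory / ".git").exists():
                break
        # Added directories belong to the project source
        dirs.extend(Path(d).resolve() / ".claude" / "skills" for d in add_dirs)
    return dirs


# Print only the candidate directories that exist on this machine
for path in candidate_skill_dirs(Path.cwd(), Path.home()):
    if path.is_dir():
        print(path)
```

Dropping `"project"` from `sources` removes the added directories as well, which mirrors the rule in the note.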

## Use skills with the Agent SDK

Set the `skills` option on `query()` to control which skills Claude can invoke in the main conversation. When omitted, discovered skills are enabled and the Skill tool is available, matching CLI behavior. Pass `"all"` to let Claude invoke every discovered skill, a list of skill names to allow only those, or `[]` to let Claude invoke none.

For example, to let Claude invoke only two named skills:

```python Python theme={null}
from claude_agent_sdk import ClaudeAgentOptions

options = ClaudeAgentOptions(skills=["pdf", "docx"])
```

```typescript TypeScript theme={null}
const options = { skills: ["pdf", "docx"] };
```

### Set up skills in a session

When you set `skills`, the SDK adds the skills you enable to `allowedTools` automatically. If you also pass an explicit `tools` list, include `"Skill"` in that list so Claude can invoke skills.
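
If you build the `tools` list in code, a small guard keeps `"Skill"` from being dropped by accident. This is a minimal sketch; `with_skill_tool` is a hypothetical helper, not part of the SDK.

```python
def with_skill_tool(tools):
    """Hypothetical helper: return a copy of tools that includes "Skill"."""
    return list(tools) if "Skill" in tools else [*tools, "Skill"]


tools = with_skill_tool(["Read", "Grep"])
print(tools)  # ['Read', 'Grep', 'Skill']
```

You would then pass the result as the `tools` option alongside `skills`.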

Once the session is configured, the SDK discovers skills from the filesystem, and Claude invokes them when they're relevant to the user's request.

The following example enables every discovered skill in a session and pre-approves the tools that skills commonly need. It sets `cwd` to the process's current working directory, so run it from a project that has a `.claude/skills/` directory in the current directory or in any parent up to the repository root:

```python Python theme={null}
import asyncio
import os

from claude_agent_sdk import query, ClaudeAgentOptions


async def main():
    options = ClaudeAgentOptions(
        cwd=os.getcwd(),  # .claude/skills/ here or in a parent directory
        setting_sources=["user", "project"],  # Load skills from filesystem
        skills="all",  # Let Claude invoke every discovered skill
        allowed_tools=["Read", "Write", "Bash"],
    )

    async for message in query(
        prompt="Help me process this PDF document", options=options
    ):
        print(message)


asyncio.run(main())
```

```typescript TypeScript theme={null}
import { query } from "@anthropic-ai/claude-agent-sdk";

for await (const message of query({
  prompt: "Help me process this PDF document",
  options: {
    cwd: process.cwd(), // .claude/skills/ here or in a parent directory
    settingSources: ["user", "project"], // Load skills from filesystem
    skills: "all", // Let Claude invoke every discovered skill
    allowedTools: ["Read", "Write", "Bash"]
  }
})) {
  console.log(message);
}
```

### Confirm skills loaded

Near the start of the stream, the SDK yields a system message with subtype `init`. Check its `skills` array to confirm your skills loaded before Claude starts working. The array includes the user-invocable skills that you have defined with a `description` or `when_to_use` frontmatter field, along with [bundled skills included with Claude Code](/docs/en/skills#bundled-skills).

The array lists user-invocable skills only. A skill with [`user-invocable: false`](/docs/en/skills#control-who-invokes-a-skill) in its frontmatter loads and remains available to Claude, but doesn't appear in the array. The `skills` option doesn't filter the array: it lists the same skills whether or not they're in your `skills` list.
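
One way to run this check is to compare the names you expect against the init message. This sketch assumes the Python SDK exposes the array as a list of name strings at `message.data["skills"]`, the same way it exposes `slash_commands`. `missing_skills` is a hypothetical helper, and the sample message is a stand-in for a real one.

```python
from types import SimpleNamespace


def missing_skills(message, expected):
    """Hypothetical helper: return expected names absent from an init message.

    Returns None for any message that isn't the init message.
    """
    if getattr(message, "subtype", None) != "init":
        return None
    # Assumption: the skills array is a list of name strings under data
    loaded = set(message.data.get("skills", []))
    return sorted(set(expected) - loaded)


# Stand-in for the system message the SDK yields
init = SimpleNamespace(subtype="init", data={"skills": ["pdf", "code-review"]})
print(missing_skills(init, ["pdf", "docx"]))  # ['docx']
```

Call it on each message inside your `query()` loop, and leave `user-invocable: false` skills out of `expected`, since they never appear in the array.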

### Allow only specific skills

To let Claude invoke only specific skills, pass their names in the `skills` list:

* **Your own skills**: the skill's directory name
* **Plugin skills**: `plugin:skill`
* **Name clashes in `additionalDirectories` or `add_dirs`**: a skill in one of those directories gets a [prefixed name](/docs/en/skills#how-a-skill-gets-its-command-name) when its name clashes with an enterprise, personal, or project skill, or with a skill in a directory added earlier. List it by the prefixed name. For example, if `../api` and `../web` each hold a `verify` skill, you add them in that order, and no other `verify` skill exists, list them as `verify` and `web:verify`. Requires Claude Code v2.1.309 or later

The `skills` list takes exact skill names only. If an entry can't work as an exact name, `query()` rejects the list before the session starts. See [Invalid skill name error](#invalid-skill-name-error) for the name rules and the error each SDK raises.
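
The clash rule can be sketched as a first-come pass over the added directories. `added_dir_skill_names` is a hypothetical helper, and using the directory's last path component as the prefix is an assumption drawn from the `web:verify` example; the linked naming rules are the authority.

```python
from pathlib import PurePath


def added_dir_skill_names(existing, added):
    """Hypothetical helper: predict names for skills in added directories.

    existing: enterprise, personal, and project skill names
    added: (directory, skill names) pairs, in the order they were added
    """
    taken = set(existing)
    names = []
    for directory, skills in added:
        for skill in skills:
            if skill in taken:
                # Assumption: the prefix is the directory's last component
                names.append(f"{PurePath(directory).name}:{skill}")
            else:
                names.append(skill)
            taken.add(skill)
    return names


added = [("../api", ["verify"]), ("../web", ["verify"])]
print(added_dir_skill_names([], added))  # ['verify', 'web:verify']
```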

Claude doesn't see unlisted skills and the Skill tool rejects them, but their files remain on disk and stay reachable through Read and Bash. Restricting the list doesn't restrict subagents or [dispatch by name](#dispatch-commands-by-name).

To let Claude invoke every discovered skill, pass `skills: "all"` rather than a wildcard.
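
The sketch below models how the `skills` option affects the two invocation paths in the main conversation. Both functions are hypothetical, and the model ignores frontmatter that restricts Claude's own invocation.

```python
def claude_can_invoke(name, discovered, skills=None):
    """Hypothetical model: can Claude invoke this skill with the Skill tool?"""
    if name not in discovered:
        return False
    # Omitting the option or passing "all" enables every discovered skill
    if skills is None or skills == "all":
        return True
    return name in skills


def can_dispatch(name, user_invocable):
    """Hypothetical model: dispatch by /<name> ignores the skills option."""
    return name in user_invocable


discovered = {"pdf", "docx"}
print(claude_can_invoke("docx", discovered, skills=["pdf"]))  # False
print(can_dispatch("docx", user_invocable=discovered))  # True
```

The second result is the point to remember: the list scopes what Claude chooses on its own, not what you can send as a command.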

## Commands in Agent SDK sessions

A command is anything you run by sending `/<name>` in a prompt. Commands differ in what backs them:

* **Built-in commands**: execute logic coded into the Claude Code process the SDK runs, for example `/compact`
* **Bundled skills**: prompt artifacts included with Claude Code, for example `/code-review`
* **Your skills**: prompt artifacts that you author, each a directory holding a `SKILL.md` file. A user-invocable skill's name becomes a command automatically, so you dispatch your own `/security-check` the same way you run a built-in
* **Custom command files**: flat Markdown files in `.claude/commands/` whose filenames become command names. This older format behaves the same way, and skills are its recommended successor

By default, both you and Claude can invoke any skill. You can restrict either path through the skill's [frontmatter](/docs/en/skills#control-who-invokes-a-skill). For definitions of command and skill, see the glossary's [Command](/docs/en/glossary#command) and [Skill](/docs/en/glossary#skill) entries. See [Commands in Claude Code](/docs/en/commands) for every built-in and [Extend Claude with skills](/docs/en/skills) for the complete guide to both artifact forms.

### Discover available commands

Through the SDK, you can dispatch commands that work without an interactive terminal. The `slash_commands` field of the `system/init` message lists the commands available in your session. Commands that need an interactive terminal, such as `/theme` and `/terminal-setup`, don't appear in the list. Read the field when your session starts:

```typescript TypeScript theme={null}
import { query } from "@anthropic-ai/claude-agent-sdk";

for await (const message of query({
  prompt: "Hello Claude",
  options: { maxTurns: 1 }
})) {
  if (message.type === "system" && message.subtype === "init") {
    console.log("Available commands:", message.slash_commands);
  }
}
```

```python Python theme={null}
import asyncio
from claude_agent_sdk import query, ClaudeAgentOptions, SystemMessage


async def main():
    async for message in query(prompt="Hello Claude", options=ClaudeAgentOptions(max_turns=1)):
        if isinstance(message, SystemMessage) and message.subtype == "init":
            print("Available commands:", message.data["slash_commands"])


asyncio.run(main())
```

The printed list mixes built-in commands, bundled skills, your user-invocable skills, and `.claude/commands/` files:

```text theme={null}
Available commands: ["clear", "compact", "context", "usage", "code-review", "verify", "security-check", ...]
```

A skill with [`user-invocable: false`](/docs/en/skills#control-who-invokes-a-skill) in its frontmatter doesn't appear in this list or in the `skills` array from [Confirm skills loaded](#confirm-skills-loaded). Sessions that configure [MCP servers](/docs/en/agent-sdk/mcp) can also expose [MCP prompts as commands](/docs/en/mcp#use-mcp-prompts-as-commands).

### Dispatch commands by name

To run a command, start your prompt string with `/<name>`. Dispatch doesn't depend on the `skills` option. Sending `/<name>` runs a user-invocable skill even when your `skills` list omits it. Commands that act on conversation history, such as `/compact`, need prior messages to work with.

A `/<name>` that matches neither a command in the session nor a built-in Claude Code command doesn't fail the query. Claude Code sends the prompt to Claude as an ordinary message, with a note that the command didn't run, so the query spends a model turn and returns Claude's reply. Before v2.1.274, a `/<name>` that matched nothing returned `Unknown command: /<name>` as the result without a model turn.

A `/<name>` that matches a built-in Claude Code command that isn't available in the session, such as `/theme`, returns `/theme isn't available in this environment.` as the result without a model turn.
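
These cases can be sketched as a single lookup, which you could use to catch a mistyped command before it spends a model turn. This models the behavior from v2.1.274 onward. `dispatch_outcome` and its return labels are hypothetical, and the sample command sets are illustrative rather than complete.

```python
import re


def dispatch_outcome(prompt, session_commands, builtin_commands):
    """Hypothetical helper: predict how a prompt is handled."""
    match = re.match(r"/(\S+)", prompt)
    if match is None:
        return "message"  # No leading /<name>, so it's an ordinary prompt
    name = match.group(1)
    if name in session_commands:
        return "runs"
    if name in builtin_commands:
        return "unavailable"  # Result returned without a model turn
    return "message"  # Sent to Claude with a note that the command didn't run


session = {"compact", "security-check"}  # Illustrative slash_commands values
builtins = {"compact", "theme"}  # Illustrative subset of built-ins

print(dispatch_outcome("/security-check", session, builtins))  # runs
print(dispatch_outcome("/theme", session, builtins))  # unavailable
print(dispatch_outcome("/securty-check", session, builtins))  # message
```

In practice, `session_commands` would come from the init message's `slash_commands` field.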

> [!NOTE]
>
> When a command reaches the `maxTurns` / `max_turns` limit, the query ends with an error result instead of `success`. For the error-result contract, see [Handle the result](/docs/en/agent-sdk/agent-loop#handle-the-result). If your command might hit the limit, do one of these:
>
> * Set `maxTurns` high enough for the work to complete.
> * Wrap the `query()` loop in `try`/`catch` in TypeScript or `try`/`except` in Python, because a single-shot `query()` throws after yielding the error result.
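
A minimal sketch of the `try`/`except` approach follows. To stay self-contained, it uses a stand-in `ResultMessage` class and a fake stream in place of `query()`. `run_command`, `fake_query`, and the exception type are hypothetical, and the `error_max_turns` subtype is assumed here; check the result contract linked above.

```python
import asyncio
from dataclasses import dataclass
from typing import Optional


@dataclass
class ResultMessage:
    """Stand-in: import the real class from claude_agent_sdk instead."""

    subtype: str
    result: Optional[str] = None


async def run_command(messages):
    """Hypothetical helper: return (subtype, text) even if the stream raises."""
    subtype, text = None, None
    try:
        async for message in messages:
            if isinstance(message, ResultMessage):
                subtype, text = message.subtype, message.result
    except Exception as error:
        # The error result was recorded before the stream raised
        print(f"Session ended with an error: {error}")
    return subtype, text


async def fake_query():
    """Hypothetical stream: yield an error result, then raise."""
    yield ResultMessage("error_max_turns")  # Assumed subtype name
    raise RuntimeError("stand-in error")


outcome = asyncio.run(run_command(fake_query()))
print(outcome)  # ('error_max_turns', None)
```

Recording the result before the exception lets the caller tell a turn-limit stop from a failure that produced no result at all.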

### Compact history with `/compact`

The `/compact` command reduces the size of your conversation history by summarizing older messages while preserving important context. Compaction needs an existing conversation with enough prior messages to summarize. This example has a conversation first, then compacts it and reads the `compact_boundary` system message that reports the result:

```typescript TypeScript theme={null}
import { query } from "@anthropic-ai/claude-agent-sdk";

// Compaction needs existing history, so have a conversation first
try {
  for await (const message of query({
    prompt: "Explain what this project does",
    options: { maxTurns: 2 }
  })) {
    if (message.type === "result" && message.subtype === "success") {
      console.log(message.result);
    }
  }
} catch (error) {
  // A single-shot query() throws after yielding an error result.
  // Catch it so the follow-up query below still runs.
  console.error(`Session ended with an error: ${error}`);
}

// Compact the same conversation
for await (const message of query({
  prompt: "/compact",
  options: { continue: true, maxTurns: 1 }
})) {
  if (message.type === "system" && message.subtype === "compact_boundary") {
    console.log("Compaction completed");
    console.log("Pre-compaction tokens:", message.compact_metadata.pre_tokens);
    console.log("Trigger:", message.compact_metadata.trigger);
    // Example output:
    // Compaction completed
    // Pre-compaction tokens: 1842
    // Trigger: manual
  }
}
```

```python Python theme={null}
import asyncio
from claude_agent_sdk import query, ClaudeAgentOptions, ResultMessage, SystemMessage


async def main():
    # Compaction needs existing history, so have a conversation first
    try:
        async for message in query(
            prompt="Explain what this project does",
            options=ClaudeAgentOptions(max_turns=2),
        ):
            if isinstance(message, ResultMessage) and message.subtype == "success":
                print(message.result)
    except Exception as error:
        # A single-shot query() raises after yielding an error result.
        # Catch it so the follow-up query below still runs.
        print(f"Session ended with an error: {error}")

    # Compact the same conversation
    async for message in query(
        prompt="/compact",
        options=ClaudeAgentOptions(continue_conversation=True, max_turns=1),
    ):
        if isinstance(message, SystemMessage) and message.subtype == "compact_boundary":
            print("Compaction completed")
            print("Pre-compaction tokens:", message.data["compact_metadata"]["pre_tokens"])
            print("Trigger:", message.data["compact_metadata"]["trigger"])
            # Example output:
            # Compaction completed
            # Pre-compaction tokens: 1842
            # Trigger: manual


asyncio.run(main())
```

> [!NOTE]
>
> A `compact_boundary` message arrives only when compaction actually runs. When a continued session has messages but nothing `/compact` can summarize, the run still ends with a `success` result rather than an error, and no `compact_boundary` message arrives. The result text then carries the reason, for example `Not enough messages to compact.` when the session holds a prompt but no reply from Claude yet.
>
> A fresh one-shot `query()` call starts with empty context, so use this pattern in a session with prior turns, for example in [streaming input mode](/docs/en/agent-sdk/streaming-vs-single-mode) or when resuming a session.
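
Because both outcomes end in `success`, the boundary message is the signal to check. This minimal sketch uses stand-in message classes and a fake stream so it runs without a session; `compaction_report` and `nothing_to_compact` are hypothetical names.

```python
import asyncio
from dataclasses import dataclass
from typing import Optional


@dataclass
class SystemMessage:
    """Stand-in: import the real class from claude_agent_sdk instead."""

    subtype: str
    data: dict


@dataclass
class ResultMessage:
    """Stand-in: import the real class from claude_agent_sdk instead."""

    subtype: str
    result: Optional[str] = None


async def compaction_report(messages):
    """Hypothetical helper: report whether /compact ran, and why not."""
    pre_tokens, reason = None, None
    async for message in messages:
        if isinstance(message, SystemMessage) and message.subtype == "compact_boundary":
            pre_tokens = message.data["compact_metadata"]["pre_tokens"]
        elif isinstance(message, ResultMessage) and message.subtype == "success":
            reason = message.result
    if pre_tokens is not None:
        return f"Compacted from {pre_tokens} tokens"
    return f"Not compacted: {reason}"


async def nothing_to_compact():
    """Hypothetical stream: success result with no boundary message."""
    yield ResultMessage("success", "Not enough messages to compact.")


report = asyncio.run(compaction_report(nothing_to_compact()))
print(report)  # Not compacted: Not enough messages to compact.
```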

### Reset context with `/clear`

The `/clear` command resets the conversation to an empty context, so subsequent prompts start with no prior conversation history. The previous conversation remains on disk. You can return to that conversation by passing its session ID to the [`resume` option](/docs/en/agent-sdk/sessions#resume-by-id).

`/clear` is useful in [streaming input mode](/docs/en/agent-sdk/streaming-vs-single-mode), where you send multiple prompts over a single connection. For one-shot calls, start a fresh `query()` instead, since each fresh call already begins with empty context.
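
To return to a cleared conversation, you need its session ID, so it helps to record IDs as messages arrive. This sketch assumes that result messages carry a `session_id` attribute and that the conversation after `/clear` reports a new ID. `SessionLog` and the sample IDs are hypothetical.

```python
from types import SimpleNamespace


class SessionLog:
    """Hypothetical helper: remember session IDs in the order first seen."""

    def __init__(self):
        self.ids = []

    def record(self, message):
        # Assumption: result messages expose session_id; others are skipped
        session_id = getattr(message, "session_id", None)
        if session_id and session_id not in self.ids:
            self.ids.append(session_id)

    def previous(self):
        """Return the ID seen before the latest one, or None."""
        return self.ids[-2] if len(self.ids) >= 2 else None


log = SessionLog()
log.record(SimpleNamespace(session_id="before-clear"))  # Hypothetical ID
log.record(SimpleNamespace(session_id="after-clear"))  # Hypothetical ID
print(log.previous())  # before-clear
```

Pass the recorded ID as the `resume` option when you want the earlier conversation back.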

## Create skills

Create each skill as a directory containing a `SKILL.md` file with YAML frontmatter and Markdown content. The `description` field determines when Claude invokes your skill.

**Example directory structure**:

```text theme={null}
.claude/skills/security-check/
└── SKILL.md
```

### Choose a discovery level

Save skills at either of the two most common [discovery levels](/docs/en/skills#where-skills-live):

* **Project skills**: `.claude/skills/`, available only in the current project
* **Personal skills**: `~/.claude/skills/`, available across all your projects
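
Because skills are plain files, your application can write them before it starts a session. This is a minimal sketch: `write_skill` is a hypothetical helper, the `changelog` skill is made up for illustration, and the demo writes to a temporary directory.

```python
import json
import tempfile
from pathlib import Path


def write_skill(base, name, description, body):
    """Hypothetical helper: write <base>/.claude/skills/<name>/SKILL.md."""
    skill_dir = Path(base) / ".claude" / "skills" / name
    skill_dir.mkdir(parents=True, exist_ok=True)
    # JSON quoting keeps characters such as ":" from breaking the YAML
    quoted = json.dumps(description, ensure_ascii=False)
    path = skill_dir / "SKILL.md"
    path.write_text(
        f"---\nname: {name}\ndescription: {quoted}\n---\n\n{body}\n",
        encoding="utf-8",
    )
    return path


with tempfile.TemporaryDirectory() as project:
    # Hypothetical skill name and content
    path = write_skill(project, "changelog", "Draft a changelog entry", "Summarize recent changes.")
    print(path.read_text(encoding="utf-8"))
```

Pass your project root as `base` for a project skill, or `Path.home()` for a personal skill.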

If you have existing custom command files in `.claude/commands/`, they keep working. A command file at `.claude/commands/deploy.md` creates `/deploy` and works the same way as a skill at `.claude/skills/deploy/SKILL.md` would. If a command file and a skill share a name, see [Resolve skills that share a name](/docs/en/skills#resolve-skills-that-share-a-name) for which one runs. The SDK loads `.claude/commands/` and `~/.claude/commands/` files from the same two scopes as skills. See [Extend Claude with skills](/docs/en/skills) for the complete guide to both artifact forms.
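
If you're moving from command files to skills, you can look for names defined in both forms. This sketch checks one scope at a time and only top-level command files; `shared_names` is a hypothetical helper, and it doesn't decide which artifact runs.

```python
from pathlib import Path


def shared_names(base):
    """Hypothetical helper: names defined as both a command file and a skill."""
    claude_dir = Path(base) / ".claude"
    # deploy.md in commands/ provides the name "deploy"
    commands = {path.stem for path in (claude_dir / "commands").glob("*.md")}
    # deploy/SKILL.md in skills/ also provides the name "deploy"
    skills = {path.parent.name for path in (claude_dir / "skills").glob("*/SKILL.md")}
    return sorted(commands & skills)


print("Project scope:", shared_names(Path.cwd()))
print("Personal scope:", shared_names(Path.home()))
```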

### Create and dispatch your first skill

To see the full flow, create `.claude/skills/security-check/SKILL.md`:

```markdown theme={null}
---
name: security-check
description: Run a security vulnerability scan
---

Analyze the codebase for security vulnerabilities including:
- SQL injection risks
- XSS vulnerabilities
- Exposed credentials
- Insecure configurations
```

Once the file exists, the skill is available through the SDK. Claude invokes it when a request matches its description, and you can dispatch it directly:

```typescript TypeScript theme={null}
import { query } from "@anthropic-ai/claude-agent-sdk";

for await (const message of query({
  prompt: "/security-check",
  options: { maxTurns: 10 }
})) {
  if (message.type === "result" && message.subtype === "success") {
    console.log(message.result);
  }
}
```

```python Python theme={null}
import asyncio
from claude_agent_sdk import query, ClaudeAgentOptions, ResultMessage


async def main():
    async for message in query(
        prompt="/security-check", options=ClaudeAgentOptions(max_turns=10)
    ):
        if isinstance(message, ResultMessage) and message.subtype == "success":
            print(message.result)


asyncio.run(main())
```

A successful run ends with a `success` result whose text carries the scan findings. Against a small Express app with seeded issues, the result text begins:

```text theme={null}
**Security scan of `app.js` — 4 findings (most severe first):**

1. **SQL Injection** (line 8) — `req.query.name` is concatenated directly into the SQL string. Trivially exploitable (`' OR '1'='1`, `'; DROP TABLE users;--`). **Fix:** use parameterized queries, e.g. `db.query("SELECT * FROM users WHERE name = ?", [req.query.name], cb)`.
...
```

The skill's name also appears in the init message's `slash_commands` array.

> [!NOTE]
>
> Claude Code includes bundled `code-review` and `verify` skills. If you name a `.claude/commands/` file after one of them, for example `.claude/commands/code-review.md`, the file's command shadows the bundled skill and `slash_commands` lists the name once.

## Pre-approve tools for skills

> [!NOTE]
>
> In SDK sessions, you can pre-approve tools for a project or personal skill with the skill's [`allowed-tools`](/docs/en/skills#pre-approve-tools-for-a-skill) frontmatter or with the `allowedTools` option (`allowed_tools` in Python) in your query configuration. If your organization sets [`allowManagedPermissionRulesOnly`](/docs/en/settings-reference#allowmanagedpermissionrulesonly) in managed settings, Claude Code ignores both. Skills [synced from claude.ai](/docs/en/skills#how-claude-code-handles-the-frontmatter-of-a-synced-skill) follow their own frontmatter rules.
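
For the frontmatter route, a sketch of the security-check skill with its own pre-approved tools might look like this. The YAML list form is an assumption; check the linked `allowed-tools` reference for the accepted syntax.

```markdown
---
name: security-check
description: Run a security vulnerability scan
# Assumption: allowed-tools accepts a YAML list
allowed-tools:
  - Read
  - Grep
  - Glob
---

Analyze the codebase for security vulnerabilities.
```

Frontmatter keeps the approval with the skill file, while `allowedTools` keeps it in your query configuration.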

Skills run with the session's tools. The example below pre-approves `Read`, `Grep`, and `Glob` with `allowedTools` (`allowed_tools` in Python), so Claude can inspect files while running the [security-check skill](#create-and-dispatch-your-first-skill) without stopping for approval:

```python Python theme={null}
import asyncio

from claude_agent_sdk import query, ClaudeAgentOptions

options = ClaudeAgentOptions(
    setting_sources=["user", "project"],  # Load skills from filesystem
    skills="all",
    allowed_tools=["Read", "Grep", "Glob"],
)


async def main():
    async for message in query(prompt="Check this project for security issues", options=options):
        print(message)


asyncio.run(main())
```

```typescript TypeScript theme={null}
import { query } from "@anthropic-ai/claude-agent-sdk";

for await (const message of query({
  prompt: "Check this project for security issues",
  options: {
    settingSources: ["user", "project"], // Load skills from filesystem
    skills: "all",
    allowedTools: ["Read", "Grep", "Glob"]
  }
})) {
  console.log(message);
}
```

In the stream, the skill invocation appears as a Skill tool use, followed by Read calls on the project files. The run ends with a `success` result whose text carries the findings.

The `allowedTools` list pre-approves the named tools; it doesn't block Claude from requesting other tools. For the full permission flow, including permission modes and the `canUseTool` callback, see [Permissions](/docs/en/agent-sdk/permissions).
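
To confirm the skill ran without reading every message, you can collect tool names from the stream. This minimal sketch uses trimmed stand-ins for the SDK's `AssistantMessage` and `ToolUseBlock` classes, keeping only the fields it reads; `tool_names` is a hypothetical helper.

```python
from dataclasses import dataclass


@dataclass
class ToolUseBlock:
    """Stand-in: import the real class from claude_agent_sdk instead."""

    name: str


@dataclass
class AssistantMessage:
    """Stand-in: import the real class from claude_agent_sdk instead."""

    content: list


def tool_names(message):
    """Hypothetical helper: names of the tools an assistant message calls."""
    if not isinstance(message, AssistantMessage):
        return []
    return [block.name for block in message.content if isinstance(block, ToolUseBlock)]


# Stand-in stream: a Skill tool use followed by a Read call
stream = [AssistantMessage([ToolUseBlock("Skill")]), AssistantMessage([ToolUseBlock("Read")])]
used = [name for message in stream for name in tool_names(message)]
print(used)  # ['Skill', 'Read']
```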

## Troubleshooting

### Skills not found

**Check the `settingSources` configuration**: the SDK discovers skills through the `user` and `project` setting sources. If you set `settingSources`/`setting_sources` explicitly and omit those sources, the SDK doesn't load skills:

```python Python theme={null}
from claude_agent_sdk import ClaudeAgentOptions

# Skills not loaded: setting_sources excludes user and project
options = ClaudeAgentOptions(setting_sources=[], skills="all")

# Skills loaded: user and project sources included
options = ClaudeAgentOptions(
    setting_sources=["user", "project"],
    skills="all",
)
```

```typescript TypeScript theme={null}
// Skills not loaded: settingSources excludes user and project
const optionsWithoutSkills = {
  settingSources: [],
  skills: "all"
};

// Skills loaded: user and project sources included
const optionsWithSkills = {
  settingSources: ["user", "project"],
  skills: "all"
};
```

For which skill directories each source loads, see the [filesystem sources table](/docs/en/agent-sdk/claude-code-features#control-filesystem-settings-with-settingsources). For more details on `settingSources`/`setting_sources`, see the [TypeScript SDK reference](/docs/en/agent-sdk/typescript#settingsource) or [Python SDK reference](/docs/en/agent-sdk/python#settingsource).

**Check working directory**: the SDK loads skills from `.claude/skills/` in the `cwd` option and in every parent directory up to the repository root. Ensure `cwd` points at or below the directory containing `.claude/skills/`, within the same repository:

```python Python theme={null}
from claude_agent_sdk import ClaudeAgentOptions

# Point cwd at or below the directory containing .claude/skills/
options = ClaudeAgentOptions(
    cwd="/path/to/project",  # .claude/skills/ here or in a parent directory
    setting_sources=["user", "project"],  # Loads skills from these sources
    skills="all",
)
```

```typescript TypeScript theme={null}
// Ensure your cwd points to the directory containing .claude/skills/
const options = {
  cwd: "/path/to/project", // .claude/skills/ here or in a parent directory
  settingSources: ["user", "project"], // Loads skills from these sources
  skills: "all"
};
```

See [Use skills with the Agent SDK](#use-skills-with-the-agent-sdk) for the complete pattern.

**Verify filesystem location**:

```bash theme={null}
# Check project skills
ls .claude/skills/*/SKILL.md

# Check personal skills
ls ~/.claude/skills/*/SKILL.md
```

### Skill not being used

**Check the `skills` option**: if you passed a `skills` list, confirm the skill's name is included. When Claude tries to invoke an unlisted skill, the Skill tool returns `Skill <name> is not in this session's skills allowlist`. Add the name to your list, or dispatch the skill directly by sending `/<name>` in a prompt, which works without listing.
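
If you log tool results, you can pull the rejected name out of that message. This sketch matches the wording quoted above, which could change between versions; `rejected_skill` is a hypothetical helper.

```python
import re

# Assumption: the message keeps the wording quoted in this section
ALLOWLIST_ERROR = re.compile(r"Skill (\S+) is not in this session's skills allowlist")


def rejected_skill(tool_result_text):
    """Hypothetical helper: return the unlisted skill's name, or None."""
    match = ALLOWLIST_ERROR.search(tool_result_text)
    return match.group(1) if match else None


print(rejected_skill("Skill docx is not in this session's skills allowlist"))  # docx
```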

**Check the description**: ensure it's specific and includes relevant keywords. See [Agent Skills best practices](https://platform.claude.com/docs/en/agents-and-tools/agent-skills/best-practices#writing-effective-descriptions) for guidance on writing effective descriptions.

### Invalid skill name error

When a name in your `skills` list can't work as an exact skill name, `query()` rejects the list before starting the Claude Code process. Names that trigger the rejection include:

* An empty name
* A name containing parentheses, commas, or control characters
* A name padded with whitespace
* A wildcard form such as a bare `*` or a `:*` suffix

Each SDK surfaces the rejection differently:

> [tab] TypeScript
>
> The TypeScript SDK throws an `Error` stating the rule the entry broke. For example, `skills: ["docs:*"]` throws:
>
> ```text theme={null}
> Invalid skill name "docs:*": wildcard-suffix names are not allowed; list each skill by its exact name.
> ```
>
> An empty name reports `Skill names must be non-empty strings.`
>
> Before TypeScript Agent SDK 0.3.221, the SDK didn't run this check.

> [tab] Python
>
> The Python SDK raises `ValueError` stating the rule the entry broke. For example, `skills=["docs:*"]` raises:
>
> ```text theme={null}
> ValueError: Invalid skill name 'docs:*': wildcard-suffix names are not allowed; list each skill by its exact name.
> ```
>
> An empty name reports `Skill names must be non-empty strings`.
>
> Before Python Agent SDK 0.2.129, the SDK didn't run this check.
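
If skill names come from user input or configuration, you can screen them before calling `query()`, which also helps on SDK versions that skip the check. This sketch covers only the four rules listed in this section, so the SDK may reject names it accepts. `skill_name_problem` and its messages are hypothetical, and treating Unicode category `Cc` as "control characters" is an assumption.

```python
import unicodedata


def skill_name_problem(name):
    """Hypothetical helper: describe why a name is invalid, or return None."""
    if not name:
        return "empty name"
    if name != name.strip():
        return "padded with whitespace"
    # Assumption: control characters means Unicode category Cc
    if any(char in "()," or unicodedata.category(char) == "Cc" for char in name):
        return "contains parentheses, commas, or control characters"
    if name == "*" or name.endswith(":*"):
        return "wildcard form"
    return None


print(skill_name_problem("web:verify"))  # None
print(skill_name_problem("docs:*"))  # wildcard form
```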

### Additional troubleshooting

For general skills troubleshooting, such as YAML syntax errors and debugging, see the [Claude Code skills troubleshooting section](/docs/en/skills#troubleshooting).

## Next steps

The [Claude Code skills guide](/docs/en/skills) covers authoring in depth. Its guidance applies to SDK sessions. Start with these sections:

* [Frontmatter reference](/docs/en/skills#frontmatter-reference): every supported field
* [Pass arguments to skills](/docs/en/skills#pass-arguments-to-skills): `$ARGUMENTS`, `$0`, and `$1`. The [full substitution table](/docs/en/skills#available-string-substitutions) adds named arguments and the `${CLAUDE_*}` variables
* [Inject dynamic context](/docs/en/skills#inject-dynamic-context): `` !`command` `` lines that run before Claude sees the skill content
* [Choose where skills load](/docs/en/skills#where-skills-live): every skill location, plugin namespacing, and which skill runs when two share a name

## Related resources

* [Commands in Claude Code](/docs/en/commands): the full command surface, including every built-in
* [Agent Skills overview](https://platform.claude.com/docs/en/agents-and-tools/agent-skills/overview): conceptual overview, benefits, and architecture
* [Agent Skills best practices](https://platform.claude.com/docs/en/agents-and-tools/agent-skills/best-practices): authoring guidelines for effective skills
* [Agent Skills cookbook](https://platform.claude.com/cookbook/skills-notebooks-01-skills-introduction): example skills and templates
* [Subagents in the SDK](/docs/en/agent-sdk/subagents): similar filesystem-based agents with programmatic options
* [SDK overview](/docs/en/agent-sdk/overview): general SDK concepts
* [TypeScript SDK reference](/docs/en/agent-sdk/typescript): complete API documentation
* [Python SDK reference](/docs/en/agent-sdk/python): complete API documentation