# Stream responses in real time
Source: https://code.claude.com/docs/en/agent-sdk/streaming-output

Get real-time responses from the Agent SDK as text and tool calls stream in

By default, the Agent SDK yields a complete `AssistantMessage` for each non-empty content block, such as a text block or a tool call, after Claude finishes generating that block. To receive incremental updates as text and tool calls are generated, enable partial message streaming.

> [!NOTE]
>
> These cases are covered on other pages:
>
> * **Sending messages to a running session**: see [Send messages to a running agent](/docs/en/agent-sdk/streaming-vs-single-mode)
> * **Streaming responses from the CLI**: see [Stream responses using the Agent SDK via the CLI](/docs/en/headless)

## Enable streaming output

To enable streaming, set `include_partial_messages=True` (Python) or `includePartialMessages: true` (TypeScript) in your options. The SDK then yields `StreamEvent` messages containing raw API events as they arrive, in addition to the usual `AssistantMessage` and `ResultMessage`.

Your code then needs to:

1. Check each message's type to distinguish `StreamEvent` from other message types
2. For `StreamEvent`, extract the `event` field and check its `type`
3. Look for `content_block_delta` events where `delta.type` is `text_delta`, which contain the actual text chunks

The example below enables streaming and prints text chunks as they arrive. Notice the nested type checks: first for `StreamEvent`, then for `content_block_delta`, then for `text_delta`:

```python Python theme={null}
from claude_agent_sdk import query, ClaudeAgentOptions
from claude_agent_sdk.types import StreamEvent
import asyncio


async def stream_response():
    options = ClaudeAgentOptions(
        include_partial_messages=True,
        allowed_tools=["Bash", "Read"],
    )

    async for message in query(prompt="List the files in my project", options=options):
        if isinstance(message, StreamEvent):
            event = message.event
            if event.get("type") == "content_block_delta":
                delta = event.get("delta", {})
                if delta.get("type") == "text_delta":
                    print(delta.get("text", ""), end="", flush=True)


asyncio.run(stream_response())
```

```typescript TypeScript theme={null}
import { query } from "@anthropic-ai/claude-agent-sdk";

for await (const message of query({
  prompt: "List the files in my project",
  options: {
    includePartialMessages: true,
    allowedTools: ["Bash", "Read"]
  }
})) {
  if (message.type === "stream_event") {
    const event = message.event;
    if (event.type === "content_block_delta") {
      if (event.delta.type === "text_delta") {
        process.stdout.write(event.delta.text);
      }
    }
  }
}
```

## StreamEvent reference

When [partial messages are enabled](#enable-streaming-output), you receive raw [Claude API streaming events](https://platform.claude.com/docs/en/build-with-claude/streaming#event-types) in the `event` field of a wrapper object. The wrapper type has a different name in each SDK:

* **Python**: [`StreamEvent`](/docs/en/agent-sdk/python#streamevent) (import from `claude_agent_sdk.types`)
* **TypeScript**: [`SDKPartialAssistantMessage`](/docs/en/agent-sdk/typescript#sdkpartialassistantmessage) with `type: 'stream_event'`

Both contain raw Claude API events, not accumulated text. You need to extract and accumulate text deltas yourself.
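
The sketch below shows one way to do that accumulation, keyed by the `index` field that Claude API content block events carry. The `accumulate_text` helper and the sample events are hypothetical; in real code, pass it the `message.event` dicts from a single message.

```python
from collections import defaultdict


def accumulate_text(events):
    """Hypothetical helper: join text_delta chunks into one string per block index."""
    blocks = defaultdict(str)
    for event in events:
        if event.get("type") != "content_block_delta":
            continue
        delta = event.get("delta", {})
        # Skip non-text deltas such as input_json_delta
        if delta.get("type") == "text_delta":
            blocks[event["index"]] += delta.get("text", "")
    return dict(blocks)


# Hand-written sample events, not captured SDK output
sample_events = [
    {"type": "content_block_start", "index": 0, "content_block": {"type": "text"}},
    {"type": "content_block_delta", "index": 0,
     "delta": {"type": "text_delta", "text": "Hello, "}},
    {"type": "content_block_delta", "index": 0,
     "delta": {"type": "text_delta", "text": "world"}},
    {"type": "content_block_stop", "index": 0},
]

print(accumulate_text(sample_events))  # {0: 'Hello, world'}
```

Block indices start over with each message, so start a fresh buffer at every `message_start`.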

The `parent_tool_use_id` field is always `None` in Python and `null` in TypeScript. Stream events are emitted for the main session only; token-level deltas from subagents aren't forwarded. To attribute output to a subagent, use complete messages, which carry `parent_tool_use_id`. See [Detect subagent invocation](/docs/en/agent-sdk/subagents#detect-subagent-invocation).
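
As a minimal sketch, you could group complete messages by that field. `CompleteMessage`, its `text` field, `group_by_source`, and the IDs are hypothetical stand-ins, and the code assumes a `None` value marks output from the main session.

```python
from dataclasses import dataclass
from typing import Optional


@dataclass
class CompleteMessage:
    """Hypothetical stand-in for a complete SDK message."""
    text: str
    parent_tool_use_id: Optional[str] = None


def group_by_source(messages):
    """Hypothetical helper: bucket output by the subagent call that produced it."""
    grouped = {}
    for message in messages:
        # Assumption: no parent ID means the main session produced the message
        source = message.parent_tool_use_id or "main"
        grouped.setdefault(source, []).append(message.text)
    return grouped


messages = [
    CompleteMessage("Delegating the search"),
    CompleteMessage("Found 2 files", parent_tool_use_id="tool_1"),
    CompleteMessage("Search finished"),
]

print(group_by_source(messages))
```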

Claude Code sets `user_message_uuid` on the turn's first non-ping stream event, and again when the message the turn is answering changes, under the conditions in [`user_message_uuid`](/docs/en/agent-sdk/typescript#user_message_uuid). The Python `StreamEvent` doesn't expose this field.

## Message flow

Claude Code emits an `AssistantMessage` as each non-empty content block completes, so a response with a text block and a tool call yields two `AssistantMessage` objects. Each one carries only its own content block, and both share the same message ID, which you read as `message.message.id` in TypeScript and `message.message_id` in Python. With partial messages enabled, each `AssistantMessage` arrives before that block's `content_block_stop` event, and you receive messages in this order:

```text theme={null}
StreamEvent (message_start)
StreamEvent (content_block_start) - text block
StreamEvent (content_block_delta) - text chunks...
AssistantMessage - complete text block
StreamEvent (content_block_stop)
StreamEvent (content_block_start) - tool_use block
StreamEvent (content_block_delta) - tool input chunks...
AssistantMessage - complete tool_use block
StreamEvent (content_block_stop)
StreamEvent (message_delta)
StreamEvent (message_stop)
... tool executes ...
... more streaming events for next turn ...
ResultMessage - final result
```
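
Because each `AssistantMessage` holds one block, rebuilding a whole response means merging messages that share an ID. The sketch below assumes each message exposes `message_id` and a `content` list; `BlockMessage`, `merge_by_message_id`, and the sample values are hypothetical.

```python
from dataclasses import dataclass


@dataclass
class BlockMessage:
    """Hypothetical stand-in for an AssistantMessage carrying one block."""
    message_id: str
    content: list


def merge_by_message_id(messages):
    """Hypothetical helper: collect blocks per message ID in arrival order."""
    merged = {}
    for message in messages:
        merged.setdefault(message.message_id, []).extend(message.content)
    return merged


# A text block and a tool call from one response, then a follow-up response
received = [
    BlockMessage("msg_a", ["text block"]),
    BlockMessage("msg_a", ["tool_use block"]),
    BlockMessage("msg_b", ["text block"]),
]

print(merge_by_message_id(received))
```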

Without partial messages enabled, you receive all message types except `StreamEvent`. Common types include `SystemMessage` (session initialization), `AssistantMessage` (complete content blocks), `ResultMessage` (final result), and a compact boundary message indicating when conversation history was compacted (`SDKCompactBoundaryMessage` in TypeScript; `SystemMessage` with subtype `"compact_boundary"` in Python).
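
In Python, the compact boundary has no class of its own, so you check the subtype. This sketch uses minimal stand-in classes so it runs on its own; the `describe` helper and its labels are hypothetical, and real code would import the message classes from the SDK.

```python
from dataclasses import dataclass


# Stand-ins for the SDK classes, reduced to the fields used here
@dataclass
class SystemMessage:
    subtype: str


class AssistantMessage:
    pass


class ResultMessage:
    pass


def describe(message):
    """Hypothetical helper: label a message by its type."""
    if isinstance(message, SystemMessage):
        # Compaction is reported as a SystemMessage subtype
        if message.subtype == "compact_boundary":
            return "history compacted"
        return "system message"
    if isinstance(message, AssistantMessage):
        return "complete content block"
    if isinstance(message, ResultMessage):
        return "final result"
    # Other message types exist, so fall through instead of raising
    return "other"


print(describe(SystemMessage("compact_boundary")))  # history compacted
```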

### Handle a stream that's cut off

If a stream is cut off mid-message, you still receive that message's `message_stop` before the turn ends. Causes of a cut-off stream include an interrupted turn, a dropped connection, and a fallback to a non-streaming request. `content_block_stop` and `message_delta` can be missing before that `message_stop`:

* **`content_block_stop`**: arrives for the block that was open, unless that block is a tool call. If `message_stop` arrives while a tool call's block is still open, treat that call's input as incomplete.
* **`message_delta`**: arrives when you interrupt the turn, but can be missing after a dropped connection or a fallback to non-streaming, so don't wait for one on a cut-off message.
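
These rules can be sketched as a small state tracker that treats `message_stop` as the only end-of-message signal. The `summarize_message` helper, its return keys, and the sample events are hypothetical; it assumes `stop_reason` arrives in the `message_delta` event's `delta`, as in the Claude API streaming events.

```python
def summarize_message(events):
    """Hypothetical helper: report how one streamed message ended."""
    open_tool = None
    stop_reason = None  # stays None if message_delta never arrives
    finished = False
    for event in events:
        kind = event.get("type")
        if kind == "content_block_start":
            block = event.get("content_block", {})
            open_tool = block.get("name") if block.get("type") == "tool_use" else None
        elif kind == "content_block_stop":
            open_tool = None
        elif kind == "message_delta":
            stop_reason = event.get("delta", {}).get("stop_reason")
        elif kind == "message_stop":
            finished = True
            break
    # A tool block still open here has incomplete input
    return {"finished": finished, "incomplete_tool": open_tool, "stop_reason": stop_reason}


# Hand-written sample: the connection drops in the middle of a tool call
cut_events = [
    {"type": "message_start"},
    {"type": "content_block_start", "content_block": {"type": "tool_use", "name": "Read"}},
    {"type": "content_block_delta",
     "delta": {"type": "input_json_delta", "partial_json": '{"fi'}},
    {"type": "message_stop"},
]

print(summarize_message(cut_events))
# {'finished': True, 'incomplete_tool': 'Read', 'stop_reason': None}
```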

Before Claude Code v2.1.290, a cut-off stream could end the turn without `message_stop`, so a reply rendered from stream events could keep showing as in progress. The TypeScript Agent SDK bundles Claude Code v2.1.290 or later starting with v0.3.290, and the Python Agent SDK starting with v0.2.164. If a reply still shows as in progress after the turn ends, update the SDK.
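
One way to catch an old install early is to compare the installed package version against v0.2.164. This sketch assumes the distribution is named `claude-agent-sdk` and that the SDK runs its bundled Claude Code; `has_message_stop_fix` is a hypothetical helper.

```python
import re
from importlib.metadata import PackageNotFoundError, version

MIN_PYTHON_SDK = (0, 2, 164)


def has_message_stop_fix(sdk_version):
    """Hypothetical helper: True if the version is at least 0.2.164."""
    match = re.match(r"(\d+)\.(\d+)\.(\d+)", sdk_version)
    if match is None:
        return False
    # Compare numerically; string comparison would rank "0.2.99" above "0.2.164"
    return tuple(int(part) for part in match.groups()) >= MIN_PYTHON_SDK


try:
    installed = version("claude-agent-sdk")  # assumed distribution name
except PackageNotFoundError:
    print("claude-agent-sdk is not installed")
else:
    if not has_message_stop_fix(installed):
        print(f"Update the SDK: {installed} predates 0.2.164")
```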

## Stream tool calls

Tool calls also stream incrementally. You can see when Claude starts a tool call, receive its input as it's generated, and detect when that input is complete. The tool itself executes afterward, as shown in [Message flow](#message-flow). The example below tracks the current tool call and accumulates its JSON input as it streams in. It uses three event types:

* `content_block_start`: tool call begins
* `content_block_delta` with `input_json_delta`: input chunks arrive
* `content_block_stop`: tool call input is complete

```python Python theme={null}
from claude_agent_sdk import query, ClaudeAgentOptions
from claude_agent_sdk.types import StreamEvent
import asyncio


async def stream_tool_calls():
    options = ClaudeAgentOptions(
        include_partial_messages=True,
        allowed_tools=["Read", "Bash"],
    )

    # Track the current tool and accumulate its input JSON
    current_tool = None
    tool_input = ""

    async for message in query(prompt="Read the README.md file", options=options):
        if isinstance(message, StreamEvent):
            event = message.event
            event_type = event.get("type")

            if event_type == "content_block_start":
                # Drop state from a tool call whose block never closed (cut-off stream)
                current_tool = None
                content_block = event.get("content_block", {})
                if content_block.get("type") == "tool_use":
                    # New tool call is starting
                    current_tool = content_block.get("name")
                    tool_input = ""
                    print(f"Starting tool: {current_tool}")

            elif event_type == "content_block_delta":
                delta = event.get("delta", {})
                if delta.get("type") == "input_json_delta":
                    # Accumulate JSON input as it streams in
                    chunk = delta.get("partial_json", "")
                    tool_input += chunk
                    print(f"  Input chunk: {chunk}")

            elif event_type == "content_block_stop":
                # Tool input finished streaming - show final input
                if current_tool:
                    print(f"Tool {current_tool} called with: {tool_input}")
                    current_tool = None


asyncio.run(stream_tool_calls())
```

```typescript TypeScript theme={null}
import { query } from "@anthropic-ai/claude-agent-sdk";

// Track the current tool and accumulate its input JSON
let currentTool: string | null = null;
let toolInput = "";

for await (const message of query({
  prompt: "Read the README.md file",
  options: {
    includePartialMessages: true,
    allowedTools: ["Read", "Bash"]
  }
})) {
  if (message.type === "stream_event") {
    const event = message.event;

    if (event.type === "content_block_start") {
      // Drop state from a tool call whose block never closed (cut-off stream)
      currentTool = null;
      if (event.content_block.type === "tool_use") {
        // New tool call is starting
        currentTool = event.content_block.name;
        toolInput = "";
        console.log(`Starting tool: ${currentTool}`);
      }
    } else if (event.type === "content_block_delta") {
      if (event.delta.type === "input_json_delta") {
        // Accumulate JSON input as it streams in
        const chunk = event.delta.partial_json;
        toolInput += chunk;
        console.log(`  Input chunk: ${chunk}`);
      }
    } else if (event.type === "content_block_stop") {
      // Tool input finished streaming - show final input
      if (currentTool) {
        console.log(`Tool ${currentTool} called with: ${toolInput}`);
        currentTool = null;
      }
    }
  }
}
```
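
Individual chunks are fragments of a JSON string, so they usually don't parse on their own. The sketch below parses the joined input once `content_block_stop` arrives. The `parse_tool_input` helper and the sample chunks are hypothetical, and treating empty input as `{}` is an assumption for tools called with no arguments.

```python
import json


def parse_tool_input(chunks):
    """Hypothetical helper: parse joined input_json_delta chunks.

    Returns None when the joined text is not valid JSON.
    """
    raw = "".join(chunks)
    if not raw.strip():
        # Assumption: a closed block with no input means no arguments
        return {}
    try:
        return json.loads(raw)
    except json.JSONDecodeError:
        return None


# Hand-written sample chunks, split mid-key and mid-value
chunks = ['{"file_', 'path": "README', '.md"}']

print(parse_tool_input(chunks))      # {'file_path': 'README.md'}
print(parse_tool_input(chunks[:2]))  # None
```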

## Build a streaming UI

This example combines text and tool streaming into a cohesive UI. It tracks whether the agent is currently executing a tool (using an `in_tool` flag) to show status indicators like `[Using Read...]` while tools run. Text streams normally when not in a tool, and tool completion triggers a "done" message. This pattern is useful for chat interfaces that need to show progress during multi-step agent tasks.

```python Python theme={null}
from claude_agent_sdk import query, ClaudeAgentOptions, ResultMessage
from claude_agent_sdk.types import StreamEvent
import asyncio
import sys


async def streaming_ui():
    options = ClaudeAgentOptions(
        include_partial_messages=True,
        allowed_tools=["Read", "Bash", "Grep"],
    )

    # Track whether we're currently in a tool call
    in_tool = False

    async for message in query(
        prompt="Find all TODO comments in the codebase", options=options
    ):
        if isinstance(message, StreamEvent):
            event = message.event
            event_type = event.get("type")

            if event_type == "content_block_start":
                # Clear a flag left set by a tool call whose block never closed
                in_tool = False
                content_block = event.get("content_block", {})
                if content_block.get("type") == "tool_use":
                    # Tool call is starting - show status indicator
                    tool_name = content_block.get("name")
                    print(f"\n[Using {tool_name}...]", end="", flush=True)
                    in_tool = True

            elif event_type == "content_block_delta":
                delta = event.get("delta", {})
                # Only print text when no tool call is streaming
                if delta.get("type") == "text_delta" and not in_tool:
                    sys.stdout.write(delta.get("text", ""))
                    sys.stdout.flush()

            elif event_type == "content_block_stop":
                if in_tool:
                    # Tool call input finished streaming
                    print(" done", flush=True)
                    in_tool = False

        elif isinstance(message, ResultMessage):
            # Agent finished all work
            print(f"\n\n--- Complete ---")


asyncio.run(streaming_ui())
```

```typescript TypeScript theme={null}
import { query } from "@anthropic-ai/claude-agent-sdk";

// Track whether we're currently in a tool call
let inTool = false;

for await (const message of query({
  prompt: "Find all TODO comments in the codebase",
  options: {
    includePartialMessages: true,
    allowedTools: ["Read", "Bash", "Grep"]
  }
})) {
  if (message.type === "stream_event") {
    const event = message.event;

    if (event.type === "content_block_start") {
      // Clear a flag left set by a tool call whose block never closed
      inTool = false;
      if (event.content_block.type === "tool_use") {
        // Tool call is starting - show status indicator
        process.stdout.write(`\n[Using ${event.content_block.name}...]`);
        inTool = true;
      }
    } else if (event.type === "content_block_delta") {
      // Only print text when no tool call is streaming
      if (event.delta.type === "text_delta" && !inTool) {
        process.stdout.write(event.delta.text);
      }
    } else if (event.type === "content_block_stop") {
      if (inTool) {
        // Tool call input finished streaming
        console.log(" done");
        inTool = false;
      }
    }
  } else if (message.type === "result") {
    // Agent finished all work
    console.log("\n\n--- Complete ---");
  }
}
```
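
The examples above print "done" at `content_block_stop`, before the tool has run. To show "done" only after execution, one option is to remember each call's `id` and clear it when the matching tool result arrives. `ToolStatus`, its methods, and the sample ID are hypothetical, and the sketch assumes each tool result reports the `tool_use_id` of the call it answers.

```python
class ToolStatus:
    """Hypothetical tracker for tool calls that have not returned a result yet."""

    def __init__(self):
        self.pending = {}  # tool call ID -> tool name

    def on_stream_event(self, event):
        """Return a status line when a tool call starts, otherwise None."""
        if event.get("type") != "content_block_start":
            return None
        block = event.get("content_block", {})
        if block.get("type") != "tool_use":
            return None
        self.pending[block["id"]] = block["name"]
        return f"[Using {block['name']}...]"

    def on_tool_result(self, tool_use_id):
        """Return a status line when a tracked call gets its result."""
        # Unknown IDs (for example, calls never seen in the stream) are ignored
        name = self.pending.pop(tool_use_id, None)
        return f"[{name} done]" if name else None


status = ToolStatus()
start = {"type": "content_block_start",
         "content_block": {"type": "tool_use", "id": "tool_1", "name": "Grep"}}

print(status.on_stream_event(start))    # [Using Grep...]
print(status.on_tool_result("tool_1"))  # [Grep done]
```

A call cut off mid-stream may never get a result, so consider clearing `pending` when the `ResultMessage` arrives.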

## Known limitations

* **Structured output**: with partial messages enabled, the JSON streams as a tool call's unvalidated `input_json_delta` chunks, and only the validated result reaches the final `ResultMessage.structured_output`. [Recognize the StructuredOutput tool call](/docs/en/agent-sdk/structured-outputs#recognize-the-structuredoutput-tool-call) covers how that call appears in your stream.
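
If you want to show progress anyway, you could render the streamed chunks as a draft and use only `ResultMessage.structured_output` as data. The `draft_previews` helper and sample events are hypothetical, and the sketch assumes the tool call appears under the name `StructuredOutput`.

```python
def draft_previews(events, tool_name="StructuredOutput"):  # assumed tool name
    """Hypothetical helper: yield the growing, unvalidated JSON text for display."""
    draft = ""
    capturing = False
    for event in events:
        kind = event.get("type")
        if kind == "content_block_start":
            block = event.get("content_block", {})
            capturing = block.get("type") == "tool_use" and block.get("name") == tool_name
            draft = ""
        elif kind == "content_block_delta" and capturing:
            delta = event.get("delta", {})
            if delta.get("type") == "input_json_delta":
                draft += delta.get("partial_json", "")
                yield draft
        elif kind == "content_block_stop":
            capturing = False


# Hand-written sample events
events = [
    {"type": "content_block_start",
     "content_block": {"type": "tool_use", "name": "StructuredOutput"}},
    {"type": "content_block_delta",
     "delta": {"type": "input_json_delta", "partial_json": '{"count":'}},
    {"type": "content_block_delta",
     "delta": {"type": "input_json_delta", "partial_json": " 3}"}},
    {"type": "content_block_stop"},
]

for preview in draft_previews(events):
    print(preview)  # display only; not validated against your schema
```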

## Next steps

Now that you can stream text and tool calls in real time, explore these related topics:

* [Send messages to a running agent](/docs/en/agent-sdk/streaming-vs-single-mode): interrupt Claude's response or attach an image to a message
* [Structured outputs](/docs/en/agent-sdk/structured-outputs): get typed JSON responses from the agent
* [Permissions](/docs/en/agent-sdk/permissions): control which tools the agent can use