# Send messages to a running agent
Source: https://code.claude.com/docs/en/agent-sdk/streaming-vs-single-mode

Send follow-up messages and images to one Agent SDK session with streaming input, read each response, and interrupt a response to redirect Claude.

Streaming input keeps an Agent SDK session open so your application can send it more than one message while it runs. You can also attach images to a message and stop a response partway through to redirect Claude.

> [!NOTE]
>
> Streaming input covers the messages you send. To show Claude's response as it's generated, see [Stream responses in real-time](/docs/en/agent-sdk/streaming-output).

## Choose single-shot or streaming input

Choose streaming input for an application that holds a conversation with Claude, such as a chat interface. Use streaming input to attach images to a message, interrupt a response, or [switch the model or permission mode](/docs/en/agent-sdk/configuration#change-configuration-mid-session) while the session runs.

A single-shot call passes one prompt string to `query()` and ends after Claude answers it. Choose single-shot for one self-contained task, such as the work a serverless function does. To follow up after the call ends, start a new call that resumes the session. For more information, see [Continue, resume, and fork](/docs/en/agent-sdk/sessions#continue-resume-and-fork).
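
This minimal Python sketch shows a single-shot call followed by a second call that resumes the session. The `last_result` helper is hypothetical. The sketch assumes that the result message carries a `session_id` and that `ClaudeAgentOptions` accepts it as `resume`, so check both names against the sessions page:

```python
async def last_result(messages, result_type):
    """Hypothetical helper: drain a message stream and return its last result message."""
    result = None
    async for message in messages:
        if isinstance(message, result_type):
            result = message
    if result is None:
        raise RuntimeError("The stream ended without a result message")
    return result


async def main():
    # Imported here so last_result can be used and tested without the SDK.
    from claude_agent_sdk import ClaudeAgentOptions, ResultMessage, query

    # First single-shot call: one prompt string, one answer.
    first = await last_result(
        query(prompt="Explain in two sentences what a message queue does."),
        ResultMessage,
    )

    # Assumption: session_id and resume are the names the SDK uses to resume a session.
    follow_up = await last_result(
        query(
            prompt="Now give one example.",
            options=ClaudeAgentOptions(resume=first.session_id),
        ),
        ResultMessage,
    )
    print(first.subtype, follow_up.subtype)
```

Run it with `asyncio.run(main())`. Each call starts and ends on its own, so the application only has to keep the session ID between them.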

## Send more than one message to a session

How you send messages depends on the SDK:

* **TypeScript**: write an [async generator](https://developer.mozilla.org/en-US/docs/Web/JavaScript/Reference/Statements/async_function%2A) that yields [`SDKUserMessage`](/docs/en/agent-sdk/typescript#sdkusermessage) objects, and pass it as the `prompt` of `query()`. Make the generator wait between yields for the next message from your user.
* **Python**: open a `ClaudeSDKClient` and pass each message to `client.query()`. Pass a string for a text message. To attach an image, pass an [async generator](https://docs.python.org/3/glossary.html#term-asynchronous-generator) that yields user message dicts.

To have Claude answer each message in its own response, wait for the previous response's [result message](#read-each-response) before you send the next one:

* **TypeScript**: have your generator await a promise. Resolve it in your `for await` loop over `query()` when the result message arrives.
* **Python**: call `client.query()` with the next message after your [`receive_response()`](/docs/en/agent-sdk/python#claudesdkclient) loop ends.
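
The Python step above can be sketched as a small loop. The `send_in_turn` helper and its `on_message` callback are hypothetical, and the sketch assumes `client` is an open `ClaudeSDKClient` whose `receive_response()` loop ends on the result message:

```python
async def send_in_turn(client, prompts, on_message=print):
    """Hypothetical helper: send each prompt only after the previous response ends."""
    subtypes = []
    for prompt in prompts:
        await client.query(prompt)
        result = None
        async for message in client.receive_response():
            on_message(message)
            # Assumption: the last message the loop yields is the result message.
            result = message
        subtypes.append(result.subtype)
    return subtypes
```

Because the next `client.query()` call runs only after the inner loop ends, each prompt should get its own response, and the returned list has one `subtype` per prompt.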

> [!NOTE]
>
> A message you send while tool calls are running reaches Claude after those tool calls finish. Claude then answers it and your earlier message in one response. If the turn ends before the new message reaches Claude, Claude starts a new turn for it. For details, see [Turns and budget](/docs/en/agent-sdk/agent-loop#turns-and-budget).

### Send a follow-up with an image

This example sends a text question, then a follow-up with an image, and prints Claude's response to each. Before you run it, save a PNG image as `diagram.png` in your working directory:

```typescript TypeScript theme={null}
import { readFile } from "node:fs/promises";
import { query, type SDKUserMessage } from "@anthropic-ai/claude-agent-sdk";

// The loop over query() resolves this promise when the first result message arrives.
let firstResponseDone!: () => void;
const firstResponseFinished = new Promise<void>((resolve) => {
  firstResponseDone = resolve;
});

async function* messages(): AsyncGenerator<SDKUserMessage> {
  yield {
    type: "user",
    message: {
      role: "user",
      content: "Explain in two sentences what a message queue does.",
    },
    parent_tool_use_id: null,
  };

  // Hold the follow-up so Claude answers it in its own response.
  await firstResponseFinished;

  const image = await readFile("diagram.png");
  yield {
    type: "user",
    message: {
      role: "user",
      content: [
        { type: "text", text: "Describe this image in one sentence." },
        {
          type: "image",
          source: {
            type: "base64",
            media_type: "image/png",
            data: image.toString("base64"),
          },
        },
      ],
    },
    parent_tool_use_id: null,
  };
}

let responses = 0;
for await (const message of query({ prompt: messages() })) {
  if (message.type === "assistant") {
    for (const block of message.message.content) {
      if (block.type === "text") {
        console.log(block.text);
      }
    }
  } else if (message.type === "result") {
    responses += 1;
    console.log(`Response ${responses} finished: ${message.subtype}`);
    if (responses === 1) {
      firstResponseDone();
    }
  }
}
```

```python Python theme={null}
import asyncio
import base64
from pathlib import Path

from claude_agent_sdk import AssistantMessage, ClaudeSDKClient, ResultMessage, TextBlock


# An image needs a user message dict, so pass an async generator instead of a string.
async def image_message():
    image_data = base64.b64encode(Path("diagram.png").read_bytes()).decode()
    yield {
        "type": "user",
        "message": {
            "role": "user",
            "content": [
                {"type": "text", "text": "Describe this image in one sentence."},
                {
                    "type": "image",
                    "source": {
                        "type": "base64",
                        "media_type": "image/png",
                        "data": image_data,
                    },
                },
            ],
        },
    }


async def main():
    async with ClaudeSDKClient() as client:
        await client.query("Explain in two sentences what a message queue does.")
        async for message in client.receive_response():
            if isinstance(message, AssistantMessage):
                for block in message.content:
                    if isinstance(block, TextBlock):
                        print(block.text)
            elif isinstance(message, ResultMessage):
                print(f"Response 1 finished: {message.subtype}")

        await client.query(image_message())
        async for message in client.receive_response():
            if isinstance(message, AssistantMessage):
                for block in message.content:
                    if isinstance(block, TextBlock):
                        print(block.text)
            elif isinstance(message, ResultMessage):
                print(f"Response 2 finished: {message.subtype}")


asyncio.run(main())
```

Either version prints Claude's first answer followed by `Response 1 finished: success`, then the image description followed by `Response 2 finished: success`.

If Claude didn't see your image, see [Image could not be processed](/docs/en/agent-sdk/troubleshooting#image-could-not-be-processed).
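
To attach files other than `diagram.png`, the `media_type` has to match the image format. This minimal sketch builds the same message dict for any supported file. The helper names are hypothetical, and the list of extensions is an assumption about which formats Claude accepts:

```python
import base64
from pathlib import Path

# Assumption: these image formats are accepted.
MEDIA_TYPES = {
    ".png": "image/png",
    ".jpg": "image/jpeg",
    ".jpeg": "image/jpeg",
    ".gif": "image/gif",
    ".webp": "image/webp",
}


def build_image_message(text, path):
    """Hypothetical helper: return a user message dict with text and one image."""
    path = Path(path)
    media_type = MEDIA_TYPES.get(path.suffix.lower())
    if media_type is None:
        raise ValueError(f"Unsupported image type: {path.suffix}")
    data = base64.b64encode(path.read_bytes()).decode()
    return {
        "type": "user",
        "message": {
            "role": "user",
            "content": [
                {"type": "text", "text": text},
                {
                    "type": "image",
                    "source": {"type": "base64", "media_type": media_type, "data": data},
                },
            ],
        },
    }


async def as_stream(*messages):
    """Hypothetical helper: yield message dicts from an async generator."""
    for message in messages:
        yield message
```

Send the message with `await client.query(as_stream(build_image_message("Describe this image.", "photo.jpg")))`. The helper trusts the file extension, so a mislabeled file still gets the wrong `media_type`.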

### Feed messages from a chat interface in TypeScript

Feed your user's messages to your prompt generator through a queue:

* **`pushMessage()`**: your interface's input handler calls this for each message the user sends.
* **`closeInput()`**: your interface calls this when the user closes the chat.
* **`userMessages()`**: the generator you pass as the `prompt` of `query()`.

`pushMessage()` adds each message to an array, and the generator reads from that array. When the array is empty, the generator waits until a message arrives or the chat closes:

```typescript theme={null}
import type { SDKUserMessage } from "@anthropic-ai/claude-agent-sdk";

const pending: string[] = [];
let wake: (() => void) | null = null;
let closed = false;

// The interface's input handler calls this with each message the user sends.
function pushMessage(text: string): void {
  pending.push(text);
  wake?.();
}

// The interface calls this when the user closes the chat.
function closeInput(): void {
  closed = true;
  wake?.();
}

async function* userMessages(): AsyncGenerator<SDKUserMessage> {
  while (true) {
    const text = pending.shift();
    if (text !== undefined) {
      yield { type: "user", message: { role: "user", content: text }, parent_tool_use_id: null };
    } else if (closed) {
      return;
    } else {
      // Nothing to send yet: wait until pushMessage() or closeInput() calls wake().
      await new Promise<void>((resolve) => (wake = resolve));
      wake = null;
    }
  }
}
```

Claude can answer several messages in one response if you push them while it's still responding. To choose when Claude reads such a message, set its [`priority`](/docs/en/agent-sdk/typescript#sdkusermessage) field.
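
A Python application can use the same queue idea with `asyncio.Queue`. In this minimal sketch, `ChatInput`, `run_chat`, and `show` are hypothetical names, and `client` is assumed to be an open `ClaudeSDKClient`. Unlike the TypeScript generator, it holds each queued message until the previous response ends:

```python
import asyncio


class ChatInput:
    """Hypothetical queue between a chat interface and the session."""

    def __init__(self):
        self._queue = asyncio.Queue()

    def push_message(self, text):
        # asyncio.Queue isn't thread-safe, so call this from the event loop's thread.
        self._queue.put_nowait(text)

    def close_input(self):
        # None marks the end of input. Messages queued before it are still sent.
        self._queue.put_nowait(None)

    async def messages(self):
        while (text := await self._queue.get()) is not None:
            yield text


async def run_chat(client, chat, show):
    """Hypothetical helper: send queued messages one at a time and show each response."""
    async for text in chat.messages():
        await client.query(text)
        async for message in client.receive_response():
            show(message)
```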

## Read each response

Each response ends with a result message. How you read the responses depends on the SDK:

* **TypeScript**: the `for await` loop over `query()` yields each response's messages in order. The loop ends after the last response's result message, once your generator has returned. To match a result to the messages it answers, set a `uuid` on each message you send, and read the result's [`user_message_uuids`](/docs/en/agent-sdk/typescript#user_message_uuids).
* **Python**: start a `receive_response()` loop for each response, because each loop stops after the next [`ResultMessage`](/docs/en/agent-sdk/python#resultmessage). The client keeps the conversation's context from one message to the next. For more information, see [Automatic session management](/docs/en/agent-sdk/sessions#automatic-session-management).

The result message's `subtype` field reports how the response ended, such as `success` or `error_during_execution`.

If the last response ends in an error result:

* **TypeScript**: the loop over `query()` yields that result and then throws. Wrap the loop in `try`/`catch` to handle the exception. To keep the conversation going after the throw, start a new `query()` call that [resumes the session](/docs/en/agent-sdk/sessions#continue-resume-and-fork). While your generator still has messages to send, an error result for an earlier response doesn't throw.
* **Python**: `receive_response()` on a `ClaudeSDKClient` yields the error result without raising.

For what each result subtype means, see [Handle the result](/docs/en/agent-sdk/agent-loop#handle-the-result).
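
Because `receive_response()` yields an error result without raising, a Python application has to check `subtype` itself. This minimal sketch turns any result other than `success` into an exception. `ResponseError` and `read_response` are hypothetical names, and the sketch assumes the loop ends on the result message:

```python
class ResponseError(Exception):
    """Hypothetical exception for a response that didn't end in success."""

    def __init__(self, subtype):
        super().__init__(f"Response ended with {subtype}")
        self.subtype = subtype


async def read_response(client):
    """Hypothetical helper: read one response and raise if it ended in an error result."""
    messages = [message async for message in client.receive_response()]
    # Assumption: the last message the loop yields is the result message.
    result = messages[-1]
    if result.subtype != "success":
        raise ResponseError(result.subtype)
    return messages
```

The helper reads the whole response before it raises, so the next `receive_response()` loop starts at the next response.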

## Interrupt Claude's response

To stop a response partway through and keep the session open, call `interrupt()` on the object that runs the session:

* **TypeScript**: pass an async generator as `prompt`, save the [`Query` object](/docs/en/agent-sdk/typescript#query-object) returned by `query()`, and call `interrupt()` on it.
* **Python**: call `interrupt()` on the `ClaudeSDKClient`. If a `receive_response()` loop is reading the response, that loop ends at the interrupted response's `ResultMessage`. Send your next message after that result arrives.

When you call `interrupt()` during a response, that response ends with an `error_during_execution` result. Messages you sent before the interrupt that Claude hadn't read yet still reach Claude once the interrupted response ends. For what the TypeScript loop does when the last response is an error result, see [Read each response](#read-each-response).

This example asks Claude for a long essay, calls `interrupt()` about three seconds after the session starts, and sends a second message to the same session once the interrupted response ends:

```typescript TypeScript theme={null}
import { query, type SDKUserMessage } from "@anthropic-ai/claude-agent-sdk";

let firstResponseDone!: () => void;
const firstResponseFinished = new Promise<void>((resolve) => {
  firstResponseDone = resolve;
});

async function* messages(): AsyncGenerator<SDKUserMessage> {
  yield {
    type: "user",
    message: {
      role: "user",
      content: "Write a 2,000-word essay on the history of the printing press.",
    },
    parent_tool_use_id: null,
  };

  // Wait for the interrupted response's result message before redirecting Claude.
  await firstResponseFinished;

  yield {
    type: "user",
    message: {
      role: "user",
      content: "In one sentence, what is a prime number?",
    },
    parent_tool_use_id: null,
  };
}

const conversation = query({ prompt: messages() });

let responses = 0;
for await (const message of conversation) {
  // Start the three-second timer only during the first response.
  if (message.type === "system" && message.subtype === "init" && responses === 0) {
    setTimeout(async () => {
      await conversation.interrupt();
      console.log("Interrupt sent");
    }, 3000);
  } else if (message.type === "assistant") {
    for (const block of message.message.content) {
      if (block.type === "text") {
        console.log(block.text);
      }
    }
  } else if (message.type === "result") {
    responses += 1;
    console.log(`Response ${responses} finished: ${message.subtype}`);
    if (responses === 1) {
      firstResponseDone();
    }
  }
}
```

```python Python theme={null}
import asyncio

from claude_agent_sdk import AssistantMessage, ClaudeSDKClient, ResultMessage, TextBlock


async def main():
    async with ClaudeSDKClient() as client:
        await client.query("Write a 2,000-word essay on the history of the printing press.")
        await asyncio.sleep(3)
        await client.interrupt()
        print("Interrupt sent")
        # Read the interrupted response up to its result message before sending more.
        async for message in client.receive_response():
            if isinstance(message, AssistantMessage):
                for block in message.content:
                    if isinstance(block, TextBlock):
                        print(block.text)
            elif isinstance(message, ResultMessage):
                print(f"Response 1 finished: {message.subtype}")

        await client.query("In one sentence, what is a prime number?")
        async for message in client.receive_response():
            if isinstance(message, AssistantMessage):
                for block in message.content:
                    if isinstance(block, TextBlock):
                        print(block.text)
            elif isinstance(message, ResultMessage):
                print(f"Response 2 finished: {message.subtype}")


asyncio.run(main())
```

As long as Claude is still writing after three seconds, either version stops the first response partway through the essay and prints `Response 1 finished: error_during_execution`. Claude then answers the second message, and the output ends with `Response 2 finished: success`.
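
The Python example interrupts before it starts reading. To interrupt while a `receive_response()` loop is already running, one option is a background task. This minimal sketch uses a hypothetical `read_with_deadline` helper and assumes `interrupt()` can be called from another task on the same event loop:

```python
import asyncio
import contextlib


async def read_with_deadline(client, seconds, on_message=print):
    """Hypothetical helper: read one response and interrupt it after `seconds`."""

    async def interrupt_later():
        await asyncio.sleep(seconds)
        # Assumption: interrupt() is safe to call from a second task on this loop.
        await client.interrupt()

    timer = asyncio.create_task(interrupt_later())
    result = None
    try:
        async for message in client.receive_response():
            on_message(message)
            # Assumption: the last message the loop yields is the result message.
            result = message
    finally:
        # Cancel the timer so it can't interrupt a later response.
        timer.cancel()
        with contextlib.suppress(asyncio.CancelledError):
            await timer
    return result
```

If the response finishes before the deadline, the timer is cancelled and no interrupt is sent. Otherwise the returned result's `subtype` should be `error_during_execution`.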

## Next steps

* [Stream responses in real-time](/docs/en/agent-sdk/streaming-output): show text and tool calls as Claude generates them
* [Handle approvals and user input](/docs/en/agent-sdk/user-input): answer Claude's permission requests and clarifying questions
* [Change configuration mid-session](/docs/en/agent-sdk/configuration#change-configuration-mid-session): switch the model or permission mode while the session runs
* [`Query` object](/docs/en/agent-sdk/typescript#query-object) in TypeScript and [`ClaudeSDKClient`](/docs/en/agent-sdk/python#claudesdkclient) in Python: the methods that send messages to a running session or control it
* [Work with sessions](/docs/en/agent-sdk/sessions): resume, continue, or fork a conversation