# Get structured output from agents
Source: https://code.claude.com/docs/en/agent-sdk/structured-outputs

Return validated JSON from agent workflows using JSON Schema, Zod, or Pydantic. Get type-safe, structured data after multi-turn tool use.

Structured outputs let you define the exact shape of data you want back from an agent. The agent can use any tools it needs to complete the task, and you still get validated JSON matching your schema at the end. Define a [JSON Schema](https://json-schema.org/understanding-json-schema/about) for the structure you need, and the SDK validates the output against it, re-prompting on mismatch. If validation does not succeed within the retry limit, the result is an error instead of structured data; see [Error handling](#error-handling).
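
The validate-and-re-prompt cycle can be pictured as a short loop. This is a conceptual sketch, not the SDK's implementation: `run_with_retries`, `missing_required`, and the feedback text are all hypothetical, and the toy validator checks only top-level `required` keys.

```python theme={null}
from typing import Callable, Optional


def missing_required(schema: dict, data: dict) -> list[str]:
    """Hypothetical toy validator: checks only top-level `required` keys."""
    return [key for key in schema.get("required", []) if key not in data]


def run_with_retries(
    generate: Callable[[Optional[str]], dict],
    schema: dict,
    max_attempts: int,
) -> Optional[dict]:
    """Hypothetical loop: return the first valid candidate, or None."""
    feedback = None
    for _ in range(max_attempts):
        candidate = generate(feedback)
        missing = missing_required(schema, candidate)
        if not missing:
            return candidate
        # Re-prompt: tell the generator what was wrong with its last attempt
        feedback = f"Missing required fields: {', '.join(missing)}"
    return None  # stands in for the error result


schema = {"type": "object", "required": ["company_name"]}

# Stand-in for the agent: the first attempt is invalid, the second is valid
attempts = iter([{"founded_year": 2021}, {"company_name": "Anthropic"}])
result = run_with_retries(lambda feedback: next(attempts), schema, max_attempts=2)
print(result)  # {'company_name': 'Anthropic'}
```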

For full type safety, use [Zod](#type-safe-schemas-with-zod-and-pydantic) (TypeScript) or [Pydantic](#type-safe-schemas-with-zod-and-pydantic) (Python) to define your schema and get strongly typed objects back.

## Why structured outputs?

Agents return free-form text by default, which works for chat but not when you need to use the output programmatically. Structured outputs give you typed data you can pass directly to your application logic, database, or UI components.

Consider a recipe app where an agent searches the web and brings back recipes. Without structured outputs, you get free-form text that you'd need to parse yourself. With structured outputs, you define the shape you want and get typed data you can use directly in your app.

> **Without structured outputs**
>
> ```text theme={null}
> Here's a classic chocolate chip cookie recipe!
>
> **Chocolate Chip Cookies**
> Prep time: 15 minutes | Cook time: 10 minutes
>
> Ingredients:
> - 2 1/4 cups all-purpose flour
> - 1 cup butter, softened
> ...
> ```
>
> To use this in your app, you'd need to parse out the title, convert "15 minutes" to a number, separate ingredients from instructions, and handle inconsistent formatting across responses.

> **With structured outputs**
>
> ```jsonc theme={null}
> {
>   "name": "Chocolate Chip Cookies",
>   "prep_time_minutes": 15,
>   "cook_time_minutes": 10,
>   "ingredients": [
>     { "item": "all-purpose flour", "amount": 2.25, "unit": "cups" },
>     { "item": "butter, softened", "amount": 1, "unit": "cup" }
>     // ...
>   ],
>   "steps": ["Preheat oven to 375°F", "Cream butter and sugar" /* ... */]
> }
> ```
>
> Typed data you can use directly in your UI.
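
A minimal sketch of the difference in application code, using the recipe values above. The `prep_minutes` helper, its regular expression, and the reworded response are hypothetical.

```python theme={null}
import re
from typing import Optional


def prep_minutes(text: str) -> Optional[int]:
    """Hypothetical parser tied to one exact phrasing of the prep time."""
    match = re.search(r"Prep time:\s*(\d+)\s*minutes", text)
    return int(match.group(1)) if match else None


# Free-form text: the parser works only while the wording stays the same
print(prep_minutes("Prep time: 15 minutes | Cook time: 10 minutes"))  # 15
# Hypothetical rewording of the same information
print(prep_minutes("Prep takes about a quarter of an hour"))  # None

# Structured output: the values are already numbers under known keys
recipe = {"prep_time_minutes": 15, "cook_time_minutes": 10}
total_minutes = recipe["prep_time_minutes"] + recipe["cook_time_minutes"]
print(total_minutes)  # 25
```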

## Quick start

To use structured outputs, define a [JSON Schema](https://json-schema.org/understanding-json-schema/about) describing the shape of data you want, then pass it to `query()` via the `outputFormat` option (TypeScript) or `output_format` option (Python). When the agent finishes, the result message includes a `structured_output` field with validated data matching your schema.

Before running the examples on this page, install the Claude Agent SDK by following the [quickstart](/docs/en/agent-sdk/quickstart#setup). The example below asks the agent to research Anthropic and return the company name, year founded, and headquarters as structured output.

```typescript TypeScript theme={null}
import { query } from "@anthropic-ai/claude-agent-sdk";

// Define the shape of data you want back
const schema = {
  type: "object",
  properties: {
    company_name: { type: "string" },
    founded_year: { type: "number" },
    headquarters: { type: "string" }
  },
  required: ["company_name"]
};

try {
  for await (const message of query({
    prompt: "Research Anthropic and provide key company information",
    options: {
      outputFormat: {
        type: "json_schema",
        schema: schema
      }
    }
  })) {
    // The result message contains structured_output with validated data
    if (message.type === "result" && message.subtype === "success" && !message.is_error && message.structured_output) {
      console.log(message.structured_output);
      // Example output: { company_name: "Anthropic", founded_year: 2021, headquarters: "San Francisco, CA" }
    }
  }
} catch (error) {
  // A single-shot query() throws after yielding an error result, such as
  // error_max_structured_output_retries; see the Error handling section.
  console.error(`Session ended with an error: ${error}`);
}
```

```python Python theme={null}
import asyncio
from claude_agent_sdk import query, ClaudeAgentOptions, ResultMessage

# Define the shape of data you want back
schema = {
    "type": "object",
    "properties": {
        "company_name": {"type": "string"},
        "founded_year": {"type": "number"},
        "headquarters": {"type": "string"},
    },
    "required": ["company_name"],
}


async def main():
    try:
        async for message in query(
            prompt="Research Anthropic and provide key company information",
            options=ClaudeAgentOptions(
                output_format={"type": "json_schema", "schema": schema}
            ),
        ):
            # The result message contains structured_output with validated data
            if (
                isinstance(message, ResultMessage)
                and not message.is_error
                and message.structured_output
            ):
                print(message.structured_output)
                # Example output: {'company_name': 'Anthropic', 'founded_year': 2021, 'headquarters': 'San Francisco, CA'}
    except Exception as error:
        # A single-shot query() raises after yielding an error result, such as
        # error_max_structured_output_retries; see the Error handling section.
        print(f"Session ended with an error: {error}")


asyncio.run(main())
```

## Type-safe schemas with Zod and Pydantic

Instead of writing JSON Schema by hand, you can define your schema with [Zod](https://zod.dev/) (TypeScript) or [Pydantic](https://docs.pydantic.dev/latest/) (Python). These libraries generate the JSON Schema for you and parse the response into a fully typed object, so you get autocomplete and type checking throughout your codebase.

The example below defines a schema for a feature implementation plan with a name, a summary, a list of steps (each with a complexity level), and potential risks. The agent plans the feature, and your code parses the result into a typed `FeaturePlan` object. You can then access properties like `plan.summary` and iterate over `plan.steps` with full type safety.

The SDK validates schemas against JSON Schema draft-07 and rejects schemas that declare a newer version. Zod's `z.toJSONSchema()` (available in Zod 4) targets draft 2020-12 by default, so pass `target: "draft-7"` when converting your schema.

```typescript TypeScript theme={null}
import { z } from "zod";
import { query } from "@anthropic-ai/claude-agent-sdk";

// Define schema with Zod
const FeaturePlan = z.object({
  feature_name: z.string(),
  summary: z.string(),
  steps: z.array(
    z.object({
      step_number: z.number(),
      description: z.string(),
      estimated_complexity: z.enum(["low", "medium", "high"])
    })
  ),
  risks: z.array(z.string())
});

type FeaturePlan = z.infer<typeof FeaturePlan>;

// Convert to JSON Schema using the draft-07 target the SDK expects
const schema = z.toJSONSchema(FeaturePlan, { target: "draft-7" });

// Use in query
try {
  for await (const message of query({
    prompt:
      "Plan how to add dark mode support to a React app. Break it into implementation steps.",
    options: {
      outputFormat: {
        type: "json_schema",
        schema: schema
      }
    }
  })) {
    if (message.type === "result" && message.subtype === "success" && !message.is_error && message.structured_output) {
      // Validate and get fully typed result
      const parsed = FeaturePlan.safeParse(message.structured_output);
      if (parsed.success) {
        const plan: FeaturePlan = parsed.data;
        console.log(`Feature: ${plan.feature_name}`);
        console.log(`Summary: ${plan.summary}`);
        plan.steps.forEach((step) => {
          console.log(`${step.step_number}. [${step.estimated_complexity}] ${step.description}`);
        });
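      } else {
        // Report a Zod parse failure instead of ignoring it
        console.error(`Output did not match FeaturePlan: ${parsed.error.message}`);
      }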
    }
  }
} catch (error) {
  // A single-shot query() throws after yielding an error result, such as
  // error_max_structured_output_retries; see the Error handling section.
  console.error(`Session ended with an error: ${error}`);
}
```

```python Python theme={null}
import asyncio
from pydantic import BaseModel
from claude_agent_sdk import query, ClaudeAgentOptions, ResultMessage


class Step(BaseModel):
    step_number: int
    description: str
    estimated_complexity: str  # 'low', 'medium', 'high'


class FeaturePlan(BaseModel):
    feature_name: str
    summary: str
    steps: list[Step]
    risks: list[str]


async def main():
    try:
        async for message in query(
            prompt="Plan how to add dark mode support to a React app. Break it into implementation steps.",
            options=ClaudeAgentOptions(
                output_format={
                    "type": "json_schema",
                    "schema": FeaturePlan.model_json_schema(),
                }
            ),
        ):
            if (
                isinstance(message, ResultMessage)
                and not message.is_error
                and message.structured_output
            ):
                # Validate and get fully typed result
                plan = FeaturePlan.model_validate(message.structured_output)
                print(f"Feature: {plan.feature_name}")
                print(f"Summary: {plan.summary}")
                for step in plan.steps:
                    print(
                        f"{step.step_number}. [{step.estimated_complexity}] {step.description}"
                    )
    except Exception as error:
        # A single-shot query() raises after yielding an error result, such as
        # error_max_structured_output_retries; see the Error handling section.
        print(f"Session ended with an error: {error}")


asyncio.run(main())
```
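
Because schemas that declare a draft newer than draft-07 are rejected, you may want to check the `$schema` keyword of a generated schema before starting a run. A minimal sketch, assuming the declaration is a top-level `$schema` URI; `declares_newer_draft` is a hypothetical helper, not part of the SDK.

```python theme={null}
# Path fragments of the meta-schema URIs for drafts newer than draft-07
NEWER_DRAFTS = ("/draft/2019-09/", "/draft/2020-12/")


def declares_newer_draft(schema: dict) -> bool:
    """Hypothetical preflight check on the top-level `$schema` keyword."""
    declared = schema.get("$schema", "")
    return any(fragment in declared for fragment in NEWER_DRAFTS)


newer = {"$schema": "https://json-schema.org/draft/2020-12/schema", "type": "object"}
draft7 = {"$schema": "http://json-schema.org/draft-07/schema#", "type": "object"}
undeclared = {"type": "object"}

print(declares_newer_draft(newer))  # True
print(declares_newer_draft(draft7))  # False
print(declares_newer_draft(undeclared))  # False
```

If the check fires, regenerate the schema for draft-07 rather than deleting the `$schema` key: removing the declaration doesn't translate newer keywords such as `prefixItems`.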

## Output format configuration

The `outputFormat` (TypeScript) or `output_format` (Python) option accepts an object with:

* `type`: Set to `"json_schema"` for structured outputs
* `schema`: A [JSON Schema](https://json-schema.org/understanding-json-schema/about) object defining your output structure. You can generate this from a Zod schema with `z.toJSONSchema(schema, { target: "draft-7" })` or a Pydantic model with `.model_json_schema()`

The SDK supports standard JSON Schema features including all basic types (object, array, string, number, boolean, null), `enum`, `const`, `required`, nested objects, and `$ref` definitions. For the full list of supported features and limitations, see [JSON Schema limitations](https://platform.claude.com/docs/en/build-with-claude/structured-outputs#json-schema-limitations).
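
A sketch of a schema that combines several of these features: `const`, `enum`, `required`, and a nested object reused through `$ref`. The ticket fields and the `resolve_local_ref` helper are hypothetical; the helper only shows where a local `$ref` points and ignores JSON Pointer escaping.

```python theme={null}
# Hypothetical schema for a support ticket
ticket_schema = {
    "type": "object",
    # Draft-07 keeps reusable subschemas under "definitions"
    "definitions": {
        "person": {
            "type": "object",
            "properties": {"name": {"type": "string"}},
            "required": ["name"],
        }
    },
    "properties": {
        "kind": {"const": "ticket"},  # exactly one allowed value
        "priority": {"type": "string", "enum": ["low", "medium", "high"]},
        "reporter": {"$ref": "#/definitions/person"},
        "watchers": {"type": "array", "items": {"$ref": "#/definitions/person"}},
    },
    "required": ["kind", "priority", "reporter"],
}

# The object you pass as the output_format option
output_format = {"type": "json_schema", "schema": ticket_schema}


def resolve_local_ref(schema: dict, ref: str) -> dict:
    """Hypothetical helper: follow a "#/a/b" reference from the schema root."""
    node = schema
    for part in ref[2:].split("/"):
        node = node[part]
    return node


person = resolve_local_ref(ticket_schema, "#/definitions/person")
print(person["required"])  # ['name']
```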

A schema that isn't valid JSON Schema fails the run at startup with an error naming the problem. Before v2.1.205, an invalid schema was silently ignored and the agent returned unstructured text.
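
One common mistake is writing a language type name, such as `int`, where JSON Schema expects `integer`. A minimal sketch of catching that in a unit test before a run starts; `invalid_types` is a hypothetical helper that inspects only `type`, `properties`, and object-valued `items`, so it is far from a full schema check.

```python theme={null}
# The type names defined by JSON Schema draft-07
VALID_TYPES = {"object", "array", "string", "number", "integer", "boolean", "null"}


def invalid_types(schema, path: str = "#") -> list[str]:
    """Hypothetical lint: report unknown `type` names and where they occur."""
    if not isinstance(schema, dict):
        return []  # true/false are valid subschemas with no `type` to check
    declared = schema.get("type", [])
    names = [declared] if isinstance(declared, str) else declared
    problems = [
        f"{path}: unknown type {name!r}" for name in names if name not in VALID_TYPES
    ]
    for key, subschema in schema.get("properties", {}).items():
        problems += invalid_types(subschema, f"{path}/properties/{key}")
    problems += invalid_types(schema.get("items"), f"{path}/items")
    return problems


broken = {"type": "object", "properties": {"year": {"type": "int"}}}
print(invalid_types(broken))  # ["#/properties/year: unknown type 'int'"]
```

For a complete check, the third-party `jsonschema` package provides `Draft7Validator.check_schema()`, which validates a schema against the draft-07 meta-schema.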

The `format` keyword, such as `"format": "email"`, is accepted as an annotation, but the SDK's validator doesn't enforce it. Before v2.1.205, any schema containing `format` was treated as invalid and therefore ignored.
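
Since `format` isn't enforced, check it yourself if your application depends on it. A minimal sketch, assuming top-level string fields; `bad_email_fields` is a hypothetical helper, and its regular expression is a loose sanity check rather than full email validation.

```python theme={null}
import re

# Assumed loose pattern: something@something.something, with no spaces
EMAIL = re.compile(r"[^@\s]+@[^@\s]+\.[^@\s]+")


def bad_email_fields(schema: dict, data: dict) -> list[str]:
    """Hypothetical check: list present "email" fields that fail the pattern."""
    return [
        key
        for key, subschema in schema.get("properties", {}).items()
        if subschema.get("format") == "email"
        and key in data
        and not EMAIL.fullmatch(data[key])
    ]


schema = {
    "type": "object",
    "properties": {"email": {"type": "string", "format": "email"}},
}

print(bad_email_fields(schema, {"email": "ada@example.com"}))  # []
print(bad_email_fields(schema, {"email": "not provided"}))  # ['email']
```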

## Example: TODO tracking agent

This example shows structured outputs combined with multi-step tool use. The agent finds TODO comments in the codebase, then looks up git blame information for each one. It decides which tools to use (Grep to search, Bash to run git commands) and combines the results into a single structured response.

The schema includes optional fields (`author` and `date`) since git blame information might not be available for all files. The agent fills in what it can find and omits the rest.

```typescript TypeScript theme={null}
import { query } from "@anthropic-ai/claude-agent-sdk";

// Define structure for TODO extraction
const todoSchema = {
  type: "object",
  properties: {
    todos: {
      type: "array",
      items: {
        type: "object",
        properties: {
          text: { type: "string" },
          file: { type: "string" },
          line: { type: "number" },
          author: { type: "string" },
          date: { type: "string" }
        },
        required: ["text", "file", "line"]
      }
    },
    total_count: { type: "number" }
  },
  required: ["todos", "total_count"]
};

// Agent uses Grep to find TODOs, Bash to get git blame info
try {
  for await (const message of query({
    prompt: "Find all TODO comments in this codebase and identify who added them",
    options: {
      outputFormat: {
        type: "json_schema",
        schema: todoSchema
      }
    }
  })) {
    if (message.type === "result" && message.subtype === "success" && !message.is_error && message.structured_output) {
      const data = message.structured_output as { total_count: number; todos: Array<{ file: string; line: number; text: string; author?: string; date?: string }> };
      console.log(`Found ${data.total_count} TODOs`);
      data.todos.forEach((todo) => {
        console.log(`${todo.file}:${todo.line} - ${todo.text}`);
        if (todo.author) {
          console.log(`  Added by ${todo.author} on ${todo.date}`);
        }
      });
    }
  }
} catch (error) {
  // A single-shot query() throws after yielding an error result, such as
  // error_max_structured_output_retries; see the Error handling section.
  console.error(`Session ended with an error: ${error}`);
}
```

```python Python theme={null}
import asyncio
from claude_agent_sdk import query, ClaudeAgentOptions, ResultMessage

# Define structure for TODO extraction
todo_schema = {
    "type": "object",
    "properties": {
        "todos": {
            "type": "array",
            "items": {
                "type": "object",
                "properties": {
                    "text": {"type": "string"},
                    "file": {"type": "string"},
                    "line": {"type": "number"},
                    "author": {"type": "string"},
                    "date": {"type": "string"},
                },
                "required": ["text", "file", "line"],
            },
        },
        "total_count": {"type": "number"},
    },
    "required": ["todos", "total_count"],
}


async def main():
    # Agent uses Grep to find TODOs, Bash to get git blame info
    try:
        async for message in query(
            prompt="Find all TODO comments in this codebase and identify who added them",
            options=ClaudeAgentOptions(
                output_format={"type": "json_schema", "schema": todo_schema}
            ),
        ):
            if (
                isinstance(message, ResultMessage)
                and not message.is_error
                and message.structured_output
            ):
                data = message.structured_output
                print(f"Found {data['total_count']} TODOs")
                for todo in data["todos"]:
                    print(f"{todo['file']}:{todo['line']} - {todo['text']}")
                    if "author" in todo:
                        print(f"  Added by {todo['author']} on {todo['date']}")
    except Exception as error:
        # A single-shot query() raises after yielding an error result, such as
        # error_max_structured_output_retries; see the Error handling section.
        print(f"Session ended with an error: {error}")


asyncio.run(main())
```
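
The schema guarantees field names and types, but it doesn't tie `total_count` to the length of `todos`, and `author` and `date` can each be missing independently. A sketch of handling both cases after validation; the helpers and sample data are hypothetical.

```python theme={null}
def format_todo(todo: dict) -> str:
    """Hypothetical formatter: append whichever blame fields are present."""
    line = f"{todo['file']}:{todo['line']} - {todo['text']}"
    blame = [todo[key] for key in ("author", "date") if key in todo]
    return f"{line} ({', '.join(blame)})" if blame else line


def count_matches(data: dict) -> bool:
    """Hypothetical cross-field check that the schema above doesn't express."""
    return data["total_count"] == len(data["todos"])


# Hypothetical output that satisfies the schema but has an inconsistent count
data = {
    "todos": [
        {"text": "handle timeout", "file": "app.py", "line": 12, "author": "sam"},
        {"text": "add tests", "file": "util.py", "line": 3},
    ],
    "total_count": 3,
}

for todo in data["todos"]:
    print(format_todo(todo))
# app.py:12 - handle timeout (sam)
# util.py:3 - add tests

print(count_matches(data))  # False
```

When a value can be derived from other fields, computing it in your code (here, `len(data["todos"])`) avoids the inconsistency altogether.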

## Recognize the StructuredOutput tool call

When you set `outputFormat` in TypeScript or `output_format` in Python, your message stream carries a tool call named `StructuredOutput` that you never defined. Claude Code adds this tool to the session, and the agent calls it to return its answer. The [system init message](/docs/en/agent-sdk/typescript#sdksystemmessage) lists it in the `tools` array, and each call arrives as two blocks:

* A `tool_use` block named `StructuredOutput`, whose input is the object the agent produced for your schema
* A `tool_result` block reading `Structured output provided successfully`

When that object doesn't match your schema, the `tool_result` carries `is_error: true` instead and the agent calls `StructuredOutput` again, so your stream can hold several calls for one query. Read the validated data from `structured_output` on the result message rather than from a `tool_use` block, and see [Error handling](#error-handling) for the result you get when no attempt succeeds.
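
The repeated calls can still be useful as a diagnostic, for example to see how often a schema gets rejected. A minimal sketch, assuming you have collected the content blocks as plain dicts (adapt the field access to the block types your SDK yields); `summarize_attempts`, the IDs, and the sample blocks are hypothetical.

```python theme={null}
def summarize_attempts(blocks: list[dict]) -> tuple[int, int]:
    """Hypothetical helper: return (StructuredOutput calls, rejected calls)."""
    call_ids = {
        block["id"]
        for block in blocks
        if block["type"] == "tool_use" and block["name"] == "StructuredOutput"
    }
    rejected = sum(
        1
        for block in blocks
        if block["type"] == "tool_result"
        and block["tool_use_id"] in call_ids
        and block.get("is_error")
    )
    return len(call_ids), rejected


# Hypothetical stream: the first attempt is rejected, the second is accepted
blocks = [
    {"type": "tool_use", "id": "call_1", "name": "StructuredOutput", "input": {}},
    {"type": "tool_result", "tool_use_id": "call_1", "is_error": True},
    {"type": "tool_use", "id": "call_2", "name": "StructuredOutput", "input": {"name": "Ada"}},
    {"type": "tool_result", "tool_use_id": "call_2"},
]

print(summarize_attempts(blocks))  # (2, 1)
```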

If your application shows or logs tool calls, skip the ones named `StructuredOutput` so the mechanism doesn't appear as a step the agent chose. A `tool_result` block carries no tool name, only the `tool_use_id` of the call it answers, so match that against the `id` of each call you skipped.
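
A minimal sketch of that filter, assuming content blocks arrive in stream order as plain dicts (adapt the field access to the block types your SDK yields). `visible_blocks`, the IDs, and the sample blocks are hypothetical.

```python theme={null}
from typing import Iterable, Iterator


def visible_blocks(blocks: Iterable[dict]) -> Iterator[dict]:
    """Hypothetical filter: drop StructuredOutput calls and their results."""
    skipped_ids: set[str] = set()
    for block in blocks:
        if block["type"] == "tool_use" and block["name"] == "StructuredOutput":
            # Remember the id, because the matching tool_result has no tool name
            skipped_ids.add(block["id"])
        elif block["type"] == "tool_result" and block["tool_use_id"] in skipped_ids:
            continue
        else:
            yield block


# Hypothetical stream: one Grep call, then the structured answer
stream = [
    {"type": "tool_use", "id": "call_1", "name": "Grep"},
    {"type": "tool_result", "tool_use_id": "call_1"},
    {"type": "tool_use", "id": "call_2", "name": "StructuredOutput"},
    {"type": "tool_result", "tool_use_id": "call_2"},
]

shown = list(visible_blocks(stream))
print(len(shown))  # 2: the Grep call and its result
```

Keep one set of skipped IDs for the whole stream, since a call and its result can arrive in different messages.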

## Error handling

Structured output generation fails when the agent cannot produce valid JSON matching your schema within the retry limit. This typically happens when the schema is too complex for the task or the task itself is ambiguous. It can also happen without any validation failure: a [model fallback](/docs/en/model-config#automatic-model-fallback) can retract an already-completed output mid-stream, and if no retry replaces it, the run ends with the same `error_max_structured_output_retries` error. Check the `errors` list on the error result message to tell the two causes apart before debugging your schema.

Check the result message's `subtype`:

| Subtype | Meaning |
| - | - |
| `success` | The run ended without an error subtype |
| `error_max_structured_output_retries` | No valid output remained after multiple attempts (validation failures, or a model-fallback retraction with no successful retry) |

A `success` subtype doesn't by itself mean the run produced an answer. Treat a result as a failure when the result's `is_error` is `true` or `structured_output` is absent:

* **`is_error` on the result is `true`**: for example, the final model request ended in an API error or a refusal. Don't use a `structured_output` value on such a result.
* **`structured_output` is absent**: to find the cause, see [structured_output is None but the result says success](/docs/en/agent-sdk/troubleshooting#structured_output-is-none-but-the-result-says-success).

The example below applies these checks:

```typescript TypeScript theme={null}
import { query } from "@anthropic-ai/claude-agent-sdk";

const contactSchema = {
  type: "object",
  properties: {
    name: { type: "string" },
    email: { type: "string" }
  },
  required: ["name"]
};

try {
  for await (const msg of query({
    prompt: "Extract contact info from the document",
    options: {
      outputFormat: {
        type: "json_schema",
        schema: contactSchema
      }
    }
  })) {
    if (msg.type === "result") {
      if (msg.subtype === "success" && !msg.is_error && msg.structured_output) {
        // Use the validated output
        console.log(msg.structured_output);
      } else if (msg.subtype === "error_max_structured_output_retries") {
        console.error("Could not produce valid output");
      } else {
        console.error("Run ended with an error or without a structured output");
      }
    }
  }
} catch (error) {
  // A single-shot query() throws after yielding an error result. If the
  // failure was an error result, the error subtype branches above have
  // already run; connection or process failures yield no result message.
  console.log(`Session ended with an error: ${error}`);
}
```

```python Python theme={null}
import asyncio
from claude_agent_sdk import query, ClaudeAgentOptions, ResultMessage

contact_schema = {
    "type": "object",
    "properties": {
        "name": {"type": "string"},
        "email": {"type": "string"},
    },
    "required": ["name"],
}


async def main():
    try:
        async for message in query(
            prompt="Extract contact info from the document",
            options=ClaudeAgentOptions(
                output_format={"type": "json_schema", "schema": contact_schema}
            ),
        ):
            if isinstance(message, ResultMessage):
                if (
                    message.subtype == "success"
                    and not message.is_error
                    and message.structured_output
                ):
                    # Use the validated output
                    print(message.structured_output)
                elif message.subtype == "error_max_structured_output_retries":
                    print("Could not produce valid output")
                else:
                    print("Run ended with an error or without a structured output")
    except Exception as error:
        # A single-shot query() raises after yielding an error result. If the
        # failure was an error result, the error subtype branches above have
        # already run; connection or process failures yield no result message.
        print(f"Session ended with an error: {error}")


asyncio.run(main())
```
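
If several call sites need these checks, you can move them into one function that is easy to unit test. A minimal sketch: `classify_result` and its return labels are hypothetical, and `SimpleNamespace` stands in for the result message's `subtype`, `is_error`, and `structured_output` fields.

```python theme={null}
from types import SimpleNamespace


def classify_result(result) -> str:
    """Hypothetical helper: map a result message to a single outcome label."""
    if result.subtype == "error_max_structured_output_retries":
        return "retries_exhausted"
    if result.subtype != "success" or result.is_error:
        return "error"  # ignore structured_output even if it is present
    if result.structured_output is None:
        return "missing_output"
    return "ok"


def fake_result(subtype="success", is_error=False, structured_output=None):
    """Hypothetical stand-in for a result message."""
    return SimpleNamespace(
        subtype=subtype, is_error=is_error, structured_output=structured_output
    )


print(classify_result(fake_result(structured_output={"name": "Ada"})))  # ok
print(classify_result(fake_result(is_error=True, structured_output={})))  # error
print(classify_result(fake_result()))  # missing_output
```

Comparing against `None` instead of testing truthiness keeps an empty object, which is valid for a schema with no required fields, from being reported as missing.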

**Tips for avoiding errors:**

* **Keep schemas focused.** Deeply nested schemas with many required fields are harder to satisfy. Start simple and add complexity as needed.
* **Match schema to task.** If the agent might not find a value for every field, make those fields optional.
* **Use clear prompts.** Ambiguous prompts make it harder for the agent to know what output to produce.
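
The tip about optional fields can be sketched as follows: the same partial data fails a strict schema and passes once the uncertain fields are no longer required. The `relax` and `missing_required` helpers and the contact fields are hypothetical, and only top-level `required` keys are checked.

```python theme={null}
import copy


def relax(schema: dict, optional: set[str]) -> dict:
    """Hypothetical helper: copy a schema and drop names from `required`."""
    relaxed = copy.deepcopy(schema)
    relaxed["required"] = [
        key for key in schema.get("required", []) if key not in optional
    ]
    return relaxed


def missing_required(schema: dict, data: dict) -> list[str]:
    """Hypothetical check of top-level `required` keys only."""
    return [key for key in schema.get("required", []) if key not in data]


strict = {
    "type": "object",
    "properties": {
        "name": {"type": "string"},
        "email": {"type": "string"},
        "phone": {"type": "string"},
    },
    "required": ["name", "email", "phone"],
}
relaxed = relax(strict, {"email", "phone"})

found = {"name": "Ada"}  # hypothetical source that lists only a name
print(missing_required(strict, found))  # ['email', 'phone']
print(missing_required(relaxed, found))  # []
```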

## Related resources

* [JSON Schema documentation](https://json-schema.org/): learn JSON Schema syntax for defining complex schemas with nested objects, arrays, enums, and validation constraints
* [API Structured Outputs](https://platform.claude.com/docs/en/build-with-claude/structured-outputs): use structured outputs with the Claude API directly for single-turn requests without tool use
* [Custom tools](/docs/en/agent-sdk/custom-tools): give your agent custom tools to call during execution before returning structured output