# Subagents in the SDK
Source: https://code.claude.com/docs/en/agent-sdk/subagents

Define and invoke subagents to isolate context, run tasks in parallel, and apply specialized instructions in your Claude Agent SDK applications.

Subagents are separate agent instances that your main agent can spawn to handle focused subtasks.
Each one works in its own context with its own instructions, so delegating doesn't add to the main agent's prompt, and several can run in parallel.

## Overview

You can create subagents in three ways:

* **Programmatically**: use the `agents` parameter in your `query()` options. See the [TypeScript](/docs/en/agent-sdk/typescript#agentdefinition) and [Python](/docs/en/agent-sdk/python#agentdefinition) references
* **Filesystem-based**: define agents as markdown files in `.claude/agents/` directories. See [defining subagents as files](/docs/en/sub-agents)
* **Built-in general-purpose**: Claude can invoke the built-in `general-purpose` subagent at any time via the Agent tool without you defining anything

This guide focuses on the programmatic approach, which is recommended for SDK applications.

## Benefits of using subagents

Because subagents are separate agent instances, delegating work to them gives you four benefits:

* **Context isolation**: each subagent runs in its own conversation, which starts fresh unless the subagent is a [fork](/docs/en/sub-agents#fork-the-current-conversation). Either way, intermediate tool calls and results stay inside the subagent; only its final message returns to the parent. A `research-assistant` subagent can explore dozens of files without any of that content accumulating in the main conversation. The parent receives a concise summary, not every file the subagent read. See [What subagents inherit](#what-subagents-inherit) for exactly what's in the subagent's context.
* **Parallelization**: multiple subagents can run concurrently, so independent subtasks finish in the time of the slowest one rather than the sum of all of them. During a code review, you can run `style-checker`, `security-scanner`, and `test-coverage` subagents simultaneously instead of sequentially.
* **Specialized instructions and knowledge**: each subagent can have a tailored system prompt with specific expertise, best practices, and constraints. A `database-migration` subagent can have detailed knowledge about SQL best practices, rollback strategies, and data integrity checks that would be unnecessary noise in the main agent's instructions.
* **Tool restrictions**: you can limit a subagent to specific tools, which reduces the risk of unintended actions. A `doc-reviewer` subagent with only the Read and Grep tools can analyze your documentation files but can't modify them.
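
The parallelization benefit can be illustrated without the SDK. This minimal sketch uses `asyncio.sleep` as a stand-in for subagent work; the durations and helper functions are hypothetical and only show why concurrent subtasks take roughly as long as the slowest one.

```python Python theme={null}
import asyncio
import time

# Hypothetical durations in seconds, not measurements of real subagents
DURATIONS = {"style-checker": 0.1, "security-scanner": 0.3, "test-coverage": 0.2}


async def fake_subagent(name: str) -> str:
    """Hypothetical stand-in: sleep instead of doing real work."""
    await asyncio.sleep(DURATIONS[name])
    return f"{name} report"


async def run_sequentially() -> list[str]:
    # Each subtask starts only after the previous one finishes
    return [await fake_subagent(name) for name in DURATIONS]


async def run_concurrently() -> list[str]:
    # All subtasks start together; gather keeps the results in input order
    return await asyncio.gather(*(fake_subagent(name) for name in DURATIONS))


def elapsed(runner) -> float:
    """Run an async function to completion and return the wall-clock seconds."""
    start = time.perf_counter()
    asyncio.run(runner())
    return time.perf_counter() - start


sequential = elapsed(run_sequentially)  # close to the sum of the durations
concurrent = elapsed(run_concurrently)  # close to the longest duration
print(f"sequential: {sequential:.1f}s, concurrent: {concurrent:.1f}s")
```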

## Create subagents

### Programmatic definition (recommended)

Define subagents directly in your code using the `agents` parameter. Claude invokes subagents through the `Agent` tool.

Most examples on this page print only the final result. To confirm that Claude delegated to a subagent rather than answering directly, see [Detect subagent invocation](#detect-subagent-invocation).

This example creates two subagents: a code reviewer with read-only access and a test runner that can execute commands.

```python Python theme={null}
import asyncio
from claude_agent_sdk import query, ClaudeAgentOptions, AgentDefinition


async def main():
    async for message in query(
        prompt="Review the authentication module for security issues",
        options=ClaudeAgentOptions(
            # Auto-approve these tools
            allowed_tools=["Read", "Grep", "Glob", "Agent", "Bash(npm test *)"],
            agents={
                "code-reviewer": AgentDefinition(
                    # description tells Claude when to use this subagent
                    description="Expert code review specialist. Use for quality, security, and maintainability reviews.",
                    # prompt defines the subagent's behavior and expertise
                    prompt="""You are a code review specialist with expertise in security, performance, and best practices.

When reviewing code:
- Identify security vulnerabilities
- Check for performance issues
- Verify adherence to coding standards
- Suggest specific improvements

Be thorough but concise in your feedback.""",
                    # tools restricts what the subagent can do (read-only here)
                    tools=["Read", "Grep", "Glob"],
                    # model overrides the default model for this subagent
                    model="sonnet",
                ),
                "test-runner": AgentDefinition(
                    description="Runs and analyzes test suites. Use for test execution and coverage analysis.",
                    prompt="""You are a test execution specialist. Run tests and provide clear analysis of results.

Focus on:
- Running test commands
- Analyzing test output
- Identifying failing tests
- Suggesting fixes for failures""",
                    # Bash access lets this subagent run test commands
                    tools=["Bash", "Read", "Grep"],
                ),
            },
        ),
    ):
        if hasattr(message, "result"):
            print(message.result)


asyncio.run(main())
```

```typescript TypeScript theme={null}
import { query } from "@anthropic-ai/claude-agent-sdk";

for await (const message of query({
  prompt: "Review the authentication module for security issues",
  options: {
    // Auto-approve these tools
    allowedTools: ["Read", "Grep", "Glob", "Agent", "Bash(npm test *)"],
    agents: {
      "code-reviewer": {
        // description tells Claude when to use this subagent
        description:
          "Expert code review specialist. Use for quality, security, and maintainability reviews.",
        // prompt defines the subagent's behavior and expertise
        prompt: `You are a code review specialist with expertise in security, performance, and best practices.

When reviewing code:
- Identify security vulnerabilities
- Check for performance issues
- Verify adherence to coding standards
- Suggest specific improvements

Be thorough but concise in your feedback.`,
        // tools restricts what the subagent can do (read-only here)
        tools: ["Read", "Grep", "Glob"],
        // model overrides the default model for this subagent
        model: "sonnet"
      },
      "test-runner": {
        description:
          "Runs and analyzes test suites. Use for test execution and coverage analysis.",
        prompt: `You are a test execution specialist. Run tests and provide clear analysis of results.

Focus on:
- Running test commands
- Analyzing test output
- Identifying failing tests
- Suggesting fixes for failures`,
        // Bash access lets this subagent run test commands
        tools: ["Bash", "Read", "Grep"]
      }
    }
  }
})) {
  if ("result" in message) console.log(message.result);
}
```

### AgentDefinition configuration

| Field | Type | Required | Description |
| :- | :- | :- | :- |
| `description` | `string` | Yes | Natural language description of when to use this agent |
| `prompt` | `string` | Yes | The agent's system prompt defining its role and behavior |
| `tools` | `string[]` | No | Array of tool names available to this agent; listing one doesn't [pre-approve](/docs/en/agent-sdk/permissions#allow-and-deny-rules) it. If omitted, inherits every [tool available to subagents](/docs/en/sub-agents#available-tools) |
| `disallowedTools` | `string[]` | No | Array of tool names to remove from the agent's tool set. MCP server-level patterns are also accepted: `mcp__server` or `mcp__server__*` removes every tool from that server, and `mcp__*` removes every MCP tool from any server |
| `model` | `string` | No | Model override for this agent. Accepts an alias such as `'fable'`, `'opus'`, `'sonnet'`, `'haiku'`, `'inherit'`, or a full model ID. `'inherit'` uses the model of the agent that spawned this one. When you omit `model`, Claude Code picks the model in the [subagent model order](/docs/en/sub-agents#choose-a-model) |
| `skills` | `string[]` | No | List of skill names to preload into the agent's context at startup. At most the [first 32 distinct names](/docs/en/sub-agents#preload-skills-into-subagents) in the list are preloaded. Unlisted skills remain invocable through the Skill tool |
| `memory` | `'user' \| 'project' \| 'local'` | No | Memory source for this agent |
| `mcpServers` | `(string \| object)[]` | No | MCP servers to add to any that this agent inherits, by name or inline config |
| `initialPrompt` | `string` | No | Auto-submitted as the first user turn when this agent runs as the main thread agent. Ignored when the agent is invoked as a subagent |
| `maxTurns` | `number` | No | Maximum number of agentic turns before the agent stops. When the agent reaches the limit, Claude Code returns its output marked as partial, and you can [resume the agent](#resume-subagents) to continue. The partial marking requires Claude Code v2.1.246 or later |
| `autoCompactWindow` | `number` | No | Lower the [auto-compact window](/docs/en/sub-agents#subagent-auto-compact-window) for this agent when it runs as a subagent, to a token count of `100000` or more. Requires TypeScript Agent SDK v0.3.296 or later. The Python SDK's [`AgentDefinition`](/docs/en/agent-sdk/python#agentdefinition) doesn't have this field |
| `background` | `boolean` | No | Run this agent as a non-blocking background task when invoked |
| `omitClaudeMd` | `boolean` | No | Leave the user, project, and local CLAUDE.md files out of this agent's initial context; managed policy files still load. Ignored when the agent runs as the main thread agent. Requires TypeScript Agent SDK v0.3.271 or later. The Python SDK's [`AgentDefinition`](/docs/en/agent-sdk/python#agentdefinition) doesn't have this field |
| `effort` | `'low' \| 'medium' \| 'high' \| 'xhigh' \| 'max' \| number` | No | Reasoning effort level for this agent |
| `permissionMode` | `PermissionMode` | No | Permission mode for tool execution within this agent. The [subagent inheritance rules](/docs/en/agent-sdk/permissions#available-modes) decide when it applies |
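
The `disallowedTools` patterns in the table can be sketched as a small matcher. This is a model of the rules as described, not Claude Code's implementation. It assumes MCP tools are named `mcp__<server>__<tool>`, and the helper, server names, and tool names are hypothetical.

```python Python theme={null}
def is_disallowed(tool: str, patterns: list[str]) -> bool:
    """Hypothetical model of disallowedTools matching."""
    for pattern in patterns:
        if pattern == tool:
            return True  # exact tool name
        if pattern == "mcp__*":
            if tool.startswith("mcp__"):
                return True  # any MCP tool from any server
        elif pattern.startswith("mcp__"):
            # Treat mcp__server and mcp__server__* as the same server-level rule
            server = pattern.removesuffix("__*")
            if server.count("__") == 1 and tool.startswith(server + "__"):
                return True
    return False


# Assumption: MCP tools are named mcp__<server>__<tool>; these names are made up
tools = ["Read", "Write", "mcp__tracker__create_issue", "mcp__chat__post_message"]
remaining = [t for t in tools if not is_disallowed(t, ["Write", "mcp__tracker"])]
print(remaining)  # ['Read', 'mcp__chat__post_message']
```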

In the Python SDK, multi-word field names such as `disallowedTools` and `mcpServers` keep their camelCase spelling to match the wire format rather than following Python's snake_case convention. See the [`AgentDefinition` reference](/docs/en/agent-sdk/python#agentdefinition) for details.
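
If your application stores agent settings with snake_case keys, one option is to convert them before building the definition. This minimal sketch assumes such a config; the `to_camel` helper and the setting values are hypothetical.

```python Python theme={null}
def to_camel(name: str) -> str:
    """Hypothetical helper: convert snake_case to camelCase."""
    head, *rest = name.split("_")
    return head + "".join(word.capitalize() for word in rest)


# Hypothetical application config written in Python's usual snake_case
config = {
    "description": "Reviews documentation for accuracy.",
    "prompt": "You review documentation and report problems.",
    "disallowed_tools": ["Write", "Edit"],
    "max_turns": 10,
}

# Single-word keys are unchanged; multi-word keys take the camelCase spelling
definition_kwargs = {to_camel(key): value for key, value in config.items()}
print(list(definition_kwargs))  # ['description', 'prompt', 'disallowedTools', 'maxTurns']
```

You could then call `AgentDefinition(**definition_kwargs)`. The conversion applies to `AgentDefinition` fields only: `ClaudeAgentOptions` fields such as `allowed_tools` use snake_case in the examples on this page.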

#### Choose whether Claude waits for subagents

By default, a subagent your main agent spawns [runs in the background](/docs/en/sub-agents#run-subagents-in-foreground-or-background). The Agent tool result has `status: "async_launched"`, and the report arrives in a later turn.

When Claude's next action needs the report, it waits: the call blocks and returns `status: "completed"`. You can influence this choice in two places:

* **In your prompt**: ask Claude to wait, such as "run the test-runner agent and wait for it"
* **In the definition**: set `background` to `true` to keep that agent in the background
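
Because either status can come back, code that inspects Agent tool results should handle both. This minimal sketch assumes you have already extracted the result as a dictionary with a `status` key; the `next_step` helper is hypothetical.

```python Python theme={null}
def next_step(agent_result: dict) -> str:
    """Hypothetical helper: decide what to do from an Agent tool result's status."""
    status = agent_result.get("status")
    if status == "completed":
        # Claude waited, so the call has already returned
        return "report ready"
    if status == "async_launched":
        # The subagent is running in the background
        return "keep reading: the report arrives in a later turn"
    # Surface anything else instead of assuming success
    return f"unhandled status: {status}"


# Assumption: results are plain dictionaries shaped like these
for result in ({"status": "async_launched"}, {"status": "completed"}):
    print(next_step(result))
```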

### Filesystem-based definition (alternative)

You can also define subagents as markdown files in `.claude/agents/` directories. See the [Claude Code subagents documentation](/docs/en/sub-agents) for details on this approach. Programmatically defined agents take precedence over filesystem-based agents with the same name.
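
As a rough sketch of what such a file can look like, this script writes one into a temporary project. It assumes a YAML frontmatter block with `name`, `description`, and comma-separated `tools`, followed by the system prompt as the body; check the linked page for the supported fields. The `write_agent_file` helper is hypothetical.

```python Python theme={null}
import json
import tempfile
from pathlib import Path


def write_agent_file(root: Path, name: str, description: str, tools: list[str], prompt: str) -> Path:
    """Hypothetical helper: write .claude/agents/<name>.md under root."""
    agents_dir = root / ".claude" / "agents"
    agents_dir.mkdir(parents=True, exist_ok=True)
    # Assumed frontmatter layout; json.dumps quotes the description safely for YAML
    text = (
        "---\n"
        f"name: {name}\n"
        f"description: {json.dumps(description)}\n"
        f"tools: {', '.join(tools)}\n"
        "---\n\n"
        f"{prompt}\n"
    )
    path = agents_dir / f"{name}.md"
    path.write_text(text, encoding="utf-8")
    return path


with tempfile.TemporaryDirectory() as project:
    agent_path = write_agent_file(
        Path(project),
        name="doc-reviewer",
        description="Reviews documentation for accuracy.",
        tools=["Read", "Grep"],
        prompt="You review documentation and report problems without editing files.",
    )
    agent_text = agent_path.read_text(encoding="utf-8")
    print(agent_text)
```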

> [!NOTE]
>
> When Claude calls the Agent tool without a `subagent_type`, it gets the built-in `general-purpose` subagent, which Claude can spawn even when you define no agents of your own. Setting [`CLAUDE_AGENT_SDK_DISABLE_BUILTIN_AGENTS=1`](/docs/en/env-vars) removes that default, and such a call fails with [`subagent_type is required`](/docs/en/errors#subagent-type-is-required).

## What subagents inherit

A [fork](/docs/en/sub-agents#fork-the-current-conversation) inherits the parent conversation. Any other subagent starts fresh, so the Agent tool's prompt string must include the file paths, error messages, and decisions it needs.

The table below lists what a non-fork subagent's context contains and what it leaves out.

| The subagent receives | The subagent doesn't receive |
| :- | :- |
| Its own system prompt (`AgentDefinition.prompt`) and the Agent tool's prompt | The parent's full conversation history |
| Project CLAUDE.md (loaded via [`settingSources`](/docs/en/agent-sdk/claude-code-features#control-filesystem-settings-with-settingsources)). An agent that sets [`omitClaudeMd`](#agentdefinition-configuration) starts without it | Preloaded skill content, unless listed in `AgentDefinition.skills` |
| Tool definitions (inherited from parent or the subset in `tools`, [filtered for background runs](/docs/en/sub-agents#available-tools)) | The parent's system prompt |
| The main session's extended thinking configuration | |
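
Since a non-fork subagent doesn't see the parent's history, one approach is to assemble a self-contained briefing and ask Claude to pass it along. This minimal sketch is one possible format; the `build_delegation_prompt` helper, file path, error text, and decision are all hypothetical.

```python Python theme={null}
def build_delegation_prompt(
    agent: str, task: str, files: list[str], errors: list[str], decisions: list[str]
) -> str:
    """Hypothetical helper: pack the context a fresh subagent needs into one prompt."""
    lines = [
        f"Use the {agent} agent. Include this full briefing in its prompt.",
        f"Task: {task}",
    ]
    # Add only the sections that have content
    for title, items in (("Files", files), ("Errors", errors), ("Decisions", decisions)):
        if items:
            lines.append(f"{title}:")
            lines.extend(f"- {item}" for item in items)
    return "\n".join(lines)


# Hypothetical values for illustration
prompt = build_delegation_prompt(
    agent="code-reviewer",
    task="Find the cause of the failing login check",
    files=["src/auth/login.py"],
    errors=["AssertionError in the login test"],
    decisions=["Keep the public login function signature unchanged"],
)
print(prompt)
```

Claude writes the actual Agent tool prompt, so this is a request rather than a guarantee.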

## Subagent reports

The parent agent receives a subagent's final report but may summarize it in its own response. To keep the report verbatim in the user-facing response, ask for that in the `prompt` parameter or the `systemPrompt` option (`system_prompt` in Python) you pass to the main `query()` call.
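
A minimal sketch of the prompt route follows. The helper and the exact wording of the instruction are assumptions, so adjust the phrasing to your application.

```python Python theme={null}
# Assumed wording; no specific phrase is required by the SDK
VERBATIM_INSTRUCTION = (
    "When the subagent finishes, include its final report word for word. "
    "Don't summarize or shorten it."
)


def with_verbatim_report(task: str) -> str:
    """Hypothetical helper: append the verbatim request to a task prompt."""
    return f"{task}\n\n{VERBATIM_INSTRUCTION}"


prompt = with_verbatim_report("Use the code-reviewer agent to check the authentication module")
print(prompt)
```

You would pass the result as the `prompt` of the main `query()` call.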

In v2.1.210 and later, Claude Code [scans the final report for instruction-shaped patterns](/docs/en/sub-agents#subagent-output-scanning) before the parent reads it.

An API error that ends the subagent early, such as a rate limit, is never delivered as its result. See [API errors in subagents](/docs/en/sub-agents#api-errors-in-subagents) for the foreground and background behavior.

## Invoke subagents

### Automatic invocation

Claude decides when to invoke subagents based on the task and each subagent's `description`. For example, a prompt about optimizing queries matches a `performance-optimizer` subagent described as "Performance optimization specialist for query tuning".

Write clear, specific descriptions so Claude can match tasks to the right subagent.

### Explicit invocation

To ask for a specific subagent, mention it by name in your prompt:

```text theme={null}
"Use the code-reviewer agent to check the authentication module"
```

### Forked subagents

A [fork](/docs/en/sub-agents#fork-the-current-conversation) is a subagent that copies the conversation so far instead of starting fresh. From Claude Code v2.1.302, Claude can start forks in your application with nothing configured, by calling the Agent tool with `subagent_type: "fork"`.

To stop Claude from starting forks, add an [`Agent(fork)` deny rule](/docs/en/agent-sdk/permissions#allow-and-deny-rules):

```python Python theme={null}
from claude_agent_sdk import ClaudeAgentOptions

options = ClaudeAgentOptions(
    # Deny only the fork subagent type; other subagents still run
    disallowed_tools=["Agent(fork)"],
)
```

```typescript TypeScript theme={null}
const options = {
  // Deny only the fork subagent type; other subagents still run
  disallowedTools: ["Agent(fork)"]
};
```

### Dynamic agent configuration

You can create agent definitions dynamically based on runtime conditions. This example creates a security reviewer with different strictness levels, using a more capable model for strict reviews.

```python Python theme={null}
import asyncio
from claude_agent_sdk import query, ClaudeAgentOptions, AgentDefinition


# Factory function that returns an AgentDefinition
# This pattern lets you customize agents based on runtime conditions
def create_security_agent(security_level: str) -> AgentDefinition:
    is_strict = security_level == "strict"
    return AgentDefinition(
        description="Security code reviewer",
        # Customize the prompt based on strictness level
        prompt=f"You are a {'strict' if is_strict else 'balanced'} security reviewer...",
        tools=["Read", "Grep", "Glob"],
        # Key insight: use a more capable model for high-stakes reviews
        model="opus" if is_strict else "sonnet",
    )


async def main():
    # The agent is created at query time, so each request can use different settings
    async for message in query(
        prompt="Review this PR for security issues",
        options=ClaudeAgentOptions(
            allowed_tools=["Read", "Grep", "Glob", "Agent"],
            agents={
                # Call the factory with your desired configuration
                "security-reviewer": create_security_agent("strict")
            },
        ),
    ):
        if hasattr(message, "result"):
            print(message.result)


asyncio.run(main())
```

```typescript TypeScript theme={null}
import { query, type AgentDefinition } from "@anthropic-ai/claude-agent-sdk";

// Factory function that returns an AgentDefinition
// This pattern lets you customize agents based on runtime conditions
function createSecurityAgent(securityLevel: "basic" | "strict"): AgentDefinition {
  const isStrict = securityLevel === "strict";
  return {
    description: "Security code reviewer",
    // Customize the prompt based on strictness level
    prompt: `You are a ${isStrict ? "strict" : "balanced"} security reviewer...`,
    tools: ["Read", "Grep", "Glob"],
    // Key insight: use a more capable model for high-stakes reviews
    model: isStrict ? "opus" : "sonnet"
  };
}

// The agent is created at query time, so each request can use different settings
for await (const message of query({
  prompt: "Review this PR for security issues",
  options: {
    allowedTools: ["Read", "Grep", "Glob", "Agent"],
    agents: {
      // Call the factory with your desired configuration
      "security-reviewer": createSecurityAgent("strict")
    }
  }
})) {
  if ("result" in message) console.log(message.result);
}
```

## Detect subagent invocation

Claude invokes subagents through the Agent tool. To detect when a subagent is invoked, check for `tool_use` blocks where `name` is `"Agent"`.

Messages from within a subagent's context include a `parent_tool_use_id` field. In TypeScript Agent SDK v0.3.292 or later, each assistant and user message a subagent produces also carries [`agent_id`](/docs/en/agent-sdk/typescript#sdkassistantmessage), which is the `task_id` of that subagent's [task events](/docs/en/agent-sdk/typescript#sdktaskstartedmessage). The `agent_id` stays the same when you [resume the subagent](#resume-subagents).

> [!NOTE]
>
> The tool appears as `"Agent"` in `tool_use` blocks but as `"Task"` in the `system:init` tools list. Before Claude Code v2.1.63, `tool_use` blocks also named it `"Task"`. To keep detection working across SDK versions, match both values in `block.name`.

The message structure differs between SDKs. In Python, you access content blocks directly via `message.content`. In TypeScript, `SDKAssistantMessage` wraps the Claude API message, so you access content via `message.message.content`.

This example iterates through the streamed messages and logs each subagent invocation and each message that comes from inside a subagent. The TypeScript version also logs the `agent_id` of each subagent message that carries one.

```python Python theme={null}
import asyncio
from claude_agent_sdk import query, ClaudeAgentOptions, AgentDefinition, ToolUseBlock


async def main():
    async for message in query(
        prompt="Use the code-reviewer agent to review this codebase",
        options=ClaudeAgentOptions(
            allowed_tools=["Read", "Glob", "Grep", "Agent"],
            agents={
                "code-reviewer": AgentDefinition(
                    description="Expert code reviewer.",
                    prompt="Analyze code quality and suggest improvements.",
                    tools=["Read", "Glob", "Grep"],
                )
            },
        ),
    ):
        # Check for subagent invocation. Match both names: older SDK
        # versions emitted "Task", current versions emit "Agent".
        if hasattr(message, "content") and message.content:
            for block in message.content:
                if isinstance(block, ToolUseBlock) and block.name in (
                    "Task",
                    "Agent",
                ):
                    print(f"Subagent invoked: {block.input.get('subagent_type')}")

        # Check if this message is from within a subagent's context
        if hasattr(message, "parent_tool_use_id") and message.parent_tool_use_id:
            print("  (running inside subagent)")

        if hasattr(message, "result"):
            print(message.result)


asyncio.run(main())
```

```typescript TypeScript theme={null}
import { query } from "@anthropic-ai/claude-agent-sdk";

for await (const message of query({
  prompt: "Use the code-reviewer agent to review this codebase",
  options: {
    allowedTools: ["Read", "Glob", "Grep", "Agent"],
    agents: {
      "code-reviewer": {
        description: "Expert code reviewer.",
        prompt: "Analyze code quality and suggest improvements.",
        tools: ["Read", "Glob", "Grep"]
      }
    }
  }
})) {
  const msg = message as any;

  // Check for subagent invocation. Match both names: older SDK versions
  // emitted "Task", current versions emit "Agent".
  for (const block of msg.message?.content ?? []) {
    if (block.type === "tool_use" && (block.name === "Task" || block.name === "Agent")) {
      console.log(`Subagent invoked: ${block.input.subagent_type}`);
    }
  }

  // Check if this message is from within a subagent's context
  if (msg.parent_tool_use_id) {
    console.log("  (running inside subagent)");
    // On assistant and user messages, agent_id matches the task_id
    // on that subagent's task_started and other task events
    if (msg.agent_id) {
      console.log(`  agent_id: ${msg.agent_id}`);
    }
  }

  if ("result" in message) {
    console.log(message.result);
  }
}
```
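
When several subagents run at once, you may want to know which one produced a message. This minimal sketch assumes that `parent_tool_use_id` matches the `id` of the `tool_use` block that spawned the subagent. It uses `SimpleNamespace` objects as stand-ins for SDK messages, and the `label_messages` helper and IDs are hypothetical.

```python Python theme={null}
from types import SimpleNamespace


def label_messages(messages) -> list[str]:
    """Hypothetical helper: label each message with the agent it came from."""
    spawned: dict[str, str] = {}  # tool_use id -> subagent type
    labels = []
    for message in messages:
        content = getattr(message, "content", None)
        blocks = content if isinstance(content, list) else []
        for block in blocks:
            # Match both tool names, as the note above recommends
            if getattr(block, "name", None) in ("Agent", "Task"):
                spawned[block.id] = block.input.get("subagent_type", "general-purpose")
        # Assumption: parent_tool_use_id points at the spawning tool_use block's id
        parent = getattr(message, "parent_tool_use_id", None)
        labels.append(spawned.get(parent, "unknown subagent") if parent else "main")
    return labels


# Stand-in messages with made-up IDs
call = SimpleNamespace(name="Agent", id="call-1", input={"subagent_type": "code-reviewer"})
stream = [
    SimpleNamespace(content=[call], parent_tool_use_id=None),
    SimpleNamespace(content=[], parent_tool_use_id="call-1"),
    SimpleNamespace(content="done", parent_tool_use_id=None),
]
print(label_messages(stream))  # ['main', 'code-reviewer', 'main']
```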

## Resume subagents

You can resume a subagent to continue where it left off rather than starting fresh. A resumed subagent retains its full conversation history, including all previous tool calls, results, and reasoning.

### Resume a subagent from your code

When a subagent completes, the Agent tool result includes a text block containing `agentId: <id>`. The built-in [`Explore` and `Plan` agents](/docs/en/sub-agents#built-in-subagents) can leave the ID out of that text, so use a custom agent or `general-purpose` when you need to resume. To resume a subagent programmatically:

1. **Capture the session ID**: extract `session_id` from messages during the first query.
2. **Extract the agent ID**: parse `agentId` from the Agent tool result text.
3. **Resume the session**: pass `resume: sessionId` (`resume=session_id` in Python) in the second query's options, and include the agent ID in your prompt. Each `query()` call starts a new session by default, so you must resume the same session to access the subagent's transcript.

> [!NOTE]
>
> When using a custom agent, pass the same agent definition in the `agents` parameter for both queries.

The example below defines a custom `endpoint-finder` agent. The first query runs it and captures the session ID and agent ID from the Agent tool result, then the second query resumes the session to ask a follow-up question that requires context from the first analysis.

```python Python theme={null}
import asyncio
import re
from claude_agent_sdk import query, ClaudeAgentOptions, AgentDefinition, ToolResultBlock

AGENTS = {
    "endpoint-finder": AgentDefinition(
        description="Locates and catalogs API endpoints in a codebase.",
        prompt="You find and document API endpoints. Report each endpoint's path, method, and handler.",
        tools=["Read", "Grep", "Glob"],
    )
}


def extract_agent_id(block: ToolResultBlock) -> str | None:
    """Extract agentId from an Agent tool result's text content."""
    parts = block.content if isinstance(block.content, list) else [{"text": block.content}]
    for part in parts:
        if match := re.search(r"agentId:\s*([\w-]+)", part.get("text") or ""):
            return match.group(1)
    return None


async def main():
    agent_id = None
    session_id = None

    # First invocation - run the endpoint-finder subagent
    try:
        async for message in query(
            prompt="Use the endpoint-finder agent to find all API endpoints in this codebase",
            options=ClaudeAgentOptions(allowed_tools=["Read", "Grep", "Glob", "Agent"], agents=AGENTS),
        ):
            # Capture session_id from ResultMessage (needed to resume this session)
            if hasattr(message, "session_id"):
                session_id = message.session_id
            # Search tool results for the agentId trailer
            for block in getattr(message, "content", None) or []:
                if isinstance(block, ToolResultBlock):
                    agent_id = extract_agent_id(block) or agent_id
            # Print the final result
            if hasattr(message, "result"):
                print(message.result)
    except Exception as error:
        # A single-shot query() raises after yielding an error result,
        # so session_id and agent_id have already been captured by the loop above.
        print(f"Session ended with an error: {error}")

    # Second invocation - resume and ask follow-up
    if agent_id and session_id:
        async for message in query(
            prompt=f"Resume agent {agent_id} and list the top 3 most complex endpoints",
            options=ClaudeAgentOptions(
                allowed_tools=["Read", "Grep", "Glob", "Agent"], agents=AGENTS, resume=session_id
            ),
        ):
            if hasattr(message, "result"):
                print(message.result)
    else:
        print("No agentId found in the first query, so there is no subagent to resume.")


asyncio.run(main())
```

```typescript TypeScript theme={null}
import { query, type SDKMessage } from "@anthropic-ai/claude-agent-sdk";

const agents = {
  "endpoint-finder": {
    description: "Locates and catalogs API endpoints in a codebase.",
    prompt: "You find and document API endpoints. Report each endpoint's path, method, and handler.",
    tools: ["Read", "Grep", "Glob"]
  }
};

// Stringify content to search for agentId without traversing nested block types
function extractAgentId(message: SDKMessage): string | undefined {
  if (message.type !== "assistant" && message.type !== "user") return undefined;
  const content = JSON.stringify(message.message.content);
  const match = content.match(/agentId:\s*([\w-]+)/);
  return match?.[1];
}

let agentId: string | undefined;
let sessionId: string | undefined;

// First invocation - run the endpoint-finder subagent
try {
  for await (const message of query({
    prompt: "Use the endpoint-finder agent to find all API endpoints in this codebase",
    options: { allowedTools: ["Read", "Grep", "Glob", "Agent"], agents }
  })) {
    // Capture session_id from ResultMessage (needed to resume this session)
    if ("session_id" in message) sessionId = message.session_id;
    // Search message content for the agentId (appears in Agent tool results)
    const extractedId = extractAgentId(message);
    if (extractedId) agentId = extractedId;
    // Print the final result
    if ("result" in message) console.log(message.result);
  }
} catch (error) {
  // A single-shot query() throws after yielding an error result,
  // so sessionId and agentId have already been captured by the loop above.
  console.error(`Session ended with an error: ${error}`);
}

// Second invocation - resume and ask follow-up
if (agentId && sessionId) {
  for await (const message of query({
    prompt: `Resume agent ${agentId} and list the top 3 most complex endpoints`,
    options: { allowedTools: ["Read", "Grep", "Glob", "Agent"], agents, resume: sessionId }
  })) {
    if ("result" in message) console.log(message.result);
  }
} else {
  console.log("No agentId found in the first query, so there is no subagent to resume.");
}
```

Subagent transcripts are stored in separate files and persist independently of the main conversation. See [resume subagents in Claude Code](/docs/en/sub-agents#resume-subagents) for compaction behavior and the `cleanupPeriodDays` cleanup period.

## Tool restrictions

Use the `tools` field to limit what a subagent can do:

* **Omit `tools`**: the subagent gets every [tool available to subagents](/docs/en/sub-agents#available-tools)
* **List tools**: the subagent gets the tools you list. With [`memory`](/docs/en/sub-agents#enable-persistent-memory) enabled, it also gets Read, Write, and Edit. For a code reviewer that shouldn't edit files, list `["Read", "Grep", "Glob"]`

This example creates a read-only analysis agent that can examine code but can't modify files or run commands.

```python Python theme={null}
import asyncio
from claude_agent_sdk import query, ClaudeAgentOptions, AgentDefinition


async def main():
    async for message in query(
        prompt="Analyze the architecture of this codebase",
        options=ClaudeAgentOptions(
            allowed_tools=["Read", "Grep", "Glob", "Agent"],
            agents={
                "code-analyzer": AgentDefinition(
                    description="Static code analysis and architecture review",
                    prompt="""You are a code architecture analyst. Analyze code structure,
identify patterns, and suggest improvements without making changes.""",
                    # Read-only tools: no Edit, Write, or Bash access
                    tools=["Read", "Grep", "Glob"],
                )
            },
        ),
    ):
        if hasattr(message, "result"):
            print(message.result)


asyncio.run(main())
```

```typescript TypeScript theme={null}
import { query } from "@anthropic-ai/claude-agent-sdk";

for await (const message of query({
  prompt: "Analyze the architecture of this codebase",
  options: {
    allowedTools: ["Read", "Grep", "Glob", "Agent"],
    agents: {
      "code-analyzer": {
        description: "Static code analysis and architecture review",
        prompt: `You are a code architecture analyst. Analyze code structure,
identify patterns, and suggest improvements without making changes.`,
        // Read-only tools: no Edit, Write, or Bash access
        tools: ["Read", "Grep", "Glob"]
      }
    }
  }
})) {
  if ("result" in message) console.log(message.result);
}
```

### Common tool combinations

| Use case | Tools | Description |
| :- | :- | :- |
| Read-only analysis | `Read`, `Grep`, `Glob` | Can examine code but not modify or execute |
| Test execution | `Bash`, `Read`, `Grep` | Can run commands and analyze output |
| Code modification | `Read`, `Edit`, `Write`, `Grep`, `Glob` | Full read/write access without command execution |
| Full access | All tools | Inherits the tools available to subagents (omit the `tools` field) |

## Cap subagent depth, concurrency, and spend

> [!NOTE]
>
> This section applies to TypeScript SDK v0.3.219 or later and Python SDK v0.2.127 or later, the releases that bundle Claude Code v2.1.219 or later. On earlier releases, some of these limits are missing or have different defaults, so upgrade before you rely on them to bound a run. The [environment variable reference](/docs/en/env-vars) and [turns and budget](/docs/en/agent-sdk/agent-loop#turns-and-budget) pages record which Claude Code version added each variable and which version began enforcing the spend cap on subagents.

Claude decides on its own when to spawn a subagent and how many to spawn. Each subagent makes its own API requests, which count toward the query's `total_cost_usd`, and a subagent can spawn subagents of its own, so one prompt can grow into a tree of agents.
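
To get a feel for how quickly that tree can grow, this sketch counts subagents under a simplifying assumption: every agent that can spawn creates the same number of children. The fan-out of 4 is hypothetical, and real runs vary.

```python Python theme={null}
def total_subagents(fan_out: int, depth: int) -> int:
    """Count subagents when every agent above the bottom layer spawns fan_out children."""
    # Layer k below the main agent holds fan_out ** k subagents
    return sum(fan_out**layer for layer in range(1, depth + 1))


# Hypothetical fan-out of 4
print(total_subagents(4, 1))  # 4
print(total_subagents(4, 3))  # 84, from 4 + 16 + 64
```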

You can cap that growth in three ways: how deeply subagents nest, how many run at once, and how much the whole query spends. Set the depth and concurrency limits as environment variables through the [`env`](/docs/en/agent-sdk/typescript#options) option, and the spend limit as a query option:

| Limit | Set it with | Default | What Claude Code does at the limit |
| :- | :- | :- | :- |
| Depth | [`CLAUDE_CODE_MAX_SUBAGENT_SPAWN_DEPTH`](/docs/en/env-vars) | `3` layers of subagents below your main agent | Stops a subagent at the bottom layer from using the Agent tool to spawn others. See [nested subagents](/docs/en/sub-agents#let-subagents-spawn-their-own-subagents) |
| Concurrency | [`CLAUDE_CODE_MAX_CONCURRENT_SUBAGENTS`](/docs/en/env-vars) | Up to `64` subagents at once | Refuses to spawn another subagent, returning `Concurrent subagent limit reached`. See [defaults and exceptions](/docs/en/sub-agents#concurrent-subagent-limit) |
| Spend | `maxBudgetUsd` in TypeScript, `max_budget_usd` in Python | No limit. Counts the call's own spend, subagent requests included | Refuses to spawn more subagents, returning `Budget limit reached`, and stops background subagents that are still running. A turn that reaches the cap ends with the `error_max_budget_usd` result subtype. For how the caps behave across a session, see [turns and budget](/docs/en/agent-sdk/agent-loop#turns-and-budget) |
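
To see why the depth limit has such a large effect, consider a simplified model in which every agent that may spawn subagents spawns the same number of them. That fixed `fan_out` is an assumption for illustration, since Claude chooses the number itself, and `tree_size` is a hypothetical helper.

```python
def tree_size(fan_out: int, depth: int) -> int:
    """Hypothetical model: total subagents across all layers.

    Assumption: each agent above the bottom layer spawns fan_out subagents,
    so layer k below the main agent holds fan_out ** k of them.
    """
    return sum(fan_out**layer for layer in range(1, depth + 1))


print(tree_size(fan_out=4, depth=3))  # 4 + 16 + 64 = 84
print(tree_size(fan_out=4, depth=1))  # 4
```

The model counts every subagent in the tree. The concurrency limit caps only how many run at once, so it doesn't bound this total by itself.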

The TypeScript SDK replaces the subprocess environment with the `env` option. To keep variables like `PATH`, spread `process.env` into the option. The Python SDK merges the option into the inherited environment.
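
The difference between the two behaviors can be modeled with plain dictionaries. This is an illustration of the semantics, not SDK code. The function names and sample values are hypothetical, and it assumes the option's value wins when a variable appears in both places.

```python
def replace_env(inherited: dict, option: dict) -> dict:
    """Hypothetical model of TypeScript: only the option reaches the subprocess."""
    return dict(option)


def merge_env(inherited: dict, option: dict) -> dict:
    """Hypothetical model of Python: the option is layered on the inherited values."""
    # Assumption: the option wins when a key appears in both
    return {**inherited, **option}


inherited = {"PATH": "/usr/bin"}  # sample value
option = {"CLAUDE_CODE_MAX_CONCURRENT_SUBAGENTS": "5"}

print("PATH" in replace_env(inherited, option))  # False
print("PATH" in merge_env(inherited, option))  # True

# Spreading process.env first gives the replace behavior the merged result
spread = replace_env(inherited, {**inherited, **option})
print(spread == merge_env(inherited, option))  # True
```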

This example stops subagents from using the Agent tool to spawn others, allows at most five subagents at a time, and stops the query once the estimated spend reaches \$5:

```python Python theme={null}
import asyncio
from claude_agent_sdk import query, ClaudeAgentOptions, ResultMessage


async def main():
    try:
        async for message in query(
            prompt="Audit every service in this repo for unhandled promise rejections",
            options=ClaudeAgentOptions(
                allowed_tools=["Read", "Grep", "Glob", "Agent"],
                # env is merged on top of the inherited environment
                env={
                    "CLAUDE_CODE_MAX_SUBAGENT_SPAWN_DEPTH": "1",
                    "CLAUDE_CODE_MAX_CONCURRENT_SUBAGENTS": "5",
                },
                max_budget_usd=5.0,
            ),
        ):
            if isinstance(message, ResultMessage):
                print(f"{message.subtype}: ${message.total_cost_usd}")
    except Exception as error:
        # A single-shot query() raises after yielding an error result,
        # so the budget-capped result has already been printed above.
        print(f"Session ended with an error: {error}")


asyncio.run(main())
```

```typescript TypeScript theme={null}
import { query } from "@anthropic-ai/claude-agent-sdk";

try {
  for await (const message of query({
    prompt: "Audit every service in this repo for unhandled promise rejections",
    options: {
      allowedTools: ["Read", "Grep", "Glob", "Agent"],
      // env replaces the subprocess environment, so spread process.env to keep PATH
      env: {
        ...process.env,
        CLAUDE_CODE_MAX_SUBAGENT_SPAWN_DEPTH: "1",
        CLAUDE_CODE_MAX_CONCURRENT_SUBAGENTS: "5",
      },
      maxBudgetUsd: 5,
    },
  })) {
    if (message.type === "result") {
      console.log(`${message.subtype}: $${message.total_cost_usd}`);
    }
  }
} catch (error) {
  // A single-shot query() throws after yielding an error result,
  // so the budget-capped result has already been logged above.
  console.error(`Session ended with an error: ${error}`);
}
```

What you see depends on which limit, if any, the query reaches:

* **Under the spend cap**: you see `success` and the estimated cost.
* **When a turn reaches the spend cap**: you see `error_max_budget_usd` with a cost at or above `5`, and then your error handler runs.
* **At the concurrency limit**: you see a `tool_result` block in the message stream carrying `Concurrent subagent limit reached`. Claude receives the same block as the Agent tool's result.
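
Because a refused spawn arrives as a `tool_result` block, you can watch for it while you read the stream. This minimal sketch matches the two refusal messages from the limits table. It assumes a block's content is a string, a list of content parts, or `None`, and the helper names are hypothetical.

```python
from typing import Optional, Union

# Refusal messages that the Agent tool returns at each limit
LIMIT_MESSAGES = {
    "concurrency": "Concurrent subagent limit reached",
    "spend": "Budget limit reached",
}

# Assumption: tool result content is a string, a list of parts, or None
Content = Union[str, list, None]


def tool_result_text(content: Content) -> str:
    """Hypothetical helper: flatten tool result content to plain text."""
    if content is None:
        return ""
    if isinstance(content, str):
        return content
    # Keep only the text parts and skip anything else, such as images
    return "\n".join(
        part.get("text", "") for part in content if part.get("type") == "text"
    )


def limit_hit(content: Content) -> Optional[str]:
    """Hypothetical helper: name the limit that refused a spawn, if any."""
    text = tool_result_text(content)
    for limit, marker in LIMIT_MESSAGES.items():
        if marker in text:
            return limit
    return None
```

You might call `limit_hit` on the content of each tool result block and log the matches. It uses a substring match in case the refusal includes extra detail, so restrict it to Agent tool results if other tools could echo the same words.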

### Run Opus 5 with subagents

Claude Opus 5 delegates to subagents more readily than earlier models, so the [depth, concurrency, and spend limits](#cap-subagent-depth-concurrency-and-spend) matter most on queries that run Opus 5. The [Opus 5 prompting guide](https://platform.claude.com/docs/en/build-with-claude/prompt-engineering/prompting-claude-opus-5#controlling-subagent-spawning) has a delegation instruction you can add to any prompt. Whether Claude Code adds an instruction of its own depends on which [system prompt](/docs/en/agent-sdk/modifying-system-prompts#how-system-prompts-work) you use:

* **`claude_code` preset**: when the model is Opus 5, Claude Code adds a line to its system prompt telling Claude not to call the Agent tool unless it's asked to. The Agent tool stays available.
* **A custom prompt, or no `systemPrompt`**: Claude Code doesn't build its own system prompt, so that line is absent. Add the prompting guide's delegation instruction to your own prompt.

Either instruction only steers Claude, so set the limits as well. Claude Code enforces them no matter how Claude decides to delegate.
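
One way to pair the instruction with the limits is to build both from a single helper. In this sketch, `capped_options` is hypothetical, `DELEGATION_INSTRUCTION` is a placeholder for the text in the prompting guide, and the limit values are samples. It assumes the Python option is named `system_prompt` and selects the preset with a `type` and `preset` pair.

```python
from typing import Optional

# Placeholder: paste the instruction from the Opus 5 prompting guide here
DELEGATION_INSTRUCTION = "<delegation instruction from the prompting guide>"


def capped_options(custom_prompt: Optional[str] = None) -> dict:
    """Hypothetical helper: build option values that steer and cap delegation."""
    if custom_prompt is None:
        # Assumed preset shape; Claude Code adds its own line for Opus 5
        system_prompt = {"type": "preset", "preset": "claude_code"}
    else:
        # A custom prompt lacks that line, so append the instruction
        system_prompt = f"{custom_prompt}\n\n{DELEGATION_INSTRUCTION}"
    return {
        "system_prompt": system_prompt,
        # The limits apply with either prompt; the values are samples
        "env": {
            "CLAUDE_CODE_MAX_SUBAGENT_SPAWN_DEPTH": "1",
            "CLAUDE_CODE_MAX_CONCURRENT_SUBAGENTS": "5",
        },
        "max_budget_usd": 5.0,
    }
```

You could then pass the result as `ClaudeAgentOptions(**capped_options("You audit services."))`, alongside your other options.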

## Scale up with dynamic workflows

Subagents work well for a few delegated tasks per turn. For runs that coordinate dozens to hundreds of agents, use the `Workflow` tool, which moves the orchestration into a script the runtime executes outside the conversation context. See [dynamic workflows](/docs/en/workflows#when-to-use-a-workflow) for how workflows differ from turn-by-turn subagent delegation.

The `Workflow` tool is available in the TypeScript Agent SDK v0.3.149 and later. Include `Workflow` in `allowedTools` to auto-approve workflow runs. The tool input and output schemas are listed in the [TypeScript reference](/docs/en/agent-sdk/typescript#workflow).

## Troubleshooting

### Claude not delegating to subagents

If Claude completes tasks directly instead of delegating to your subagent:

* **Use explicit prompting**: mention the subagent by name in your prompt, for example "Use the code-reviewer agent to check the authentication module"
* **Write a clear description**: state exactly when to use the subagent so Claude can match tasks to it
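
Both fixes can be sketched together. The description and prompt text here are sample wording, and `delegate` is a hypothetical helper that names the subagent in the prompt and catches a name you haven't defined.

```python
# Sample definition fields; the wording is illustrative
agents = {
    "code-reviewer": {
        # States when to use the agent, unlike a vague "Helps with code"
        "description": (
            "Reviews code for security and maintainability issues. "
            "Use when asked to check, review, or audit existing code."
        ),
        "prompt": "You are a code reviewer. Report issues without editing files.",
        "tools": ["Read", "Grep", "Glob"],
    }
}


def delegate(name: str, task: str) -> str:
    """Hypothetical helper: build a prompt that names the subagent."""
    if name not in agents:
        raise KeyError(f"No subagent named {name}")
    return f"Use the {name} agent to {task}"


print(delegate("code-reviewer", "check the authentication module"))
# Use the code-reviewer agent to check the authentication module
```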

### Filesystem-based agents not loading

Claude Code watches `~/.claude/agents/` and `.claude/agents/` and picks up a new or edited agent file within a few seconds, with no restart needed. If a definition never appears, work through these causes:

* **New `agents` directory**: on releases before Claude Code v2.1.329, restart the session if you created the `agents` directory mid-session.
* **Invalid frontmatter or a duplicate `name`**: check that the file's YAML is valid and that no existing agent already uses the `name`.
* **`--disable-slash-commands`**: sessions started with this flag don't watch these directories and always need a restart to load new files.
* **A file under an added directory**: Claude Code loads `.claude/agents/` from directories added with the `add_dirs` (Python) or `additionalDirectories` (TypeScript) option, or with the CLI's `--add-dir` or `/add-dir`. It doesn't watch those directories, so a new or edited file there needs a session restart.
* **A programmatic agent with the same name**: `agents` passed to `query()` override a filesystem agent with the same name.
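
A short script can help rule out the naming causes in this list. This is a rough sketch with hypothetical helper names. It assumes frontmatter sits between two `---` lines with `name:` on its own line, scans only the top level of each directory, and doesn't validate the YAML or reproduce how Claude Code loads files.

```python
from collections import defaultdict
from pathlib import Path
from typing import Optional


def read_name(path: Path) -> Optional[str]:
    """Hypothetical helper: read the name from a file's frontmatter."""
    lines = path.read_text(encoding="utf-8").splitlines()
    stripped = [line.strip() for line in lines]
    # Assumption: frontmatter opens on the first line and closes with ---
    if not stripped or stripped[0] != "---" or "---" not in stripped[1:]:
        return None
    end = stripped.index("---", 1)
    for line in lines[1:end]:
        if line.startswith("name:"):
            return line[len("name:"):].strip().strip("\"'") or None
    return None


def diagnose(directories: list, programmatic_names: set) -> list:
    """Hypothetical helper: list likely reasons a definition isn't loading."""
    problems = []
    files_by_name = defaultdict(list)
    for directory in directories:
        if not directory.is_dir():
            continue
        for path in sorted(directory.glob("*.md")):
            name = read_name(path)
            if name is None:
                problems.append(f"{path.name}: no name found in frontmatter")
            else:
                files_by_name[name].append(path)
    for name, paths in sorted(files_by_name.items()):
        if len(paths) > 1:
            problems.append(f"{name}: defined in {len(paths)} files")
        if name in programmatic_names:
            problems.append(f"{name}: overridden by a programmatic agent")
    return problems


if __name__ == "__main__":
    watched = [Path.home() / ".claude" / "agents", Path(".claude/agents")]
    # Sample value: use the keys of the agents you pass to query()
    for problem in diagnose(watched, {"code-reviewer"}):
        print(problem)
```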

For the file format, see [how to write subagent files](/docs/en/sub-agents#write-subagent-files).

## Related documentation

* [Claude Code subagents](/docs/en/sub-agents): subagent documentation including filesystem-based definitions
* [Dynamic workflows](/docs/en/workflows): orchestrate many subagents from a script for jobs too large for one conversation
* [SDK overview](/docs/en/agent-sdk/overview): getting started with the Claude Agent SDK