# Track todos
Source: https://code.claude.com/docs/en/agent-sdk/todo-tracking

Track todos in Agent SDK sessions and render Claude's progress in your application from structured tool calls

Claude Code provides the [task-tracking tools](/docs/en/tools-reference#task-tool-availability) by default only on the models listed under [Model availability](#model-availability). Newer models track multi-step work without a written todo list, so they can work through multi-step tasks without any of the setup on this page.

In a session that has the task-tracking tools, Claude keeps a written todo list, updating each item's status as it works. You see each change in the message stream as a structured tool call. Opt a session in only when your application reads those tool calls, whether to log task activity or to render its own progress display.

## Model availability

> [!NOTE]
>
> The following tools are available by default only on Claude Opus 4.7, Claude Sonnet 4.6, Claude Haiku 4.5, and earlier models. On every other model, including model IDs Claude Code doesn't recognize, they aren't available unless you opt in:
>
> * `TodoWrite`
> * `TaskCreate`
> * `TaskGet`
> * `TaskUpdate`
> * `TaskList`
>
> Wherever the tools are available, Claude Code provides the four Task tools (`TaskCreate`, `TaskGet`, `TaskUpdate`, and `TaskList`). If you set `CLAUDE_CODE_ENABLE_TASKS=0`, it provides `TodoWrite` instead.
>
> This default set applies in Claude Code v2.1.268 and later, which the TypeScript Agent SDK bundles from v0.3.268.
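
The availability rules above can be sketched as a small decision function. This is a minimal model of the rules as stated, not Claude Code's own logic. The function name `expected_todo_tools` and its two boolean parameters are hypothetical, and the sketch ignores further restrictions such as a `tools` list that omits these tools.

```python
TASK_TOOLS = {"TaskCreate", "TaskGet", "TaskUpdate", "TaskList"}


def expected_todo_tools(model_has_default: bool, opted_in: bool, env: dict[str, str]) -> set[str]:
    """Hypothetical helper: predict which task-tracking tools a session gets."""
    # Newer or unrecognized models get none of the tools unless you opt in.
    if not (model_has_default or opted_in):
        return set()
    # CLAUDE_CODE_ENABLE_TASKS=0 swaps the four Task tools for TodoWrite.
    if env.get("CLAUDE_CODE_ENABLE_TASKS") == "0":
        return {"TodoWrite"}
    return set(TASK_TOOLS)


print(sorted(expected_todo_tools(False, True, {})))
# ['TaskCreate', 'TaskGet', 'TaskList', 'TaskUpdate']
```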

On a model that doesn't have the tools by default, the message stream contains no `tool_use` blocks for them until you opt the session in. The Agent SDK applies these defaults through the Claude Code binary that it bundles. If you point `pathToClaudeCodeExecutable` (TypeScript) or `cli_path` (Python) at your own Claude Code install, you get whichever tools that install provides under its own defaults. To see the exact set in a running session, [check which tools are available](/docs/en/tools-reference#check-which-tools-are-available). To opt a session in, do one of the following:

* Name one of the tools in the [`allowedTools`](/docs/en/agent-sdk/permissions#allow-and-deny-rules) (TypeScript) or `allowed_tools` (Python) option
* List the tools in the `tools` option. Because this option restricts the session's built-in tools to the ones it names, include the task-tracking tools you want alongside every other built-in tool you use
* Set `CLAUDE_CODE_ENABLE_TODO_TOOLS=1` in the `env` option, as the examples on this page do. In TypeScript, `env` replaces the subprocess environment, so spread `...process.env` to keep inherited variables. In Python, `env` is merged on top of the inherited environment
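
The following sketch writes the three opt-in routes as plain dicts of keyword arguments, then models the difference in `env` handling between the two SDKs. The variable names, the `child_env` helper, the sample `PATH` value, and the choice of `Read`, `Write`, and `Edit` as the other built-in tools are illustrative assumptions.

```python
# Any one of these is enough; pass it as ClaudeAgentOptions(**kwargs).
by_allowed_tools = {"allowed_tools": ["TaskCreate"]}
by_tools = {
    # Assumption: the session also needs Read, Write, and Edit.
    "tools": ["Read", "Write", "Edit", "TaskCreate", "TaskGet", "TaskUpdate", "TaskList"],
}
by_env = {"env": {"CLAUDE_CODE_ENABLE_TODO_TOOLS": "1"}}


def child_env(inherited: dict[str, str], env_option: dict[str, str], sdk: str) -> dict[str, str]:
    """Hypothetical model of the environment the subprocess receives."""
    if sdk == "python":
        # Python merges the option on top of the inherited environment.
        return {**inherited, **env_option}
    # TypeScript replaces the environment with exactly what you pass.
    return dict(env_option)


inherited = {"PATH": "/usr/bin"}
print("PATH" in child_env(inherited, by_env["env"], "python"))      # True
print("PATH" in child_env(inherited, by_env["env"], "typescript"))  # False
```

The second result shows why the TypeScript examples spread `...process.env`: without it, inherited variables such as `PATH` are dropped.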

## Todo lifecycle

Claude moves each todo through a predictable lifecycle:

1. **Created**: Claude adds the todo as `pending` when it identifies a task
2. **Activated**: Claude sets the todo to `in_progress` when it starts the work
3. **Completed**: Claude sets the todo to `completed` when the task finishes successfully
4. **Removed**: Claude deletes a todo it no longer needs by setting `status: "deleted"` in a `TaskUpdate` call
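
The lifecycle above can be sketched as a replay of status changes over a local map. The `replay` function and the `(task_id, status)` event tuples are hypothetical simplifications of the real tool calls. The point is that `deleted` removes an entry, while the other three values are stored as the todo's status.

```python
def replay(events: list[tuple[str, str]]) -> dict[str, str]:
    """Hypothetical helper: fold (task_id, status) events into current state."""
    todos: dict[str, str] = {}
    for task_id, status in events:
        if status == "deleted":
            # Removal drops the todo instead of recording a status.
            todos.pop(task_id, None)
        else:
            # pending, in_progress, and completed overwrite the previous status.
            todos[task_id] = status
    return todos


print(replay([
    ("1", "pending"),
    ("2", "pending"),
    ("1", "in_progress"),
    ("1", "completed"),
    ("2", "deleted"),
]))
# {'1': 'completed'}
```

The sketch doesn't reject out-of-order transitions, because a display only needs to mirror the latest status Claude reported.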

## When Claude creates todos

In a [session that has the task-tracking tools](#model-availability), Claude creates todos for most multi-step work, such as:

* **Complex multi-step tasks** that require three or more distinct actions
* **User-provided task lists** that name multiple items
* **Longer operations** that benefit from progress tracking
* **Explicit requests** in which the user asks Claude to organize the work as todos

Claude may skip todos for very short or single-step requests.
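
A stream with no todo activity can therefore mean two different things: the session lacks the tools, or Claude chose not to use them. The following minimal sketch tells the cases apart, assuming your application already knows the session's tool set and has collected the names of the tools Claude called. The `todo_state` function and its return labels are hypothetical.

```python
TODO_TOOLS = {"TodoWrite", "TaskCreate", "TaskGet", "TaskUpdate", "TaskList"}


def todo_state(session_tools: set[str], called_tools: list[str]) -> str:
    """Hypothetical helper: explain why a progress display is or isn't empty."""
    if any(name in TODO_TOOLS for name in called_tools):
        return "tracking"
    if session_tools & TODO_TOOLS:
        # The tools exist, but Claude hasn't used them for this request.
        return "skipped"
    # The session needs to be opted in before any todo activity can appear.
    return "unavailable"


print(todo_state({"Read", "TaskCreate"}, ["Read"]))  # skipped
```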

## Examples

Before running these examples, install the Claude Agent SDK by following the [quickstart](/docs/en/agent-sdk/quickstart). Every example on this page shares the same permission setup and exit behavior:

* **Permission mode**: the example prompts ask Claude to do real work on a project, so each example sets `permissionMode: "acceptEdits"` (TypeScript) or `permission_mode="acceptEdits"` (Python) to auto-approve the file edits that work produces. See [Permission modes](/docs/en/agent-sdk/permissions#permission-modes) for the alternatives.
* **Turn limit**: each example caps the session with `maxTurns` (TypeScript) or `max_turns` (Python) and runs until the agent yields its final result message. If the session reaches the turn limit before the agent finishes, that result message has the `error_max_turns` subtype. Check `subtype` to detect that ending.
* **Error handling**: these examples use single-shot `query()` calls. After yielding an `error_max_turns` result, `query()` raises an error that includes `Reached maximum number of turns`. Each example wraps its loop in a try block to exit cleanly when that happens. See [Handle the result](/docs/en/agent-sdk/agent-loop#handle-the-result) for the result subtypes.
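
The turn-limit and error-handling points combine into one pattern: record the result's `subtype` as it arrives, then use it to decide how to treat the error that follows. The following sketch runs without the SDK. `FakeResult`, `fake_query`, and `run` are hypothetical stand-ins that mimic the described order of events.

```python
import asyncio
from dataclasses import dataclass
from typing import Optional


@dataclass
class FakeResult:
    """Hypothetical stand-in for the SDK's final result message."""
    subtype: str


async def fake_query(subtype: str):
    """Hypothetical stand-in for query(): yield the result, then raise on the limit."""
    yield FakeResult(subtype)
    if subtype == "error_max_turns":
        raise Exception("Reached maximum number of turns")


async def run(stream) -> Optional[str]:
    subtype = None
    try:
        async for message in stream:
            if isinstance(message, FakeResult):
                subtype = message.subtype
    except Exception:
        # The turn limit was already reported by the result message.
        # Any other failure is unexpected, so let it propagate.
        if subtype != "error_max_turns":
            raise
    return subtype


print(asyncio.run(run(fake_query("error_max_turns"))))  # error_max_turns
```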

> [!NOTE]
>
> The task system messages, such as [`SDKTaskNotificationMessage`](/docs/en/agent-sdk/typescript#sdktasknotificationmessage) (TypeScript) or [`TaskNotificationMessage`](/docs/en/agent-sdk/python#tasknotificationmessage) (Python), report background tasks such as backgrounded commands and subagents, not todos. Todo activity appears in the message stream as `tool_use` blocks in the assistant messages.
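
Because both features use the word "task", it helps to route them separately. The following sketch uses hypothetical dataclasses (`ToolUse`, `Assistant`, and `TaskNotification`) in place of the SDK's message types, and the `route` function and its labels are assumptions for illustration.

```python
from dataclasses import dataclass

TODO_TOOLS = {"TodoWrite", "TaskCreate", "TaskGet", "TaskUpdate", "TaskList"}


# Hypothetical stand-ins for the SDK's block and message classes.
@dataclass
class ToolUse:
    name: str


@dataclass
class Assistant:
    content: list


@dataclass
class TaskNotification:
    pass


def route(message) -> str:
    """Send background-task notices and todo activity to different handlers."""
    if isinstance(message, TaskNotification):
        return "background"
    if isinstance(message, Assistant) and any(
        isinstance(block, ToolUse) and block.name in TODO_TOOLS for block in message.content
    ):
        return "todo"
    return "other"


print(route(TaskNotification()))                  # background
print(route(Assistant([ToolUse("TaskUpdate")])))  # todo
```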

### Monitor todo changes

The following example watches the assistant stream for `TaskCreate` and `TaskUpdate` `tool_use` blocks. For each new task, it prints a `+` line with the subject. For each status change, it prints the task ID and the new status. Use this pattern when you want a log of task activity rather than a rendered display. The `+` lines don't include the assigned IDs, so this log can't match an update to the task it changes. To keep that correlation, capture the IDs as [Display progress in real time](#display-progress-in-real-time) does.

The streamed `tool_use` input is the raw input the model emitted. Before execution, Claude Code repairs some close-but-incorrect key names, mapping `id` or `task_id` to `taskId` and `active_form` to `activeForm`, but the stream doesn't reflect that repair. Read `TaskUpdate` input fields defensively, as both examples on this page do, rather than assuming the canonical name is always present.

```typescript TypeScript theme={null}
import { query } from "@anthropic-ai/claude-agent-sdk";

try {
  for await (const message of query({
    prompt: "Create a static website with a home page, an about page, and a shared stylesheet, and track progress with todos",
    // Keeps the Task tools on models where Claude Code otherwise doesn't provide them.
    options: { maxTurns: 15, permissionMode: "acceptEdits", env: { ...process.env, CLAUDE_CODE_ENABLE_TODO_TOOLS: "1" } },
  })) {
    if (message.type !== "assistant") continue;
    for (const block of message.message.content) {
      if (block.type !== "tool_use") continue;
      if (block.name === "TaskCreate") {
        const input = block.input as { subject: string };
        console.log(`+ ${input.subject}`);
      } else if (block.name === "TaskUpdate") {
        const input = block.input as {
          taskId?: string;
          id?: string;
          task_id?: string;
          status?: string;
        };
        const taskId = input.taskId ?? input.id ?? input.task_id;
        if (taskId && input.status) console.log(`  ${taskId} -> ${input.status}`);
      }
    }
  }
} catch (error) {
  // A single-shot query() throws after yielding an error result.
  console.log(`Session ended with an error: ${error}`);
}
```

```python Python theme={null}
import asyncio

from claude_agent_sdk import query, ClaudeAgentOptions, AssistantMessage, ToolUseBlock


async def main():
    try:
        async for message in query(
            prompt="Create a static website with a home page, an about page, and a shared stylesheet, and track progress with todos",
            # Keeps the Task tools on models where Claude Code otherwise doesn't provide them.
            options=ClaudeAgentOptions(max_turns=15, permission_mode="acceptEdits", env={"CLAUDE_CODE_ENABLE_TODO_TOOLS": "1"}),
        ):
            if not isinstance(message, AssistantMessage):
                continue
            for block in message.content:
                if not isinstance(block, ToolUseBlock):
                    continue
                if block.name == "TaskCreate":
                    print(f"+ {block.input.get('subject', '')}")
                elif block.name == "TaskUpdate" and block.input.get("status"):
                    task_id = (
                        block.input.get("taskId")
                        or block.input.get("id")
                        or block.input.get("task_id")
                    )
                    if task_id:
                        print(f"  {task_id} -> {block.input['status']}")
    except Exception as error:
        # A single-shot query() raises after yielding an error result.
        print(f"Session ended with an error: {error}")


asyncio.run(main())
```
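
If several handlers read Task tool input, you can move the defensive key lookups into one place. The following sketch normalizes only the aliases named in this section. `ALIASES` and `normalize_task_input` are hypothetical names, and the function approximates the repair on your side rather than reproducing Claude Code's implementation.

```python
# Canonical key -> alternate spellings the model might emit, in priority order.
ALIASES = {
    "taskId": ("id", "task_id"),
    "activeForm": ("active_form",),
}


def normalize_task_input(raw: dict) -> dict:
    """Hypothetical helper: return a copy of raw that uses canonical key names."""
    result = dict(raw)  # Copy so the streamed block stays unchanged.
    for canonical, aliases in ALIASES.items():
        for alias in aliases:
            value = result.pop(alias, None)
            # Keep an existing canonical value; otherwise the first alias wins.
            if value and not result.get(canonical):
                result[canonical] = value
    return result


print(normalize_task_input({"task_id": "3", "status": "completed"}))
# {'status': 'completed', 'taskId': '3'}
```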

### Display progress in real time

The following example watches the assistant stream for `TaskCreate` and `TaskUpdate` `tool_use` blocks. A `TaskTracker` class keeps a map of tasks keyed by task ID and re-renders a progress summary on every change. The summary counts completed and in-progress tasks and shows each in-progress task's `activeForm` label, when it has one, in place of its `subject`. Use this pattern when your application maintains a progress display instead of logging each event.

The assigned task ID isn't in the `TaskCreate` input; it arrives with the tool's result. Claude Code delivers each tool's structured output in the `tool_use_result` field of the user message that carries its `tool_result` block. For `TaskCreate`, the TypeScript reference documents that object as `TaskCreateOutput` under [Tool Output Types](/docs/en/agent-sdk/typescript#tool-output-types). In Python, the field is a plain dict of the same shape. The tracker pairs each `tool_result` block with its `tool_use` call by `tool_use_id` and reads `task.id` from that message's `tool_use_result`. Claude itself can read the list back with `TaskList` and one task's full details with `TaskGet`.

```typescript TypeScript theme={null}
import { query } from "@anthropic-ai/claude-agent-sdk";

type Task = { subject: string; activeForm?: string; status: string };

class TaskTracker {
  private tasks = new Map<string, Task>();
  private pendingCreates = new Map<string, { subject: string; activeForm?: string }>();

  displayProgress() {
    if (this.tasks.size === 0) {
      console.log("\nProgress: no open tasks\n");
      return;
    }

    const items = [...this.tasks.values()];
    const completed = items.filter((t) => t.status === "completed").length;
    const inProgress = items.filter((t) => t.status === "in_progress").length;

    console.log(`\nProgress: ${completed}/${this.tasks.size} completed`);
    console.log(`Currently working on: ${inProgress} task(s)\n`);

    for (const [id, task] of this.tasks) {
      const icon =
        task.status === "completed" ? "✅" : task.status === "in_progress" ? "🔧" : "❌";
      const text = task.status === "in_progress" && task.activeForm ? task.activeForm : task.subject;
      console.log(`${id}. ${icon} ${text}`);
    }
  }

  handleToolUse(block: { id: string; name: string; input: unknown }) {
    if (block.name === "TaskCreate") {
      const input = block.input as { subject: string; activeForm?: string; active_form?: string };
      this.pendingCreates.set(block.id, {
        subject: input.subject,
        activeForm: input.activeForm ?? input.active_form,
      });
    } else if (block.name === "TaskUpdate") {
      const input = block.input as {
        taskId?: string;
        id?: string;
        task_id?: string;
        status?: string;
        activeForm?: string;
        active_form?: string;
      };
      const taskId = input.taskId ?? input.id ?? input.task_id;
      if (!taskId) return;
      if (input.status === "deleted") {
        this.tasks.delete(taskId);
        this.displayProgress();
        return;
      }
      const task = this.tasks.get(taskId);
      if (!task) return;
      if (input.status) task.status = input.status;
      const active = input.activeForm ?? input.active_form;
      if (active) task.activeForm = active;
      this.displayProgress();
    }
  }

  handleToolResult(block: { tool_use_id: string; is_error?: boolean }, result: unknown) {
    const create = this.pendingCreates.get(block.tool_use_id);
    if (!create) return;
    this.pendingCreates.delete(block.tool_use_id);
    if (block.is_error) return;
    // The result's user message carries the tool's structured output as
    // tool_use_result; for TaskCreate that's TaskCreateOutput,
    // { task: { id, subject, description? } }.
    const out = result as { task?: { id: string } };
    if (!out?.task?.id) return;
    this.tasks.set(out.task.id, { ...create, status: "pending" });
    this.displayProgress();
  }

  async trackQuery(prompt: string) {
    try {
      for await (const message of query({
        prompt,
        options: { maxTurns: 20, permissionMode: "acceptEdits", env: { ...process.env, CLAUDE_CODE_ENABLE_TODO_TOOLS: "1" } },
      })) {
        if (message.type === "assistant") {
          for (const block of message.message.content) {
            if (block.type === "tool_use") this.handleToolUse(block);
          }
        }
        if (message.type === "user" && Array.isArray(message.message.content)) {
          for (const block of message.message.content) {
            if (block.type === "tool_result") this.handleToolResult(block, message.tool_use_result);
          }
        }
      }
    } catch (error) {
      // A single-shot query() throws after yielding an error result,
      // such as when the maxTurns limit is hit.
      console.log(`Session ended with an error: ${error}`);
    }
  }
}

// Usage
const tracker = new TaskTracker();
await tracker.trackQuery("Build a complete authentication system with todos");
```

```python Python theme={null}
import asyncio

from claude_agent_sdk import (
    query,
    ClaudeAgentOptions,
    AssistantMessage,
    UserMessage,
    ToolUseBlock,
    ToolResultBlock,
)


class TaskTracker:
    def __init__(self):
        self.tasks: dict[str, dict] = {}
        self.pending_creates: dict[str, dict] = {}

    def display_progress(self):
        if not self.tasks:
            print("\nProgress: no open tasks\n")
            return

        completed = len([t for t in self.tasks.values() if t["status"] == "completed"])
        in_progress = len([t for t in self.tasks.values() if t["status"] == "in_progress"])

        print(f"\nProgress: {completed}/{len(self.tasks)} completed")
        print(f"Currently working on: {in_progress} task(s)\n")

        for task_id, task in self.tasks.items():
            icon = (
                "✅"
                if task["status"] == "completed"
                else "🔧"
                if task["status"] == "in_progress"
                else "❌"
            )
            text = (
                task["activeForm"]
                if task["status"] == "in_progress" and task.get("activeForm")
                else task["subject"]
            )
            print(f"{task_id}. {icon} {text}")

    def handle_tool_use(self, block: ToolUseBlock):
        if block.name == "TaskCreate":
            self.pending_creates[block.id] = {
                "subject": block.input.get("subject", ""),
                "activeForm": block.input.get("activeForm") or block.input.get("active_form"),
            }
        elif block.name == "TaskUpdate":
            task_id = (
                block.input.get("taskId")
                or block.input.get("id")
                or block.input.get("task_id")
            )
            if not task_id:
                return
            if block.input.get("status") == "deleted":
                self.tasks.pop(task_id, None)
                self.display_progress()
                return
            task = self.tasks.get(task_id)
            if not task:
                return
            if block.input.get("status"):
                task["status"] = block.input["status"]
            active = block.input.get("activeForm") or block.input.get("active_form")
            if active:
                task["activeForm"] = active
            self.display_progress()

    def handle_tool_result(self, block: ToolResultBlock, tool_use_result):
        create = self.pending_creates.pop(block.tool_use_id, None)
        if create is None or block.is_error:
            return
        # The result's user message carries the tool's structured output as
        # tool_use_result; for TaskCreate that's
        # {"task": {"id": ..., "subject": ..., "description": ...}}.
        task = (tool_use_result or {}).get("task") or {}
        if not task.get("id"):
            return
        self.tasks[task["id"]] = {**create, "status": "pending"}
        self.display_progress()

    async def track_query(self, prompt: str):
        try:
            async for message in query(
                prompt=prompt,
                options=ClaudeAgentOptions(
                    max_turns=20,
                    permission_mode="acceptEdits",
                    env={"CLAUDE_CODE_ENABLE_TODO_TOOLS": "1"},
                ),
            ):
                if isinstance(message, AssistantMessage):
                    for block in message.content:
                        if isinstance(block, ToolUseBlock):
                            self.handle_tool_use(block)
                if isinstance(message, UserMessage) and isinstance(message.content, list):
                    for block in message.content:
                        if isinstance(block, ToolResultBlock):
                            self.handle_tool_result(block, message.tool_use_result)
        except Exception as error:
            # A single-shot query() raises after yielding an error result,
            # such as when the max_turns limit is hit.
            print(f"Session ended with an error: {error}")


# Usage
async def main():
    tracker = TaskTracker()
    await tracker.track_query("Build a complete authentication system with todos")


asyncio.run(main())
```
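
The pairing step is the part of the tracker that's easiest to get wrong, so the following sketch isolates it and runs without the SDK. The flat event dicts, the `kind` key, the sample IDs, and `pair_creates` are hypothetical simplifications: each `tool_result` event here carries its message's `tool_use_result` directly.

```python
def pair_creates(events: list[dict]) -> dict[str, str]:
    """Hypothetical helper: map assigned task IDs to their subjects."""
    pending: dict[str, str] = {}  # tool_use id -> subject
    tasks: dict[str, str] = {}    # task id -> subject
    for event in events:
        if event["kind"] == "tool_use" and event["name"] == "TaskCreate":
            # The task ID isn't known yet, so park the subject by call ID.
            pending[event["id"]] = event["input"]["subject"]
        elif event["kind"] == "tool_result":
            subject = pending.pop(event["tool_use_id"], None)
            if subject is None or event.get("is_error"):
                continue  # Not a TaskCreate result, or the create failed.
            task = (event.get("tool_use_result") or {}).get("task") or {}
            if task.get("id"):
                tasks[task["id"]] = subject
    return tasks


sample = [
    {"kind": "tool_use", "name": "TaskCreate", "id": "a", "input": {"subject": "Home page"}},
    {"kind": "tool_use", "name": "TaskCreate", "id": "b", "input": {"subject": "About page"}},
    {"kind": "tool_result", "tool_use_id": "b", "tool_use_result": {"task": {"id": "2"}}},
    {"kind": "tool_result", "tool_use_id": "a", "tool_use_result": {"task": {"id": "1"}}},
]
print(pair_creates(sample))
# {'2': 'About page', '1': 'Home page'}
```

Matching on `tool_use_id` rather than on arrival order keeps each subject attached to the right task ID even if results arrive in a different order than the calls.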

## Related documentation

* [Agent SDK reference - TypeScript](/docs/en/agent-sdk/typescript): the options, types, and tool schemas for the TypeScript SDK, including the Task tool input and output types
* [Agent SDK reference - Python](/docs/en/agent-sdk/python): the options, types, and tool documentation for the Python SDK
* [Send messages to a running agent](/docs/en/agent-sdk/streaming-vs-single-mode): use streaming input in place of the single-shot calls these examples use
* [Give Claude custom tools](/docs/en/agent-sdk/custom-tools): define your own tools with the SDK's in-process MCP server