# Scale to many tools with tool search
Source: https://code.claude.com/docs/en/agent-sdk/tool-search

Scale your agent to thousands of tools by discovering and loading only what's needed, on demand.

Tool search lets your agent work with hundreds or thousands of tools. Instead of loading every tool definition into the context window upfront, the agent searches your tool catalog and loads only the tools it needs.

This approach addresses two problems that grow with the size of your tool library:

* **Context efficiency:** Tool definitions can consume a large share of the context window (50 tools can use 10-20K tokens), leaving less room for the task itself.
* **Tool selection accuracy:** The agent picks the right tool less reliably when more than 30-50 tools are loaded at once.
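To see how quickly upfront loading adds up, you can extrapolate from the 10-20K figure for 50 tools. This is a rough sketch that assumes definition size scales linearly with tool count and that the context window holds 200,000 tokens. `upfront_share` is a hypothetical helper, and real definitions vary in size.

```python
# Per-tool cost implied by "50 tools can use 10-20K tokens"
TOKENS_PER_TOOL_LOW = 10_000 // 50  # 200
TOKENS_PER_TOOL_HIGH = 20_000 // 50  # 400
CONTEXT_WINDOW = 200_000  # Assumption: substitute your model's context size


def upfront_share(tool_count: int, context_window: int = CONTEXT_WINDOW):
    """Hypothetical helper: (low, high) fraction of context used by definitions."""
    low = tool_count * TOKENS_PER_TOOL_LOW / context_window
    high = tool_count * TOKENS_PER_TOOL_HIGH / context_window
    return low, high


for count in (10, 50, 500):
    low, high = upfront_share(count)
    print(f"{count} tools: {low:.0%} to {high:.0%} of the context window")
# 10 tools: 1% to 2% of the context window
# 50 tools: 5% to 10% of the context window
# 500 tools: 50% to 100% of the context window
```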

## How tool search works

Tool search is on by default, with the exceptions listed in [Configure tool search](#configure-tool-search).

When tool search is active, tool definitions are withheld from the context window. The agent receives a summary of the available tools and searches for relevant ones when the task requires a capability that isn't loaded yet. By default, each search loads up to five of the most relevant tools into context. Those tools stay available on later turns until the SDK compacts the messages in which the agent discovered them. After that compaction, the agent searches for them again the next time it needs them.
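The search, load, and compact cycle can be modeled as a small state machine. This toy sketch is not the SDK's implementation: `ToySession` and the tool names are hypothetical, it swaps in substring matching for the real search, and it assumes a compaction drops every discovered tool.

```python
from dataclasses import dataclass, field

MAX_RESULTS = 5  # Default number of tools loaded per search


@dataclass
class ToySession:
    """Hypothetical model of deferred tool loading, not an SDK class."""

    catalog: dict  # Tool name -> description, kept out of context
    loaded: set = field(default_factory=set)  # Definitions currently in context
    searches: int = 0

    def need(self, tool: str, keyword: str) -> bool:
        """Search only when the tool isn't loaded, then report availability."""
        if tool not in self.loaded:
            self.searches += 1
            # Assumption: substring matching stands in for the real search
            hits = [
                name
                for name, description in self.catalog.items()
                if keyword in name or keyword in description.lower()
            ]
            self.loaded.update(hits[:MAX_RESULTS])
        return tool in self.loaded

    def compact(self) -> None:
        # Assumption: every discovery message is compacted at once
        self.loaded.clear()


session = ToySession(
    catalog={
        "search_slack_messages": "Search Slack messages by keyword",
        "create_jira_issue": "Create a Jira issue",
    }
)
session.need("search_slack_messages", "slack")  # First use triggers a search
session.need("search_slack_messages", "slack")  # Already loaded, no search
session.compact()
session.need("search_slack_messages", "slack")  # Searched for again
print(session.searches)  # 2
```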

Each search costs one extra round-trip, but for large tool sets a smaller context on every turn offsets that cost. If you have fewer than about 10 tools and their definitions fit comfortably in the context window, loading everything upfront is typically faster.
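A back-of-the-envelope comparison shows why catalog size decides the trade-off. The per-definition and per-summary token counts are assumptions chosen for illustration, `tokens_saved_per_turn` is a hypothetical helper, and the sketch ignores prompt caching and latency.

```python
DEFINITION_TOKENS = 300  # Assumption: average size of a full tool definition
SUMMARY_TOKENS = 10  # Assumption: per-tool cost in the summary the agent receives
LOADED_PER_SEARCH = 5  # Default number of tools loaded per search


def tokens_saved_per_turn(tool_count: int) -> int:
    """Hypothetical helper: upfront cost minus deferred cost after one search."""
    upfront = tool_count * DEFINITION_TOKENS
    loaded = min(LOADED_PER_SEARCH, tool_count)
    deferred = tool_count * SUMMARY_TOKENS + loaded * DEFINITION_TOKENS
    return upfront - deferred


print(tokens_saved_per_turn(8))  # 820
print(tokens_saved_per_turn(500))  # 143500
```

Under these assumptions, a small catalog saves too few tokens to justify an extra round-trip, while a large one saves far more on every turn.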

For details on the underlying API mechanism, see [Tool search in the API](https://platform.claude.com/docs/en/agents-and-tools/tool-use/tool-search-tool).

> [!NOTE]
>
> Tool search isn't supported on Microsoft Foundry [deployments hosted on Azure](https://platform.claude.com/docs/en/build-with-claude/claude-in-microsoft-foundry#hosting-options), which reject it server-side. The SDK detects the rejection and loads tool definitions upfront for that deployment instead. [`ENABLE_TOOL_SEARCH`](#configure-tool-search) can't override this, since the rejection comes from the deployment itself.

## Configure tool search

Tool search is on by default. For models on the SDK's unsupported-model list, the SDK loads tool definitions upfront instead, and no `ENABLE_TOOL_SEARCH` value overrides that. On Google Cloud's Agent Platform, the SDK decides by model generation:

* **Claude Opus 4.5, Sonnet 4.5, Haiku 4.5, and later**: tool search is on by default.
* **Earlier Agent Platform models**: the SDK loads tool definitions upfront, because their serving stacks reject the required beta header. `ENABLE_TOOL_SEARCH` can't override this.

Before Claude Code v2.1.221, the SDK disabled tool search for all models on Google Cloud's Agent Platform unless you set `ENABLE_TOOL_SEARCH`.

> [!NOTE]
>
> Tool search is on by default behind an `ANTHROPIC_BASE_URL` gateway, with nothing to set. If the gateway rejects it, see [Tool search through an LLM gateway](/docs/en/mcp#tool-search-through-a-gateway). Before Claude Code v2.1.304, the SDK disabled tool search behind such a gateway unless `ENABLE_TOOL_SEARCH` was `true`, `auto`, or `auto:N`.

The `ENABLE_TOOL_SEARCH` environment variable controls whether and when tool definitions are deferred. It takes these values:

| Value | Behavior |
| :- | :- |
| (unset) | Tool search is on, with tool definitions deferred and discovered on demand. Falls back to loading upfront on models earlier than Opus 4 and Sonnet 4, on the [earlier Agent Platform models](#configure-tool-search), and on Microsoft Foundry deployments hosted on Azure. |
| `true` | Tool search is on, with the same fallbacks as (unset). |
| `auto` | Tool search is off, and tool definitions load upfront, until the definitions it can defer reach 10% of the model's context window. Tool search then activates, and can [stay on in the same conversation](/docs/en/mcp#tools-that-stay-deferred-below-the-threshold) even if those definitions later drop below 10%. |
| `auto:N` | Same as `auto` with a custom percentage. `auto:5` activates when those definitions reach 5% of the context window. Lower values activate sooner. |
| `false` | Tool search is off. All tool definitions are loaded into context on every turn. |
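The table can be read as a small decision function. This sketch assumes a supported model and deployment, so the upfront fallbacks don't apply. `tool_search_active` is a hypothetical helper, not an SDK function. It covers only the values in the table and checks only the threshold. With `auto`, tool search can stay on in the same conversation after it activates, even if the definitions later drop below 10%.

```python
from typing import Optional

DEFAULT_AUTO_PERCENT = 10  # Threshold used by plain "auto"


def tool_search_active(
    value: Optional[str],
    deferrable_tokens: int,
    context_window: int,
) -> bool:
    """Hypothetical reading of the ENABLE_TOOL_SEARCH table."""
    if value is None or value == "true":
        return True
    if value == "false":
        return False
    if value == "auto":
        percent = DEFAULT_AUTO_PERCENT
    else:  # "auto:N"
        percent = int(value.split(":", 1)[1])
    return deferrable_tokens * 100 >= percent * context_window


# Sample data: 12,000 deferrable tokens in a 200,000-token window (6%)
print(tool_search_active("auto", 12_000, 200_000))  # False
print(tool_search_active("auto:5", 12_000, 200_000))  # True
```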

Setting [`CLAUDE_CODE_DISABLE_EXPERIMENTAL_BETAS`](/docs/en/env-vars) keeps tool search off, and setting `ENABLE_TOOL_SEARCH` yourself can't override it. On Claude Code v2.1.227 or later, your organization can use [managed settings](/docs/en/managed-settings) to keep tool search on while this variable is set, depending on how you sign in and connect. [Disable pre-release capabilities](/docs/en/llm-gateway-protocol#disable-pre-release-capabilities) covers where the override applies and what the variable strips.
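When tool search stays off unexpectedly, it can help to list the conditions that `ENABLE_TOOL_SEARCH` can't override. In this sketch, `Deployment`, its fields, and `blocking_reason` are hypothetical names. The order of the checks is an assumption, and `managed_override` simplifies a setting whose effect depends on how you sign in and connect.

```python
from dataclasses import dataclass
from typing import Optional


@dataclass
class Deployment:
    """Hypothetical description of where the agent runs."""

    model_supported: bool = True  # Supported on the platform you're using
    foundry_on_azure: bool = False  # Microsoft Foundry deployment hosted on Azure
    betas_disabled: bool = False  # CLAUDE_CODE_DISABLE_EXPERIMENTAL_BETAS is set
    managed_override: bool = False  # Assumption: managed settings apply here


def blocking_reason(deployment: Deployment) -> Optional[str]:
    """Return why definitions load upfront, or None if nothing blocks tool search."""
    if not deployment.model_supported:
        return "unsupported model"
    if deployment.foundry_on_azure:
        return "deployment rejects tool search"
    if deployment.betas_disabled and not deployment.managed_override:
        return "experimental betas disabled"
    return None  # ENABLE_TOOL_SEARCH decides from here


print(blocking_reason(Deployment(betas_disabled=True)))  # experimental betas disabled
print(blocking_reason(Deployment(betas_disabled=True, managed_override=True)))  # None
```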

Tool search applies to all registered tools, whether they come from remote MCP servers or [custom SDK MCP servers](/docs/en/agent-sdk/custom-tools). When you use `auto`, the SDK counts every definition that tool search can defer toward one combined threshold:

* Each MCP tool that isn't marked [`alwaysLoad`](/docs/en/mcp#exempt-a-server-from-deferral), from any server.
* The built-in tools that load on demand.

The SDK loads core built-in tools such as Bash, Read, and Edit upfront and doesn't count them toward the threshold. A [mod](/docs/en/plugins/mods/reference#tools) in one of your plugins can also defer a tool or load it upfront, which changes that count.
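Because the threshold is combined, two servers that each fall short on their own can still activate tool search together. This sketch illustrates the count. `ToolDef`, the server names, the token sizes, and the 200,000-token window are all assumptions for illustration.

```python
from dataclasses import dataclass


@dataclass
class ToolDef:
    """Hypothetical record for one tool definition."""

    source: str  # Server name, or "builtin"
    tokens: int
    loads_upfront: bool = False  # alwaysLoad MCP tool or core built-in tool


def deferrable_tokens(tools) -> int:
    """Sum only the definitions tool search can defer, across all sources."""
    return sum(tool.tokens for tool in tools if not tool.loads_upfront)


# Assumption: hypothetical servers with 300-token definitions
tools = (
    [ToolDef("crm", 300) for _ in range(20)]  # 6,000 tokens
    + [ToolDef("billing", 300) for _ in range(15)]  # 4,500 tokens
    + [ToolDef("pinned", 300, loads_upfront=True) for _ in range(10)]  # Not counted
    + [ToolDef("builtin", 500, loads_upfront=True)]  # Core tool, not counted
)

threshold = 200_000 * 5 // 100  # auto:5 on an assumed 200,000-token window
total = deferrable_tokens(tools)
print(total, threshold, total >= threshold)  # 10500 10000 True
```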

Set the value in the `env` option on `query()`. In TypeScript, `env` replaces the subprocess environment, so spread `...process.env` to keep inherited variables. In Python, `env` is merged on top of the inherited environment. This example connects to a remote MCP server that exposes many tools, pre-approves all of them with a wildcard, and uses `auto:5` so tool search activates when the definitions it can defer reach 5% of the context window:

```typescript TypeScript theme={null}
import { query } from "@anthropic-ai/claude-agent-sdk";

try {
  for await (const message of query({
    prompt: "Find and run the appropriate database query",
    options: {
      mcpServers: {
        "enterprise-tools": {
          // Connect to a remote MCP server
          type: "http",
          url: "https://tools.example.com/mcp"
        }
      },
      allowedTools: ["mcp__enterprise-tools__*"], // Wildcard pre-approves all tools from this server
      env: {
        ...process.env, // env replaces the subprocess environment, so keep inherited variables
        ENABLE_TOOL_SEARCH: "auto:5" // Activate tool search when deferrable definitions reach 5% of context
      }
    }
  })) {
    if (message.type === "result" && message.subtype === "success") {
      console.log(message.result);
    }
  }
} catch (error) {
  // A single-shot query() throws after yielding an error result
  console.log(`Session ended with an error: ${error}`);
}
```

```python Python theme={null}
import asyncio
from claude_agent_sdk import query, ClaudeAgentOptions, ResultMessage


async def main():
    options = ClaudeAgentOptions(
        mcp_servers={
            "enterprise-tools": {
                "type": "http",
                "url": "https://tools.example.com/mcp",
            }
        },
        allowed_tools=[
            "mcp__enterprise-tools__*"
        ],  # Wildcard pre-approves all tools from this server
        env={
            "ENABLE_TOOL_SEARCH": "auto:5"  # Activate tool search when deferrable definitions reach 5% of context
        },
    )

    try:
        async for message in query(
            prompt="Find and run the appropriate database query",
            options=options,
        ):
            if isinstance(message, ResultMessage) and message.subtype == "success":
                print(message.result)
    except Exception as error:
        # A single-shot query() raises after yielding an error result
        print(f"Session ended with an error: {error}")


asyncio.run(main())
```

To run this example, replace `https://tools.example.com/mcp` with the URL of your own MCP server. On success, the result text prints to the console.

Because this is a single-shot `query()` call, the SDK throws (TypeScript) or raises (Python) after yielding an error result, so the example wraps the loop in a `try` block. To see why a run failed, check the result message's `subtype`, such as `error_during_execution`, inside the loop. For more on result messages, see [Handle the result](/docs/en/agent-sdk/agent-loop#handle-the-result).
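One way to keep the failure reason is to record `subtype` inside the loop so it's still available in the `except` block. This sketch runs without the SDK: `fake_query` and `FakeResultMessage` are hypothetical stand-ins for `query()` and `ResultMessage`, and the exception type and message text are assumptions.

```python
import asyncio
from dataclasses import dataclass
from typing import Optional


@dataclass
class FakeResultMessage:
    """Hypothetical stand-in for the SDK's ResultMessage."""

    subtype: str
    result: Optional[str] = None


async def fake_query(fail: bool):
    """Hypothetical stand-in: yields an error result, then raises."""
    if fail:
        yield FakeResultMessage("error_during_execution")
        raise RuntimeError("simulated failure")  # Assumption: real type may differ
    yield FakeResultMessage("success", "query finished")


async def run(fail: bool) -> Optional[str]:
    subtype = None
    output = None
    try:
        async for message in fake_query(fail):
            subtype = message.subtype  # Record it before the exception arrives
            if subtype == "success":
                output = message.result
    except Exception as error:
        output = f"{subtype}: {error}"
    return output


print(asyncio.run(run(fail=False)))  # query finished
print(asyncio.run(run(fail=True)))  # error_during_execution: simulated failure
```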

## Optimize tool discovery

The search mechanism matches queries against tool names and descriptions. Names like `search_slack_messages` surface for a wider range of requests than `query_slack`. Descriptions with specific keywords ("Search Slack messages by keyword, channel, or date range") match more queries than generic ones ("Query Slack").
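A simple word-overlap score makes the effect visible. This is a swapped-in technique for illustration, not the SDK's ranking method. The `words` and `score` helpers and the sample requests are hypothetical.

```python
import re


def words(text: str) -> set:
    """Lowercase the text and split it on non-letters, including underscores."""
    return set(re.findall(r"[a-z]+", text.lower()))


def score(request: str, name: str, description: str) -> int:
    """Assumption: shared word count stands in for real relevance ranking."""
    return len(words(request) & (words(name) | words(description)))


specific = (
    "search_slack_messages",
    "Search Slack messages by keyword, channel, or date range",
)
generic = ("query_slack", "Query Slack")

for request in ("find messages in the support channel", "search slack by date range"):
    print(score(request, *specific), score(request, *generic))
# 2 0
# 5 1
```

The first request never mentions Slack, so only the tool whose text includes "messages" and "channel" matches it.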

You can also add a system prompt section that lists the available tool categories, so the agent knows what kinds of tools it can search for. Pass the text in the `systemPrompt` option of `query()` in TypeScript, or `system_prompt` in Python. Use the `claude_code` preset with `append`, which adds your text to the preset's prompt instead of replacing it:

```typescript TypeScript theme={null}
options: {
  systemPrompt: {
    type: "preset",
    preset: "claude_code",
    append: "You can search for tools to interact with Slack, GitHub, and Jira."
  }
}
```

```python Python theme={null}
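from claude_agent_sdk import ClaudeAgentOptions

# "append" adds text to the preset prompt rather than replacing it
options = ClaudeAgentOptions(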
    system_prompt={
        "type": "preset",
        "preset": "claude_code",
        "append": "You can search for tools to interact with Slack, GitHub, and Jira.",
    }
)
```
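If the set of connected servers changes between runs, you could build the appended text from a list so it stays in sync. A minimal sketch follows, where `system_prompt_with_hint` is a hypothetical helper that returns the same dictionary shape used above.

```python
def system_prompt_with_hint(categories: list) -> dict:
    """Hypothetical helper: build a system_prompt value that names tool categories."""
    if not categories:
        raise ValueError("Provide at least one category")
    if len(categories) <= 2:
        names = " and ".join(categories)  # "A" or "A and B"
    else:
        names = ", ".join(categories[:-1]) + ", and " + categories[-1]
    return {
        "type": "preset",
        "preset": "claude_code",
        "append": f"You can search for tools to interact with {names}.",
    }


prompt = system_prompt_with_hint(["Slack", "GitHub", "Jira"])
print(prompt["append"])
# You can search for tools to interact with Slack, GitHub, and Jira.
```

Pass the returned dictionary as `system_prompt` when you construct `ClaudeAgentOptions`.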

For the full set of system prompt options, see [Modifying system prompts](/docs/en/agent-sdk/modifying-system-prompts).

## Limits

* **Maximum tools:** 10,000 tools in your catalog
* **Search results:** up to five of the most relevant tools per search by default
* **Model support:** Opus 4, Sonnet 4, Haiku 4.5, and later models, or Opus 4.5, Sonnet 4.5, Haiku 4.5, and later models on Google Cloud's Agent Platform. On earlier models the SDK loads tool definitions upfront, as [Configure tool search](#configure-tool-search) describes.
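The first two limits are easy to check while planning a deployment. In this sketch, `plan` is a hypothetical helper, and the search count is a best-case lower bound that assumes every search returns five new tools the task needs.

```python
import math

MAX_CATALOG_SIZE = 10_000  # Maximum tools in the catalog
RESULTS_PER_SEARCH = 5  # Default results per search


def plan(catalog_size: int, tools_needed: int) -> int:
    """Hypothetical helper: validate catalog size, return the minimum search count."""
    if catalog_size > MAX_CATALOG_SIZE:
        raise ValueError(f"Catalog exceeds {MAX_CATALOG_SIZE} tools")
    # Assumption: no search returns a duplicate or irrelevant tool
    return math.ceil(tools_needed / RESULTS_PER_SEARCH)


print(plan(catalog_size=2_000, tools_needed=12))  # 3
```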

## Related documentation

* [Tool search in the API](https://platform.claude.com/docs/en/agents-and-tools/tool-use/tool-search-tool): Full API documentation for tool search, including custom implementations
* [Connect MCP servers](/docs/en/agent-sdk/mcp): Connect to external tools via MCP servers
* [Custom tools](/docs/en/agent-sdk/custom-tools): Build your own tools with SDK MCP servers
* [TypeScript SDK reference](/docs/en/agent-sdk/typescript): Full API reference
* [Python SDK reference](/docs/en/agent-sdk/python): Full API reference