# Troubleshoot the Agent SDK
Source: https://code.claude.com/docs/en/agent-sdk/troubleshooting

Fix Agent SDK errors: the Claude Code CLI fails to start or exits, your prompt generator throws, a tool message is too large, or structured output is missing.

This page covers Agent SDK errors in CLI startup, CLI process exit, large tool calls and results, streaming input, and structured outputs. Each entry is keyed to the error you see and names the cause and the fix.

Symptoms tied to a feature, such as a hook not firing or a skill not being used, have a troubleshooting section on that feature's page.

The following table lists symptoms and the section or page that covers each:

| Symptom | Go to |
| :- | :- |
| Skills not found, a skill not being used, `Invalid skill name` error | [Skills troubleshooting](/docs/en/agent-sdk/skills#troubleshooting) |
| MCP server shows `failed` status, tools not being called, a tool missing from an SDK MCP server, connection timeouts, tool output that exceeds the maximum allowed tokens | [MCP troubleshooting](/docs/en/agent-sdk/mcp#troubleshooting) |
| Plugin not loading, plugin skills not appearing | [Plugins troubleshooting](/docs/en/agent-sdk/plugins#troubleshooting) |
| Claude not delegating to subagents, filesystem-based agents not loading | [Subagents troubleshooting](/docs/en/agent-sdk/subagents#troubleshooting) |
| Checkpointing options not recognized, user messages without UUIDs, `No file checkpoint found`, `File rewinding is not enabled`, `ProcessTransport is not ready for writing` | [File checkpointing troubleshooting](/docs/en/agent-sdk/file-checkpointing#troubleshooting) |
| Hook not firing, matcher not filtering as expected, hook timeout, tool blocked unexpectedly, modified input not applied, session hooks not available in Python, subagent permission prompts multiplying, recursive hook loops with subagents, `systemMessage` not appearing in output | [Fix common issues](/docs/en/agent-sdk/hooks#fix-common-issues) on the hooks page |
| An agent that works on your machine fails in a deployed service or container | [Troubleshoot deployment failures](/docs/en/agent-sdk/hosting#troubleshoot-deployment-failures) |
| `Not logged in`, `Invalid API key`, `API Error`, `429`, `There's an issue with the selected model` | [Error reference](/docs/en/errors#find-your-error) |
| `CLINotFoundError`, `CLIConnectionError`, `ProcessError`, `Claude Code process exited with code N`, `Claude Code returned an error result`, `CLIJSONDecodeError`, `structured_output` is `None` | [CLI startup](#cli-startup), [CLI process exit](#cli-process-exit), [Large tool calls and results](#large-tool-calls-and-results), and [Structured outputs](#structured-outputs) on this page |
| `Operation aborted`, `Claude Code process aborted by user`, `Prompt stream failed; closing stdin`, or a Python `query()` loop that stops, with no exception, before all your messages are answered | [Streaming input](#streaming-input) on this page |
| `Image could not be processed` | [Image could not be processed](#image-could-not-be-processed) on this page |
| `option can't be sent to Claude Code` in TypeScript | [`Options`](/docs/en/agent-sdk/typescript#options): fix the option the message names |

## CLI startup

### CLINotFoundError: Claude Code not found

The Python SDK launches the Claude Code CLI as a subprocess. When the SDK can't find a `claude` executable, connecting fails with a `CLINotFoundError`:

```
Claude Code not found at: /your/configured/path
```

The message includes the configured path when you set `ClaudeAgentOptions(cli_path=...)` and it points at a missing file. Without `cli_path`, the SDK searches your `PATH` and common install locations, and the message includes install instructions for your platform.

To fix it:

* Install Claude Code if it isn't installed. See [Install Claude Code](/docs/en/setup#install-claude-code) for the command on your platform.
* If you set `cli_path`, confirm the file exists and is the `claude` executable.
* If you rely on `PATH` resolution, confirm `claude --version` works in the same environment your application runs in. Processes you launch outside your shell, such as from an IDE or a service manager, often run with a different `PATH`.
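
To run these checks from inside your application's own environment, you can log a preflight result at startup. This is a minimal sketch: `check_cli` is a hypothetical helper, not an SDK function, and it checks only `cli_path` and `PATH`, not the other locations the SDK searches.

```python
import os
import shutil
from typing import Optional


def check_cli(cli_path: Optional[str] = None, search_path: Optional[str] = None) -> str:
    """Hypothetical helper: report whether a `claude` executable resolves."""
    if cli_path is not None:
        # An explicit cli_path must name an existing file.
        if os.path.isfile(cli_path):
            return f"cli_path exists: {cli_path}"
        return f"cli_path is missing: {cli_path}"
    # With search_path=None, shutil.which reads this process's PATH.
    found = shutil.which("claude", path=search_path)
    if found is not None:
        return f"found on PATH: {found}"
    return "not found on PATH"


# Print the PATH this process sees, which can differ from your shell's.
print("PATH =", os.environ.get("PATH", ""))
print(check_cli())
```

Compare the printed `PATH` with the one in your shell to spot an IDE or service manager that changes it.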

The TypeScript SDK looks for the CLI in its bundled platform package and at the path you set in `pathToClaudeCodeExecutable`. Match the message you see:

* `Native CLI binary for <platform>-<arch> not found`: the bundled platform package is missing, most often because the install skipped optional dependencies. Reinstall `@anthropic-ai/claude-agent-sdk` without skipping optional dependencies, or point `pathToClaudeCodeExecutable` at a [native install](/docs/en/setup#install-claude-code). In a single-file executable built with `bun build --compile`, the same message has a different cause and fix. See [Compile to a single executable](/docs/en/agent-sdk/typescript#compile-to-a-single-executable).
* `Claude Code native binary not found at <path>` or `Claude Code executable not found at <path>. Is options.pathToClaudeCodeExecutable set?`: the file at the resolved path is missing, or the process can't access it. Confirm the file exists at that path and that the process can access it.

### CLIConnectionError: Refusing to execute batch script

On Windows, connecting fails with a `CLIConnectionError` when the CLI path the Python SDK uses is a `.bat` or `.cmd` batch script, including the `claude.cmd` shim that an npm install creates:

```
Refusing to execute batch script 'C:\\Users\\you\\AppData\\Roaming\\npm\\claude.cmd': Windows runs .bat/.cmd files via cmd.exe, which can execute commands injected through CLI arguments, and no reliable escaping for cmd.exe exists. Use a native claude executable instead: install Claude Code natively (irm https://claude.ai/install.ps1 | iex), point ClaudeAgentOptions(cli_path=...) at a claude.exe, or install the claude-agent-sdk wheel for a platform that bundles claude.exe (e.g. Windows x64).
```

The refusal is deliberate security hardening, not a broken install. Windows runs batch scripts by rewriting the spawn into a `cmd.exe /c` invocation, and `cmd.exe` re-parses the whole command line at execution time, so an argument value can execute injected commands.

Most Windows installs never reach this error. The Windows x64 wheel of `claude-agent-sdk` bundles a `claude.exe`, and the SDK prefers the bundled CLI, then any native `claude.exe` it can discover, before falling back to a batch shim. You see the refusal in two cases:

* You set `ClaudeAgentOptions(cli_path=...)` to a `.bat` or `.cmd` file, such as npm's `claude.cmd` shim.
* Your install has no bundled or native `claude.exe`, for example a source install on ARM64 Windows where the only `claude` on your `PATH` is the npm shim.

To fix it, give the SDK a native executable instead of a batch script:

* If you set `ClaudeAgentOptions(cli_path=...)`, point it at a `claude.exe` or remove the option. The SDK skips discovery while `cli_path` is set, so a native install alone can't take effect.
* Install Claude Code natively in PowerShell: `irm https://claude.ai/install.ps1 | iex`
* On x64 Windows, install the `claude-agent-sdk` wheel, which bundles `claude.exe`.
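
If `cli_path` comes from configuration, you can flag a batch script before you connect. In this sketch, `is_batch_script` is a hypothetical helper that looks only at the file extension, which may not match the SDK's own check exactly. The `claude.exe` path is an illustrative example.

```python
from pathlib import PureWindowsPath

BATCH_SUFFIXES = {".bat", ".cmd"}


def is_batch_script(cli_path: str) -> bool:
    """Hypothetical helper: True when the path ends in .bat or .cmd."""
    # Lowercase the suffix because Windows file names are usually case-insensitive.
    return PureWindowsPath(cli_path).suffix.lower() in BATCH_SUFFIXES


print(is_batch_script(r"C:\Users\you\AppData\Roaming\npm\claude.cmd"))  # True
print(is_batch_script(r"C:\tools\claude.exe"))  # False (hypothetical path)
```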

Before `claude-agent-sdk` 0.2.124, the Python SDK spawned batch scripts through `cmd.exe` without this check.

### CLIConnectionError: Failed to start Claude Code

The SDK found a file at the resolved path but couldn't launch it. Python raises these failures as a `CLIConnectionError`. TypeScript rejects the message iteration with an error that has no SDK-specific class, so match on the message text.

This table shows what each message means:

| Message | SDK | What it tells you |
| - | - | - |
| `Failed to start Claude Code: <detail>` | Python | The rest of the message is the operating system's own error |
| `Claude Code executable at <path> exists but failed to launch` | TypeScript | The script at the configured path can't run, or the [`cwd`](/docs/en/agent-sdk/typescript#options) directory doesn't exist |
| `Claude Code native binary at <path> exists but failed to launch` | TypeScript | The binary can't run, or the `cwd` directory doesn't exist. The message can end with a libc suggestion |
| `Failed to spawn Claude Code process: <detail>` | TypeScript | Any other launch failure |

In both SDKs, the usual cause is a resolved path that points at something that can't run, such as a text file, a directory, or a file without execute permission. Treat the libc suggestion in the native-binary message as one possible cause, not a confirmed diagnosis.

To fix it in either SDK:

* Confirm the configured path points at the `claude` executable itself and that the file has execute permission.
* In TypeScript, check that the directory you set in the `cwd` option exists.
* If you don't need a custom path, remove `cli_path` in Python or `pathToClaudeCodeExecutable` in TypeScript so the SDK finds a CLI on its own, preferring its bundled copy.
* When the failing binary is the SDK's bundled copy in a container image, the usual cause is a binary that doesn't match the container's architecture or libc, or one that lost its execute permission in the image build. Reinstall the SDK during the image build so the bundled binary matches the container's platform, or rebuild the image for the architecture it runs on.
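
The file and directory checks can be sketched as a small diagnostic that you run where the application runs, such as inside the container. `launch_problems` is a hypothetical helper, and its execute-permission check assumes a POSIX system. An empty result doesn't prove the binary runs, because the helper can't detect an architecture or libc mismatch.

```python
import os
import platform
from typing import List, Optional


def launch_problems(cli_path: str, cwd: Optional[str] = None) -> List[str]:
    """Hypothetical helper: list file-level reasons a launch could fail."""
    problems = []
    if os.path.isdir(cli_path):
        problems.append("path is a directory")
    elif not os.path.isfile(cli_path):
        problems.append("file does not exist")
    elif not os.access(cli_path, os.X_OK):
        # Assumes POSIX permission bits.
        problems.append("file lacks execute permission")
    if cwd is not None and not os.path.isdir(cwd):
        problems.append("cwd directory does not exist")
    return problems


# Print the runtime platform to compare with the platform the image was built for.
print("machine:", platform.machine(), "libc:", platform.libc_ver())
```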

### CLIConnectionError: Not connected

Calling a `ClaudeSDKClient` method in Python before the client has connected, or after it has disconnected, raises a `CLIConnectionError` with this message:

```
Not connected. Call connect() first.
```

To fix it, either call `await client.connect()` before any other client method, or open the client with `async with ClaudeSDKClient() as client:`, which connects on entry.
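
This sketch shows both orderings. The function names and the `make_client` parameter are hypothetical.

```python
async def ask_with_context(make_client, prompt):
    """Hypothetical helper: `async with` connects before the body runs."""
    async with make_client() as client:
        await client.query(prompt)
        return [message async for message in client.receive_response()]


async def ask_with_connect(make_client, prompt):
    """Hypothetical helper: connect explicitly and always disconnect."""
    client = make_client()
    await client.connect()  # Must come before any other client method.
    try:
        await client.query(prompt)
        return [message async for message in client.receive_response()]
    finally:
        await client.disconnect()  # Client method calls after this raise CLIConnectionError.
```

Pass the client class as `make_client`, for example `asyncio.run(ask_with_context(ClaudeSDKClient, "Hello"))`.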

## CLI process exit

The entries in this section mean the Claude Code process ended while your application was using it. Which error you see depends on the SDK language and on whether the CLI reported an error result before it exited.

### ProcessError: Command failed with exit code

The Python SDK raises a `ProcessError` when the Claude Code process exits with a nonzero code:

```
Command failed with exit code 1 (exit code: 1)
Error output: Check stderr output for details
```

The message states the exit code twice, and the `Error output` line is fixed text rather than your process's error output. The same fixed text fills the exception's `stderr` attribute. The exception's `exit_code` attribute carries the code. To capture what the CLI actually wrote to stderr, pass a `stderr` callback in `ClaudeAgentOptions` and log what it receives.
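
One way to keep that output for your error report is a callable that logs what it receives and retains the most recent entries. `StderrCapture` and the logger name are hypothetical.

```python
import logging
from collections import deque

logger = logging.getLogger("my_app.claude")  # Hypothetical logger name.


class StderrCapture:
    """Hypothetical callback: log stderr output and keep the last few entries."""

    def __init__(self, max_entries: int = 50) -> None:
        # A bounded deque drops the oldest entry once it is full.
        self.entries = deque(maxlen=max_entries)

    def __call__(self, text: str) -> None:
        logger.debug("claude stderr: %s", text)
        self.entries.append(text)

    def tail(self) -> str:
        return "\n".join(self.entries)
```

Create `capture = StderrCapture()`, pass `ClaudeAgentOptions(stderr=capture)`, and log `capture.tail()` in your `except ProcessError` clause.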

A bare `ProcessError` means the CLI exited without reporting an error result. When the CLI did report one, the SDK raises [`ResultError`](/docs/en/agent-sdk/python#resulterror) instead, covered in [Claude Code returned an error result](#claude-code-returned-an-error-result). `ResultError` subclasses `ProcessError`, so `except ProcessError` catches both. To handle them differently, put the `except ResultError` clause first.
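
The following sketch shows why the clause order matters. The two exception classes are simplified stand-ins that copy only the inheritance and the `exit_code` and `data` attributes described on this page. Their constructors, the helper functions, and the sample `data` value are hypothetical. In your application, import the real classes from the SDK instead.

```python
class ProcessError(Exception):
    """Hypothetical stand-in for the SDK class."""

    def __init__(self, message, exit_code):
        super().__init__(message)
        self.exit_code = exit_code


class ResultError(ProcessError):
    """Hypothetical stand-in: a subclass, so `except ProcessError` also matches it."""

    def __init__(self, message, exit_code, data):
        super().__init__(message, exit_code)
        self.data = data


def describe(action):
    """Hypothetical helper: run `action` and describe how it ended."""
    try:
        action()
    except ResultError as err:  # Subclass first, or this clause never runs.
        return f"CLI reported an error result: {err.data}"
    except ProcessError as err:
        return f"CLI exited with code {err.exit_code} and no error result"
    return "ok"


def crash():
    raise ProcessError("Command failed with exit code 1", 1)


def report_error():
    raise ResultError("Claude Code returned an error result", 1, {"is_error": True})


print(describe(crash))
print(describe(report_error))
```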

Before `claude-agent-sdk` 0.2.140, the Python SDK raised error-result exits as a plain `Exception` rather than a `ResultError`.

### Claude Code process exited with code N

IDE wrappers print this message too, and the [error reference](/docs/en/errors#claude-code-process-exited-with-code-n) covers it for VS Code and other launchers. This entry covers what your TypeScript SDK code receives. The SDK surfaces a nonzero CLI exit as a plain `Error` that rejects the `for await` loop over `query()`'s messages. There's no SDK error class to catch, so wrap the loop in `try`/`catch` and match on the message:

```
Claude Code process exited with code 1. stderr: <tail of the CLI's stderr>
```

When the CLI wrote to stderr, the message ends with the tail of it. To capture the full stream, pass a `stderr` callback in the query options. A process killed by a signal reports `Claude Code process terminated by signal <name>` in the same form.

### Claude Code returned an error result

Both SDKs replace the process-exit error with this message when the CLI reported an error result before exiting:

```
Claude Code returned an error result: <the CLI's own error report>
```

The text after the colon is the CLI's report of what went wrong, so start there rather than with the exit itself. Python raises this as a [`ResultError`](/docs/en/agent-sdk/python#resulterror), whose `data` attribute carries the full error result. TypeScript rejects the message loop with a plain `Error` carrying the same message shape.

## Large tool calls and results

### CLIJSONDecodeError: JSON message exceeded maximum buffer size

The Python SDK raises this error when one message from Claude Code is longer than the [`max_buffer_size`](/docs/en/agent-sdk/python#claudeagentoptions) option, which defaults to 1,048,576 characters. The error text labels the limit as bytes even though it counts characters:

```text theme={null}
Failed to decode JSON: JSON message exceeded maximum buffer size of 1048576 bytes...
```

PDFs, screenshots, and text files are examples of content that can produce messages this long:

* **PDFs and screenshots**: when Claude reads a whole PDF of about 393 KB or more with the Read tool, the tool result can reach the limit, because it holds two copies of the file's base64 encoding. A tool result with a screenshot, from Read or an MCP tool, also holds two copies.
* **Text files**: messages from the Edit and Write tools can reach the limit on a file well under 1 MB, depending on how much of the file changes.
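
The 393 KB figure follows from how base64 grows data. As a rough estimate, let $n$ be the file size in bytes (a symbol introduced here) and ignore the rest of the JSON message. Base64 encodes every 3 bytes as 4 characters, and the message holds two copies:

$$
2 \cdot 4 \left\lceil \frac{n}{3} \right\rceil \approx \frac{8n}{3} = 1{,}048{,}576
\quad\Longrightarrow\quad
n \approx \frac{3}{8} \cdot 1{,}048{,}576 = 393{,}216 \text{ bytes} \approx 393 \text{ KB}
$$

The surrounding JSON adds characters, so a slightly smaller file can also reach the limit.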

To stop the error, set a larger limit in `ClaudeAgentOptions`:

```python theme={null}
from claude_agent_sdk import ClaudeAgentOptions

options = ClaudeAgentOptions(max_buffer_size=64 * 1024 * 1024)  # 67,108,864 characters
```

That value is enough for a screenshot, and for a Read of a whole PDF up to Read's 20 MB limit. If the error comes back, for example on an Edit of a very large file, set a higher value.
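
To estimate whether a limit covers the largest file you expect, you can compute the size of two base64 copies. This sketch uses a hypothetical `doubled_base64_chars` helper, assumes 20 MB means 20 × 1024 × 1024 bytes, and ignores the rest of the JSON message.

```python
def doubled_base64_chars(file_bytes: int) -> int:
    """Hypothetical helper: characters in two padded base64 copies of a file."""
    # Each group of up to 3 bytes becomes 4 characters.
    return 2 * 4 * ((file_bytes + 2) // 3)


limit = 64 * 1024 * 1024
needed = doubled_base64_chars(20 * 1024 * 1024)  # Assumes binary megabytes.
print(needed, limit - needed)  # 55924056 11184808
```

The second number is the headroom left for everything else in the message.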

The error doesn't undo earlier work: any change a tool already made stays in place, including one made by the tool call whose message was too long. To pick up the work that stopped:

1. If you hold a `ClaudeSDKClient` open, call `disconnect()`. The client receives no more messages after this error, but Claude Code keeps running and can still make changes.
2. Start a new `query()` or `ClaudeSDKClient` with the larger limit, and set `resume` to `data["session_id"]` from the init [`SystemMessage`](/docs/en/agent-sdk/python#systemmessage).

   In an app that serves several users, keep each user's session ID and resume with it, and start a new session for a user whose ID you didn't keep.

   If your app runs one conversation at a time and you didn't keep the ID, set [`continue_conversation=True`](/docs/en/agent-sdk/sessions#continue-resume-and-fork) instead to resume the most recent session in the working directory.
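
The choice between resuming, continuing, and starting fresh can be sketched as follows. Both functions and the `sessions` dictionary are hypothetical, and the sketch assumes the init message has `subtype` equal to `"init"`.

```python
from typing import Any, Dict, Optional


def remember_session(sessions: Dict[str, str], user_id: str, subtype: str, data: Dict[str, Any]) -> None:
    """Hypothetical helper: store a user's session ID from a SystemMessage."""
    if subtype == "init":  # Assumed subtype of the init message.
        sessions[user_id] = data["session_id"]


def recovery_kwargs(session_id: Optional[str], single_conversation: bool) -> Dict[str, Any]:
    """Hypothetical helper: build keyword arguments for ClaudeAgentOptions."""
    kwargs: Dict[str, Any] = {"max_buffer_size": 64 * 1024 * 1024}
    if session_id is not None:
        kwargs["resume"] = session_id
    elif single_conversation:
        # Resumes the most recent session in the working directory.
        kwargs["continue_conversation"] = True
    # Otherwise, set neither option so a new session starts.
    return kwargs
```

Build the options with `ClaudeAgentOptions(**recovery_kwargs(sessions.get(user_id), single_conversation=False))`. In a multi-user app, the most recent session in the directory may belong to another user, so the sketch starts a new session instead of continuing.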

## Streaming input

### Operation aborted

In TypeScript, your `for await` loop over `query()` throws one of these messages as an `AbortError`. Either one means the query was aborted:

```text theme={null}
Operation aborted
Claude Code process aborted by user
```

Check for these causes:

* **Your code aborted the query**: if your code calls `abort()` on the `AbortController` you passed as the [`abortController`](/docs/en/agent-sdk/typescript#options) option, the loop throws one of these errors. If you didn't intend the abort, check where your code calls `abort()`.
* **Your async generator threw**: an error thrown by the prompt generator also aborts the query, and the `AbortError` doesn't include your generator's own error message. To see that message, wrap the generator's body in `try`/`catch`, log the caught error, and rethrow it. Then fix the error you logged.

### Prompt stream failed; closing stdin

In Python, when the async generator you passed to the `query()` function raises an exception, your `async for` loop over `query()` ends with no exception. The SDK logs this line at `ERROR` level. If you haven't configured logging, Python prints the line to stderr:

```text theme={null}
Prompt stream failed; closing stdin: <your exception's message>
```

To see the exception's traceback, wrap the generator's body in `try`/`except`, log the exception with its traceback, and re-raise it. Then fix the cause of the exception you logged.
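
A minimal sketch of that pattern follows. The `prompts` generator, its empty-text check, and the logger name are hypothetical, and the yielded dictionary assumes the streaming user-message shape, which this page doesn't define.

```python
import logging

logger = logging.getLogger("my_app.prompts")  # Hypothetical logger name.


async def prompts(texts):
    """Hypothetical prompt generator that logs its own failures."""
    try:
        for text in texts:
            if not text:
                raise ValueError("empty prompt")  # Example failure.
            # Assumed message shape for streaming input.
            yield {"type": "user", "message": {"role": "user", "content": text}}
    except Exception:
        # logger.exception records the traceback at ERROR level.
        logger.exception("prompt generator failed")
        raise
```

Pass `prompts([...])` as the prompt to `query()`. The bare `raise` preserves the original exception, so the SDK still sees the failure.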

### Image could not be processed

When an image block in your message has no `source` object, no error reaches your code. Claude receives this text note in place of the image:

```text theme={null}
[Image could not be processed: image block has no source object]
```

Claude answers without the image. Check that each image block has a `source` object, as in [Send a follow-up with an image](/docs/en/agent-sdk/streaming-vs-single-mode#send-a-follow-up-with-an-image).
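
Because no error reaches your code, it can help to validate the content before you send it. `images_missing_source` is a hypothetical helper, and the sample blocks assume a `type` field plus a base64 `source` layout that this page doesn't define.

```python
from typing import Any, Dict, List


def images_missing_source(content: List[Dict[str, Any]]) -> List[int]:
    """Hypothetical helper: return indexes of image blocks with no source object."""
    return [
        index
        for index, block in enumerate(content)
        if block.get("type") == "image" and not isinstance(block.get("source"), dict)
    ]


# Assumed block layout; the data values are placeholders.
content = [
    {"type": "text", "text": "Compare these images"},
    {"type": "image", "source": {"type": "base64", "media_type": "image/png", "data": "AAAA"}},
    {"type": "image", "data": "AAAA"},  # Data is not nested under source.
]
print(images_missing_source(content))  # [2]
```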

## Structured outputs

### structured_output is None but the result says success

A result message can have `subtype: "success"` while `structured_output` is `None` in Python or `undefined` in TypeScript. The run completed, but it produced no output that validated against your schema.

Treat this result as a failure in application code. The [Error handling](/docs/en/agent-sdk/structured-outputs#error-handling) section shows this pattern for both SDKs. Then check for these causes:

* **A request that Claude declined**: to detect this case in your code, check the result message's `stop_reason` for `"refusal"`. For what to try next, see [Usage Policy refusal](/docs/en/errors#usage-policy-refusal).
* **A schema no output can satisfy**: for example, a string whose `minLength` is greater than its `maxLength`. If `structured_output` is missing repeatedly with a schema you believe is correct, look for constraints that contradict each other. If you find none, simplify the schema until outputs validate, then reintroduce your constraints one at a time.
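
Both checks can be sketched together. The two functions are hypothetical helpers. The schema walk finds only `minLength` greater than `maxLength` under `properties` and single-schema `items`, so it won't catch every contradiction.

```python
from typing import Any, Dict, List, Optional


def length_conflicts(schema: Dict[str, Any], path: str = "$") -> List[str]:
    """Hypothetical helper: list paths where minLength exceeds maxLength."""
    conflicts = []
    if schema.get("minLength", 0) > schema.get("maxLength", float("inf")):
        conflicts.append(path)
    for name, child in schema.get("properties", {}).items():
        if isinstance(child, dict):  # Skip boolean subschemas.
            conflicts.extend(length_conflicts(child, f"{path}.{name}"))
    if isinstance(schema.get("items"), dict):
        conflicts.extend(length_conflicts(schema["items"], f"{path}[]"))
    return conflicts


def explain_missing_output(stop_reason: Optional[str], schema: Dict[str, Any]) -> str:
    """Hypothetical helper: call when structured_output is None on success."""
    if stop_reason == "refusal":
        return "Claude declined the request"
    conflicts = length_conflicts(schema)
    if conflicts:
        return "unsatisfiable length limits at " + ", ".join(conflicts)
    return "cause unknown; simplify the schema and retry"


# Example schema with a contradictory string constraint.
schema = {
    "type": "object",
    "properties": {"code": {"type": "string", "minLength": 10, "maxLength": 5}},
}
print(explain_missing_output(None, schema))  # unsatisfiable length limits at $.code
```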

## Report a new issue

If your error isn't covered here, check the open issues or file a new one in the SDK repositories: [claude-agent-sdk-typescript](https://github.com/anthropics/claude-agent-sdk-typescript/issues) or [claude-agent-sdk-python](https://github.com/anthropics/claude-agent-sdk-python/issues). Include the full error text and your SDK version.