# Agent SDK reference - TypeScript
Source: https://code.claude.com/docs/en/agent-sdk/typescript

Complete API reference for the TypeScript Agent SDK, including all functions, types, and interfaces.

## Installation

```bash theme={null}
npm install @anthropic-ai/claude-agent-sdk
```

> [!NOTE]
>
> The SDK bundles a native Claude Code binary for your platform as an optional dependency such as `@anthropic-ai/claude-agent-sdk-darwin-arm64`. Most installs need no separate Claude Code install. The SDK version tracks the bundled Claude Code version. SDK v0.3.191 bundles Claude Code v2.1.191, so a feature on this page that requires a Claude Code version needs the SDK release with the same patch number or later. If your package manager skips optional dependencies, the SDK throws `Native CLI binary for <platform>-<arch> not found`; set [`pathToClaudeCodeExecutable`](#options) to a separately installed `claude` binary instead.
>
> If your package manager ignores npm's `libc` field, as Yarn 1.x does, you get both the glibc and musl platform packages on Linux, roughly doubling the install size. On Agent SDK v0.2.141 or later, the SDK still launches the correct variant. To reclaim the space in a container image, delete the platform package that doesn't match the libc where your app runs; for a glibc runtime on x64, that's `rm -rf node_modules/@anthropic-ai/claude-agent-sdk-linux-x64-musl`. On a development machine the deletion is temporary, since Yarn reinstalls the package on the next dependency change.
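
The version rule in the note above reduces to a patch-number comparison. The following is a minimal sketch, assuming the pairing of SDK 0.3.N with Claude Code 2.1.N holds across both release lines. `sdkSupportsCliVersion` is a hypothetical helper, not an SDK export.

```typescript
// Hypothetical helper. Assumption: SDK 0.3.N bundles Claude Code 2.1.N.
function sdkSupportsCliVersion(sdkVersion: string, requiredCliVersion: string): boolean {
  // Turn "v2.1.202" or "2.1.202" into [2, 1, 202]
  const parse = (version: string) => version.replace(/^v/, "").split(".").map(Number);
  const [sdkMajor, sdkMinor, sdkPatch] = parse(sdkVersion);
  const [cliMajor, cliMinor, cliPatch] = parse(requiredCliVersion);

  // Refuse to guess outside the release lines the assumption covers
  if (sdkMajor !== 0 || sdkMinor !== 3 || cliMajor !== 2 || cliMinor !== 1) {
    throw new Error("Only SDK 0.3.x and Claude Code 2.1.x can be compared this way");
  }
  return sdkPatch >= cliPatch;
}

console.log(sdkSupportsCliVersion("0.3.191", "v2.1.202")); // false
console.log(sdkSupportsCliVersion("0.3.248", "v2.1.202")); // true
```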

### Compile to a single executable

When you compile your application into a single-file executable with `bun build --compile`, the SDK cannot resolve the bundled CLI binary at runtime. `require.resolve` does not work inside the compiled executable's `$bunfs` virtual filesystem, so the SDK throws `Native CLI binary for <platform>-<arch> not found`.

To work around this, embed the platform binary as a file asset, extract it to a real path at startup with `extractFromBunfs()`, and pass that path to [`pathToClaudeCodeExecutable`](#options).

The example below builds for macOS on Apple Silicon:

```typescript theme={null}
import binPath from "@anthropic-ai/claude-agent-sdk-darwin-arm64/claude" with { type: "file" };
import { extractFromBunfs } from "@anthropic-ai/claude-agent-sdk/extract";
import { query } from "@anthropic-ai/claude-agent-sdk";

const cliPath = extractFromBunfs(binPath);

for await (const message of query({
  prompt: "Hello",
  options: { pathToClaudeCodeExecutable: cliPath },
})) {
  console.log(message);
}
```

`extractFromBunfs()` copies the embedded binary out of the compiled executable's virtual filesystem to a per-user temp directory and returns the real path. Outside a compiled executable it returns the input path unchanged, so the same code runs in development without modification.

Each compiled executable embeds a single platform's binary. Match the platform package in the import to your `--target`:

* To cross-compile, install the non-matching platform package, for example `npm install @anthropic-ai/claude-agent-sdk-linux-x64 --force`.
* On Windows, the binary subpath is `claude.exe`, for example `@anthropic-ai/claude-agent-sdk-win32-x64/claude.exe`.
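
A static `import` needs a literal specifier, so one way to build for several targets is to generate the import line in a build script. The sketch below applies the rules above. The Bun `--target` names and both helper functions are assumptions for illustration, so check the target names against your Bun version.

```typescript
// Assumption: Bun --target names mapped to SDK platform package suffixes
const platformByTarget: Record<string, string> = {
  "bun-darwin-arm64": "darwin-arm64",
  "bun-linux-x64": "linux-x64",
  "bun-linux-x64-musl": "linux-x64-musl",
  "bun-windows-x64": "win32-x64",
};

// Hypothetical helper: returns the module specifier of the platform binary
function binarySpecifier(target: string): string {
  const platform = platformByTarget[target];
  if (platform === undefined) {
    throw new Error(`No platform package mapped for target ${target}`);
  }
  // Windows packages expose claude.exe; the others expose claude
  const file = platform.startsWith("win32-") ? "claude.exe" : "claude";
  return `@anthropic-ai/claude-agent-sdk-${platform}/${file}`;
}

// Hypothetical helper: returns the import line to write into a generated entry file
function binaryImportLine(target: string): string {
  return `import binPath from "${binarySpecifier(target)}" with { type: "file" };`;
}

console.log(binaryImportLine("bun-windows-x64"));
```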

### Import the `/core` entry when you bundle the Agent SDK

If your application bundles the Agent SDK together with its own dependencies, import from `@anthropic-ai/claude-agent-sdk/core` instead of the package root. The `/core` entry requires TypeScript Agent SDK v0.3.282 or later, and its types require TypeScript 5.0 or later.

You can import the following exports from `/core`:

* The same `query()`, `startup()`, `tool()`, `createSdkMcpServer()`, `resolveSettings()`, and `matchDeniedModels()` functions as the root entry
* The alpha [`prewarm()`](#prewarm) function, in Agent SDK v0.3.314 or later
* The [`getSessionInfo()`](#getsessioninfo) function, in Agent SDK v0.3.326 or later
* The [alpha functions for session forks, Remote Control, and usage stats](#alpha-fork-remote-control-and-usage-functions), in Agent SDK v0.3.354 or later
* The functions that rename, tag, archive, and delete sessions
* The `AbortError` class, the runtime constants, and every type

Use the root entry instead if you need an export that `/core` excludes, such as the `getSessionMessages()` function or the `InMemorySessionStore` class.

The root entry inlines its own copies of `zod` and `@modelcontextprotocol/sdk`. The `/core` entry imports them from your `node_modules` at the ranges the Agent SDK's `peerDependencies` declare, so a bundle that already includes them doesn't carry a second copy. Import from either the root or `/core` in a given process, not both: they are separate bundles, and loading both gives you two copies of the Agent SDK's classes and state.
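
To catch accidental mixing before it ships, you could scan your source files in a build step. This is a rough sketch: `mixesSdkEntries` is a hypothetical helper that only detects static `from "..."` clauses. It misses `require()` and dynamic `import()`, and it also counts type-only imports.

```typescript
// Hypothetical check: do these source files import both the root and /core entries?
const rootImport = /from\s+["']@anthropic-ai\/claude-agent-sdk["']/;
const coreImport = /from\s+["']@anthropic-ai\/claude-agent-sdk\/core["']/;

function mixesSdkEntries(sourceTexts: string[]): boolean {
  const usesRoot = sourceTexts.some((text) => rootImport.test(text));
  const usesCore = sourceTexts.some((text) => coreImport.test(text));
  return usesRoot && usesCore;
}

console.log(
  mixesSdkEntries([
    'import { query } from "@anthropic-ai/claude-agent-sdk/core";',
    'import { getSessionMessages } from "@anthropic-ai/claude-agent-sdk";',
  ])
); // true
```

Re-exporting the SDK functions you use from a single module in your application keeps the choice of entry in one place.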

## Functions

### `query()`

The primary function for interacting with Claude Code. Creates an async generator that streams messages as they arrive.

```typescript theme={null}
function query({
  prompt,
  options
}: {
  prompt: string | AsyncIterable<SDKUserMessage>;
  options?: Options;
}): Query;
```

#### Parameters

| Parameter | Type | Description |
| :- | :- | :- |
| `prompt` | `string \| AsyncIterable<`[`SDKUserMessage`](#sdkusermessage)`>` | The input prompt as a string or async iterable for streaming mode |
| `options` | [`Options`](#options) | Optional configuration object (see Options type below) |

#### Returns

Returns a [`Query`](#query-object) object that extends `AsyncGenerator<`[`SDKMessage`](#sdkmessage)`, void>` with additional methods.
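
For streaming mode, `prompt` can be any async iterable, and an async generator is a simple way to build one. The sketch below wraps plain strings as user messages. `streamPrompts` is a hypothetical helper, and the message shape is an assumption, so add any other fields that [`SDKUserMessage`](#sdkusermessage) requires in your SDK version.

```typescript
// Assumption: a minimal subset of the SDKUserMessage fields
type UserMessage = {
  type: "user";
  message: { role: "user"; content: string };
  parent_tool_use_id: string | null;
};

// Hypothetical helper: yields one user message per input string, in order
async function* streamPrompts(
  texts: Iterable<string> | AsyncIterable<string>
): AsyncGenerator<UserMessage> {
  // for await accepts both synchronous and asynchronous iterables
  for await (const text of texts) {
    yield {
      type: "user",
      message: { role: "user", content: text },
      parent_tool_use_id: null,
    };
  }
}
```

You would then call `query({ prompt: streamPrompts(["Read the README", "Summarize it"]) })` and iterate the result with `for await`.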

### `startup()`

Pre-warms the CLI subprocess by spawning it and completing the initialize handshake before a prompt is available. The returned [`WarmQuery`](#warmquery) handle accepts a prompt later and writes it to an already-ready process, so calling `.query()` on the handle doesn't wait for the subprocess to spawn and initialize. If you don't know the session's working directory yet, use [`prewarm()`](#prewarm) instead.

```typescript theme={null}
function startup(params?: {
  options?: Options;
  initializeTimeoutMs?: number;
}): Promise<WarmQuery>;
```

#### Parameters

| Parameter | Type | Description |
| :- | :- | :- |
| `options` | [`Options`](#options) | Optional configuration object. Same as the `options` parameter to `query()` |
| `initializeTimeoutMs` | `number` | Maximum time in milliseconds to wait for subprocess initialization. Defaults to `60000`. If initialization does not complete in time, the promise rejects with a timeout error |

Slow [SessionStart](/docs/en/hooks#sessionstart) and [Setup](/docs/en/hooks#setup) [command hooks](/docs/en/hooks#command-hook-fields) get extra time only when `initializeTimeoutMs` is unset:

* **If you leave it unset:** up to 10 minutes of total hook run time doesn't count toward the 60-second default, so initialization can take at most 11 minutes.
* **If you set a value, including `60000`:** that value is the limit, even while a hook is running.

The extra time requires TypeScript Agent SDK v0.3.304 or later.
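
The two rules above can be modeled as a small function, which may help when you size your own timeouts around `startup()`. This is a sketch of the documented arithmetic, not the SDK's internal logic, and `initializationLimitMs` is a hypothetical name.

```typescript
const DEFAULT_TIMEOUT_MS = 60_000; // 60-second default
const MAX_HOOK_EXTENSION_MS = 600_000; // up to 10 minutes of hook run time

// Hypothetical helper: wall-clock limit on initialization under the documented rules
function initializationLimitMs(hookRunTimeMs: number, initializeTimeoutMs?: number): number {
  // An explicit value, including 60000, is a hard limit
  if (initializeTimeoutMs !== undefined) {
    return initializeTimeoutMs;
  }
  // When unset, hook time is excluded from the default, up to the cap
  return DEFAULT_TIMEOUT_MS + Math.min(hookRunTimeMs, MAX_HOOK_EXTENSION_MS);
}

console.log(initializationLimitMs(120_000)); // 180000
console.log(initializationLimitMs(120_000, 60_000)); // 60000
```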

#### Returns

Returns a `Promise<`[`WarmQuery`](#warmquery)`>` that resolves once the subprocess has spawned and completed its initialize handshake. If the promise rejects, check the error for an untyped `startupFailureReason` property holding a [`startup_failure_reason`](#startup_failure_reason) value. `startupFailureReason` requires Agent SDK v0.3.312 or later.
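
Because `startupFailureReason` is untyped, read it with a runtime check rather than a cast. A minimal sketch, assuming the value is a string; `getStartupFailureReason` is a hypothetical helper.

```typescript
// Hypothetical helper: reads the untyped property without assuming it exists
function getStartupFailureReason(error: unknown): string | undefined {
  if (typeof error !== "object" || error === null) {
    return undefined;
  }
  const reason = (error as { startupFailureReason?: unknown }).startupFailureReason;
  // Assumption: the value is a string; SDKs before v0.3.312 don't set it
  return typeof reason === "string" ? reason : undefined;
}
```

Call it in the `catch` block around `await startup()`, and fall back to the error's message when it returns `undefined`.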

Of the [`hook_progress`](#sdkhookprogressmessage) messages a `SessionStart` or `Setup` hook emits before the handshake completes, you get only the newest, which carries all of the hook's output so far. `startup()` holds that message, the hook's [`hook_started`](#sdkhookstartedmessage) message, and anything else the subprocess emits before the handshake completes. The held messages reach you once you call `.query()` on the `WarmQuery` and iterate the result.

#### Example

Call `startup()` early, for example on application boot, then call `.query()` on the returned handle once a prompt is ready. This moves subprocess spawn and initialization out of the critical path.

```typescript theme={null}
import { startup } from "@anthropic-ai/claude-agent-sdk";

// Pay startup cost upfront
const warm = await startup({ options: { maxTurns: 3 } });

// Later, when a prompt is ready, send it to the already-running process
for await (const message of warm.query("What files are here?")) {
  console.log(message);
}
```

### `prewarm()`

*Alpha.* Starts a Claude Code process as a spare before you know which session it will serve, so you can bind it to a session later with [`claim()`](#spareprocess). Requires TypeScript Agent SDK v0.3.282 or later.

Use `prewarm()` when your application boots before the user picks a folder. If the user can pick a folder you don't trust, see [Working directories you don't trust](/docs/en/agent-sdk/secure-deployment#working-directories-you-dont-trust).

```typescript theme={null}
function prewarm(params?: {
  options?: Options;
  initializeTimeoutMs?: number;
}): Promise<SpareProcess>;
```

#### Parameters

| Parameter | Type | Description |
| :- | :- | :- |
| `options` | [`Options`](#options) | Optional configuration object, the same type that `startup()` takes |
| `initializeTimeoutMs` | `number` | Maximum time in milliseconds to wait for the spare's initialization. Defaults to `60000`. If initialization doesn't complete in time, the promise rejects with a timeout error |

#### Returns

Returns a `Promise<`[`SpareProcess`](#spareprocess)`>` that resolves once the spare is ready to claim.

The promise rejects if you ask for `resume`, `continue`, or `forkSession` in `options`, because a spare has no session yet.

#### How a spare works

* **Where a spare waits:** in a private temporary directory under your Claude Code config directory, or in `options.cwd` if you set it in `prewarm()`.
* **If your [`spawnClaudeCodeProcess`](#options) runs Claude Code on another machine or in a container:** pass `prewarm()` an `options.cwd` that exists there, because the default temporary directory is created on your machine.
* **Memory:** each spare uses roughly 230 to 260 MB while it waits.
* **What doesn't happen until you call `claim()`:**
  * Moving to the working directory you pass to `claim()`
  * Running SessionStart hooks
  * Starting stdio MCP servers
  * Loading CLAUDE.md and git context
* **What a claim can't change:** options such as `mcpServers`, `hooks`, `canUseTool`, `settingSources`, and `plugins` keep their values from `prewarm()`. [`SpareProcess`](#spareprocess) lists what a claim can set.
* **If sessions need different values for these options:** keep a separate spare for each set of values.
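
Keeping one spare per set of values can be sketched as a small pool keyed by a profile name. `createSparePool` and the profile names are hypothetical, and the sketch assumes each spare serves one session, so it starts a replacement whenever you take one. It receives `prewarm` as a parameter so it can run without spawning a process.

```typescript
// Local type that mirrors the part of the prewarm() signature used here
type Prewarm<O, S> = (params?: { options?: O }) => Promise<S>;

// Hypothetical helper: keeps one waiting spare per named set of options
function createSparePool<O, S>(prewarm: Prewarm<O, S>, profiles: Record<string, O>) {
  const spares = new Map<string, Promise<S>>();

  const refill = (profile: string) => {
    const pending = prewarm({ options: profiles[profile] });
    // Avoid an unhandled rejection; take() still returns the rejected promise
    pending.catch(() => {});
    spares.set(profile, pending);
  };

  // Start one spare per profile up front
  for (const profile of Object.keys(profiles)) {
    refill(profile);
  }

  return {
    // Hand out the waiting spare and start its replacement
    take(profile: string): Promise<S> {
      const spare = spares.get(profile);
      if (spare === undefined) {
        throw new Error(`Unknown profile: ${profile}`);
      }
      refill(profile);
      return spare;
    },
  };
}
```

The pool uses names as keys because options such as `hooks` and `canUseTool` contain functions, which can't be compared by serializing them. Budget memory per profile: three waiting spares use roughly 690 to 780 MB.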

#### Example

Prewarm on application boot, then claim the spare when the user starts a session:

```typescript theme={null}
import { prewarm } from "@anthropic-ai/claude-agent-sdk";

// On application boot, before the session's folder is known
const spare = await prewarm({ options: { maxTurns: 3 } });

// Later, when the user starts a session in a folder
const claimedQuery = spare.claim({
  prompt: "What files are here?",
  options: { cwd: "/path/to/project" },
});

spare.claimed.catch((error: Error) => {
  // Unless the message starts with "option_not_applied", the prompt didn't run:
  // start this session with query() instead
  console.error("Claim failed:", error.message);
});

try {
  for await (const message of claimedQuery) {
    console.log(message);
  }
} catch (error) {
  // After a refused claim, the claimed query throws once it has yielded the error result
  console.error(`Session ended with an error: ${error}`);
}
```

### `tool()`

Creates a type-safe MCP tool definition for use with SDK MCP servers.

```typescript theme={null}
function tool<Schema extends AnyZodRawShape>(
  name: string,
  description: string,
  inputSchema: Schema,
  handler: (args: InferShape<Schema>, extra: unknown) => Promise<CallToolResult>,
  extras?: { annotations?: ToolAnnotations; searchHint?: string; alwaysLoad?: boolean }
): SdkMcpToolDefinition<Schema>;
```

#### Parameters

| Parameter | Type | Description |
| :- | :- | :- |
| `name` | `string` | The name of the tool |
| `description` | `string` | A description of what the tool does |
| `inputSchema` | `Schema extends AnyZodRawShape` | Zod raw shape defining the tool's input parameters: a plain object that maps each parameter name to a Zod schema, such as `{ query: z.string() }` (supports both Zod 3 and Zod 4) |
| `handler` | `(args, extra) => Promise<`[`CallToolResult`](#calltoolresult)`>` | Async function that executes the tool logic |
| `extras` | `{ annotations?: `[`ToolAnnotations`](#toolannotations)`; searchHint?: string; alwaysLoad?: boolean }` | Optional extras. `annotations` provides MCP behavioral hints to clients. `searchHint` is a one-line capability phrase shown in the deferred-tool list when [tool search](/docs/en/agent-sdk/tool-search) is active. `alwaysLoad: true` keeps this tool's full schema in the initial prompt instead of deferring it |

#### `ToolAnnotations`

Defined in `@modelcontextprotocol/sdk/types.js`. All fields are optional hints; clients should not rely on them for security decisions.

| Field | Type | Default | Description |
| :- | :- | :- | :- |
| `title` | `string` | `undefined` | Human-readable title for the tool |
| `readOnlyHint` | `boolean` | `false` | If `true`, the tool does not modify its environment |
| `destructiveHint` | `boolean` | `true` | If `true`, the tool may perform destructive updates. Set `destructiveHint: true` explicitly on any tool you mark [`always_ask`](#mcpservertoolpolicy), or the auto mode classifier can approve that tool's calls in place of your `canUseTool` callback. Leaving `destructiveHint` unset isn't enough, because Claude Code treats an unset `destructiveHint` as `false` when it handles `always_ask` calls, although the MCP specification's default is `true` |
| `idempotentHint` | `boolean` | `false` | If `true`, repeated calls with the same arguments have no additional effect (only meaningful when `readOnlyHint` is `false`) |
| `openWorldHint` | `boolean` | `true` | If `true`, the tool interacts with external entities (for example, web search). If `false`, the tool's domain is closed (for example, a memory tool) |

```typescript theme={null}
import { tool } from "@anthropic-ai/claude-agent-sdk";
import { z } from "zod";

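const searchTool = tool(
  "search",
  "Search the web",
  // Raw shape: one Zod schema per input parameter
  { query: z.string() },
  // The handler's arguments are typed from the shape above
  async ({ query }) => {
    return { content: [{ type: "text", text: `Results for: ${query}` }] };
  },
  // The tool changes nothing locally but reaches external systems
  { annotations: { readOnlyHint: true, openWorldHint: true } }
);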
```
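
The `destructiveHint` rule for `always_ask` tools is easy to miss, so you may want to check it in a test. In this sketch, `ToolPolicyEntry` and `findUnguardedAlwaysAskTools` are hypothetical names for your own record of each tool's policy and annotations.

```typescript
// Hypothetical record of one tool's policy and annotations in your application
type ToolPolicyEntry = {
  toolName: string;
  alwaysAsk: boolean;
  annotations?: { readOnlyHint?: boolean; destructiveHint?: boolean };
};

// Hypothetical helper: lists always_ask tools that lack an explicit destructiveHint: true
function findUnguardedAlwaysAskTools(tools: ToolPolicyEntry[]): string[] {
  return tools
    // Compare with true so that an unset hint is reported too
    .filter((entry) => entry.alwaysAsk && entry.annotations?.destructiveHint !== true)
    .map((entry) => entry.toolName);
}
```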

### `createSdkMcpServer()`

Creates an MCP server instance that runs in the same process as your application.

```typescript theme={null}
function createSdkMcpServer(options: {
  name: string;
  version?: string;
  instructions?: string;
  tools?: Array<SdkMcpToolDefinition<any>>;
  alwaysLoad?: boolean;
  timeout?: number;
}): McpSdkServerConfigWithInstance;
```

#### Parameters

| Parameter | Type | Description |
| :- | :- | :- |
| `options.name` | `string` | The name of the MCP server |
| `options.version` | `string` | Optional version string |
| `options.instructions` | `string` | Optional server instructions, returned from `initialize` and surfaced to the model as an MCP instructions block |
| `options.tools` | `Array<SdkMcpToolDefinition<any>>` | Optional array of tool definitions created with [`tool()`](#tool) |
| `options.alwaysLoad` | `boolean` | When `true`, this server's tools stay in the initial prompt instead of being deferred behind [tool search](/docs/en/agent-sdk/tool-search). Combines with per-tool `alwaysLoad` in [`tool()`](#tool) |
| `options.timeout` | `number` | Timeout in milliseconds for this server's tool calls. Claude Code applies it to this server in place of [`MCP_TOOL_TIMEOUT`](/docs/en/env-vars). Pass a whole number of at least 1000. Claude Code ignores other values. Requires TypeScript Agent SDK v0.3.248 or later |
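
Since Claude Code ignores an invalid `timeout`, validating the value first turns a silent fallback into a visible error. A minimal sketch; `checkedToolTimeout` is a hypothetical helper, not an SDK export.

```typescript
// Hypothetical helper: accepts only whole numbers of at least 1000 ms
function checkedToolTimeout(timeoutMs: number): number {
  if (!Number.isInteger(timeoutMs) || timeoutMs < 1000) {
    throw new RangeError(`timeout must be a whole number of at least 1000, got ${timeoutMs}`);
  }
  return timeoutMs;
}

console.log(checkedToolTimeout(30_000)); // 30000
```

For example, `createSdkMcpServer({ name: "search", tools: [searchTool], timeout: checkedToolTimeout(30_000) })` serves the `searchTool` from the [`tool()`](#tool) example with a 30-second limit per call.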

### `listSessions()`

Discovers and lists past sessions with light metadata. Filter by project directory or list sessions across all projects.

```typescript theme={null}
function listSessions(options?: ListSessionsOptions): Promise<SDKSessionInfo[]>;
```

#### Parameters

| Parameter | Type | Default | Description |
| :- | :- | :- | :- |
| `options.dir` | `string` | `undefined` | Directory to list sessions for. When omitted, returns sessions across all projects |
| `options.limit` | `number` | `undefined` | Maximum number of sessions to return |
| `options.includeWorktrees` | `boolean` | `true` | When `dir` is inside a git repository, include sessions from all worktree paths |

#### Return type: `SDKSessionInfo`

| Property | Type | Description |
| :- | :- | :- |
| `sessionId` | `string` | Unique session identifier (UUID) |
| `summary` | `string` | Display title: custom title, most recent prompt, auto-generated summary, or first prompt |
| `lastModified` | `number` | Last modified time in milliseconds since epoch |
| `fileSize` | `number \| undefined` | Session file size in bytes. Only populated for local JSONL storage |
| `customTitle` | `string \| undefined` | The session's custom title when one is set, for example with `--name`, `/rename`, a hook's `sessionTitle` output, or [`renameSession()`](#renamesession). Otherwise the AI-generated session title, if the session has one |
| `firstPrompt` | `string \| undefined` | First meaningful user prompt in the session |
| `gitBranch` | `string \| undefined` | Git branch at the end of the session |
| `cwd` | `string \| undefined` | Working directory for the session |
| `tag` | `string \| undefined` | User-set session tag (see [`tagSession()`](#tagsession)) |
| `createdAt` | `number \| undefined` | Creation time in milliseconds since epoch, from the first entry's timestamp |

#### Example

Print the 10 most recent sessions for a project. Results are sorted by `lastModified` descending, so the first item is the newest. Omit `dir` to search across all projects.

```typescript theme={null}
import { listSessions } from "@anthropic-ai/claude-agent-sdk";

const sessions = await listSessions({ dir: "/path/to/project", limit: 10 });

for (const session of sessions) {
  console.log(`${session.summary} (${session.sessionId})`);
}
```

### `getSessionMessages()`

Reads user and assistant messages from a past session transcript.

```typescript theme={null}
function getSessionMessages(
  sessionId: string,
  options?: GetSessionMessagesOptions
): Promise<SessionMessage[]>;
```

#### Parameters

| Parameter | Type | Default | Description |
| :- | :- | :- | :- |
| `sessionId` | `string` | required | Session UUID to read (see [`listSessions()`](#listsessions)) |
| `options.dir` | `string` | `undefined` | Project directory to find the session in. When omitted, searches all projects |
| `options.limit` | `number` | `undefined` | Maximum number of messages to return |
| `options.offset` | `number` | `undefined` | Number of messages to skip from the start |
| `options.includeSystemMessages` | `boolean` | `false` | When `true`, also return system messages such as compact boundaries alongside user and assistant messages |

#### Return type: `SessionMessage`

| Property | Type | Description |
| :- | :- | :- |
| `type` | `"user" \| "assistant" \| "system"` | Message role. `"system"` appears only when `options.includeSystemMessages` is `true` |
| `uuid` | `string` | Unique message identifier |
| `session_id` | `string` | Session this message belongs to |
| `message` | `unknown` | Raw message payload from the transcript |
| `parent_tool_use_id` | `string \| null` | For subagent messages, the `tool_use_id` of the `Agent` or `Skill` tool call that started the subagent. `null` for main-session messages and older sessions |
| `parent_agent_id` | `string \| null` | For messages from a [nested subagent](/docs/en/sub-agents#let-subagents-spawn-their-own-subagents), the `agentId` of the subagent that spawned it. `null` for main-session messages, messages from top-level subagents, and older sessions. Requires Claude Code v2.1.202 or later |

#### Example

Print the type and UUID of up to 20 messages from the most recent session in a project.

```typescript theme={null}
import { listSessions, getSessionMessages } from "@anthropic-ai/claude-agent-sdk";

const [latest] = await listSessions({ dir: "/path/to/project", limit: 1 });

if (latest) {
  const messages = await getSessionMessages(latest.sessionId, {
    dir: "/path/to/project",
    limit: 20
  });

  for (const msg of messages) {
    console.log(`[${msg.type}] ${msg.uuid}`);
  }
}
```
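
To process a long transcript in batches, combine `limit` and `offset`. The sketch below pages through a session until it receives a short page. `readAllMessages` and the page size are hypothetical, and the sketch assumes the transcript doesn't change while you read it.

```typescript
// Local type that mirrors the part of the getSessionMessages() signature used here
type GetMessages<M> = (
  sessionId: string,
  options?: { dir?: string; limit?: number; offset?: number }
) => Promise<M[]>;

// Hypothetical helper: yields every message, fetching pageSize messages at a time
async function* readAllMessages<M>(
  getMessages: GetMessages<M>,
  sessionId: string,
  pageSize = 50,
  dir?: string
): AsyncGenerator<M> {
  if (!Number.isInteger(pageSize) || pageSize < 1) {
    throw new RangeError("pageSize must be a positive whole number");
  }
  for (let offset = 0; ; offset += pageSize) {
    const page = await getMessages(sessionId, { dir, limit: pageSize, offset });
    yield* page;
    // A short or empty page means there are no more messages
    if (page.length < pageSize) {
      return;
    }
  }
}
```

Pass the SDK function as the first argument: `for await (const msg of readAllMessages(getSessionMessages, sessionId)) { ... }`.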

### `getSessionInfo()`

Reads metadata for a single session by ID without scanning the full project directory.

```typescript theme={null}
function getSessionInfo(
  sessionId: string,
  options?: GetSessionInfoOptions
): Promise<SDKSessionInfo | undefined>;
```

#### Parameters

| Parameter | Type | Default | Description |
| :- | :- | :- | :- |
| `sessionId` | `string` | required | UUID of the session to look up |
| `options.dir` | `string` | `undefined` | Project directory path. When omitted, searches all project directories |

Returns [`SDKSessionInfo`](#return-type-sdksessioninfo), or `undefined` if the session is not found.
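
A missing session resolves to `undefined`, so handle that case before reading any fields. A minimal sketch; `describeSession` and its output format are hypothetical.

```typescript
// Subset of the SDKSessionInfo fields used here
type SessionSummary = { summary: string; lastModified: number; tag?: string };
type GetInfo = (sessionId: string) => Promise<SessionSummary | undefined>;

// Hypothetical helper: builds a one-line label for a session
async function describeSession(getInfo: GetInfo, sessionId: string): Promise<string> {
  const info = await getInfo(sessionId);
  if (info === undefined) {
    return `Session ${sessionId} not found`;
  }
  const tag = info.tag ? ` [${info.tag}]` : "";
  // lastModified is in milliseconds since epoch, which Date accepts directly
  return `${info.summary}${tag}, last modified ${new Date(info.lastModified).toISOString()}`;
}
```

Call it as `await describeSession(getSessionInfo, sessionId)`.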

### `renameSession()`

Renames a session by appending a custom-title entry. Repeated calls are safe; the most recent title wins.

```typescript theme={null}
function renameSession(
  sessionId: string,
  title: string,
  options?: SessionMutationOptions
): Promise<void>;
```

#### Parameters

| Parameter | Type | Default | Description |
| :- | :- | :- | :- |
| `sessionId` | `string` | required | UUID of the session to rename |
| `title` | `string` | required | New title. Must be non-empty after trimming whitespace |
| `options.dir` | `string` | `undefined` | Project directory path. When omitted, searches all project directories |
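
When the title comes from user input, trim it and skip empty values before calling `renameSession()`. A minimal sketch; `renameIfValid` is a hypothetical helper.

```typescript
// Local type that mirrors the part of the renameSession() signature used here
type Rename = (sessionId: string, title: string) => Promise<void>;

// Hypothetical helper: returns false without renaming when the title is blank
async function renameIfValid(rename: Rename, sessionId: string, rawTitle: string): Promise<boolean> {
  const title = rawTitle.trim();
  if (title === "") {
    return false;
  }
  await rename(sessionId, title);
  return true;
}
```

Call it as `await renameIfValid(renameSession, sessionId, userInput)`.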

### `tagSession()`

Tags a session. Pass `null` to clear the tag. Repeated calls are safe; the most recent tag wins.

```typescript theme={null}
function tagSession(
  sessionId: string,
  tag: string | null,
  options?: SessionMutationOptions
): Promise<void>;
```

#### Parameters

| Parameter | Type | Default | Description |
| :- | :- | :- | :- |
| `sessionId` | `string` | required | UUID of the session to tag |
| `tag` | `string \| null` | required | Tag string, or `null` to clear |
| `options.dir` | `string` | `undefined` | Project directory path. When omitted, searches all project directories |
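
`tagSession()` pairs with [`getSessionInfo()`](#getsessioninfo) to toggle a tag: read the current value, then set the tag or clear it with `null`. A minimal sketch; `toggleTag` is a hypothetical helper.

```typescript
// Local types that mirror the parts of the SDK signatures used here
type TagApi = {
  getSessionInfo: (sessionId: string) => Promise<{ tag?: string } | undefined>;
  tagSession: (sessionId: string, tag: string | null) => Promise<void>;
};

// Hypothetical helper: clears the tag if it is already set, otherwise sets it
async function toggleTag(api: TagApi, sessionId: string, tag: string): Promise<string | null> {
  const info = await api.getSessionInfo(sessionId);
  if (info === undefined) {
    throw new Error(`Session ${sessionId} not found`);
  }
  const next = info.tag === tag ? null : tag;
  await api.tagSession(sessionId, next);
  return next;
}
```

Call it as `await toggleTag({ getSessionInfo, tagSession }, sessionId, "review")`. Because the most recent tag wins, setting a new tag replaces a different existing one.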

### `forkSession()`

Copies a session's transcript into a new session so you can take the conversation in another direction while the original stays unchanged. To branch from an earlier point in the conversation, pass `upToMessageId`.

```typescript theme={null}
function forkSession(
  sessionId: string,
  options?: ForkSessionOptions
): Promise<ForkSessionResult>;
```

#### Parameters

| Parameter | Type | Default | Description |
| :- | :- | :- | :- |
| `sessionId` | `string` | required | UUID of the session to fork |
| `options.dir` | `string` | `undefined` | Project directory path. When omitted, searches all project directories |
| `options.upToMessageId` | `string` | `undefined` | Copy the transcript up to and including the message with this `uuid`: a value from [`getSessionMessages()`](#getsessionmessages), or a `uuid` you set on a streamed [`SDKUserMessage`](#sdkusermessage). When omitted, copies the whole transcript |
| `options.title` | `string` | `undefined` | Title for the fork. When omitted, the SDK derives one from the original session, followed by `(fork)` |

Returns `{ sessionId }`, the new session's UUID. Pass it as [`resume`](#options) to continue the fork. The fork doesn't include the original session's [file checkpoints](/docs/en/agent-sdk/file-checkpointing), so you can't rewind it to a checkpoint captured before the fork.

`forkSession()` throws when:

* `sessionId` is not a UUID
* the session cannot be found, or has no messages
* `upToMessageId` matches no message in the transcript
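
To branch from an earlier point, look up the message's `uuid` with `getSessionMessages()` and pass it as `upToMessageId`. The sketch below selects the message by its position in the transcript; `forkAtIndex` is a hypothetical helper.

```typescript
// Local types that mirror the parts of the SDK signatures used here
type ForkApi = {
  getSessionMessages: (sessionId: string) => Promise<Array<{ uuid: string }>>;
  forkSession: (
    sessionId: string,
    options?: { upToMessageId?: string; title?: string }
  ) => Promise<{ sessionId: string }>;
};

// Hypothetical helper: forks up to and including the message at a zero-based index
async function forkAtIndex(api: ForkApi, sessionId: string, index: number): Promise<string> {
  const messages = await api.getSessionMessages(sessionId);
  const target = messages[index];
  if (target === undefined) {
    throw new RangeError(`Session has ${messages.length} messages; no message at index ${index}`);
  }
  const fork = await api.forkSession(sessionId, { upToMessageId: target.uuid });
  return fork.sessionId;
}
```

Call it as `await forkAtIndex({ getSessionMessages, forkSession }, sessionId, 3)`, then pass the returned ID as `resume` in the next `query()` call.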

### `resolveSettings()`

Resolves the effective Claude Code settings for a given directory using the same merge engine as the CLI, without spawning the Claude CLI. Use it to inspect what configuration a `query()` call would see before invoking one.

> [!NOTE]
>
> This function is alpha and its API may change before stabilization.

The snapshot differs from what a live `query()` session applies:

* **`policyHelper`**: `resolveSettings()` reads MDM sources, including macOS plist and Windows HKLM/HKCU, but doesn't execute the admin-configured `policyHelper` subprocess.
* **Server-managed settings**: `resolveSettings()` doesn't fetch [server-managed settings](/docs/en/server-managed-settings#fetch-and-caching-behavior). Pass them as `options.serverManagedSettings` to include them.
* **`defaultMode`**: the snapshot returns `permissions.defaultMode` as-is from every tier, so it can include the `'auto'` and `'bypassPermissions'` values from project and local settings, which [a live session ignores](/docs/en/permission-modes#which-mode-a-session-starts-in).

```typescript theme={null}
function resolveSettings(
  options?: ResolveSettingsOptions
): Promise<ResolvedSettings>;
```

#### Parameters

`resolveSettings()` accepts a single options object. All fields are optional.

| Parameter | Type | Default | Description |
| :- | :- | :- | :- |
| `options.cwd` | `string` | `process.cwd()` | Directory to resolve project and local settings relative to |
| `options.settingSources` | [`SettingSource`](#settingsource)`[]` | All sources | Which filesystem sources to load. Pass `[]` to skip user, project, and local settings. [Endpoint-managed policy](/docs/en/managed-settings#delivery-mechanisms) loads independently of this option |
| `options.managedSettings` | `Settings` | `undefined` | Policy-tier settings supplied by the embedding host. Follows the same rules as [`managedSettings` in `Options`](#options), except that `resolveSettings()` doesn't execute a configured [`policyHelper`](/docs/en/settings-reference#policyhelper), so the snapshot can include settings that a live session drops |
| `options.serverManagedSettings` | `Settings` | `undefined` | Server-managed settings payload from `/api/claude_code/settings`. Non-restrictive keys pass through unfiltered |
| `options.readRegistryPolicy` | `() => { hklm: string \| null; hkcu: string \| null } \| undefined` | `undefined` | On native Windows, a synchronous function that returns the string in the [policy registry value](/docs/en/managed-settings#delivery-mechanisms) named `Settings` from each hive, so the SDK doesn't start `reg.exe`. Return `null` for a hive with no value. If the function returns `undefined` or throws, the SDK starts `reg.exe`. Requires Agent SDK v0.3.345 or later |
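
`readRegistryPolicy` distinguishes `null` (the hive has no value) from `undefined` (let the SDK start `reg.exe`). The sketch below assumes your application fills a cache with the registry values by its own means; the cache and `createRegistryReader` are hypothetical.

```typescript
type RegistryPolicy = { hklm: string | null; hkcu: string | null };

// Hypothetical cache: a stored null means the hive was read and had no value
type RegistryCache = Map<"hklm" | "hkcu", string | null>;

// Hypothetical helper: returns a synchronous callback for readRegistryPolicy
function createRegistryReader(cache: RegistryCache): () => RegistryPolicy | undefined {
  return () => {
    const hklm = cache.get("hklm");
    const hkcu = cache.get("hkcu");
    // If either hive hasn't been read yet, return undefined so the SDK uses reg.exe
    if (hklm === undefined || hkcu === undefined) {
      return undefined;
    }
    return { hklm, hkcu };
  };
}
```

Pass the result as `resolveSettings({ readRegistryPolicy: createRegistryReader(cache) })`.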

#### Return type: `ResolvedSettings`

`resolveSettings()` returns an object describing the merged settings and the source that contributed each key.

| Property | Type | Description |
| :- | :- | :- |
| `effective` | `Settings` | Merged settings after applying all enabled sources in precedence order |
| `provenance` | `Partial<Record<keyof Settings, ProvenanceEntry>>` | For each top-level key in `effective`, which source supplied the value |
| `sources` | `Array<{ source, settings, path?, policyOrigin? }>` | Per-source raw settings, ordered from lowest to highest precedence |

#### Example

The example below resolves settings for a project directory and prints the source that controls the cleanup period. On a machine where no settings file sets `cleanupPeriodDays`, both printed lines show `undefined` for the value, which is the expected output rather than an error.

```typescript theme={null}
import { resolveSettings } from "@anthropic-ai/claude-agent-sdk";

const { effective, provenance } = await resolveSettings({
  cwd: "/path/to/project",
  settingSources: ["user", "project", "local"],
});

console.log(`Cleanup period: ${effective.cleanupPeriodDays} days`);
console.log(`Set by: ${provenance.cleanupPeriodDays?.source}`);
```

### `matchDeniedModels()`

Reports which of `models` a [`deniedModels`](/docs/en/settings-reference#deniedmodels) list blocks. `denied` holds one Boolean per model, `true` when an entry blocks it. `warnings` flags ignored input and entries that block more or less than they appear to. A `false` doesn't mean the model is allowed, because Claude Code also checks aliases and model overrides. This function is alpha and requires Agent SDK v0.3.323 or later.

```typescript theme={null}
function matchDeniedModels(
  models: readonly string[],
  deniedModels: readonly string[] | undefined
): Promise<{ denied: boolean[]; warnings: string[] }>;
```
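
To act on the result, pair each Boolean with its model. This sketch assumes `denied` is in the same order as `models`; `partitionModels` and the model names are hypothetical.

```typescript
// Hypothetical helper. Assumption: denied[i] corresponds to models[i].
function partitionModels(models: readonly string[], denied: boolean[]) {
  return {
    blocked: models.filter((_, i) => denied[i]),
    // Not the same as allowed: Claude Code also checks aliases and model overrides
    notMatched: models.filter((_, i) => !denied[i]),
  };
}

// Placeholder model names for illustration
const result = partitionModels(["model-a", "model-b"], [true, false]);
console.log(result.blocked.join(","), result.notMatched.join(",")); // model-a model-b
```

Get `denied` from `const { denied, warnings } = await matchDeniedModels(models, deniedModels)`, and surface `warnings` to whoever maintains the list.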

### Alpha functions for session forks, Remote Control, and usage stats

The following alpha functions require Agent SDK v0.3.354 or later:

| Function | Description |
| :- | :- |
| `copyTranscriptForFork()` | Copies a session's transcript for a [fork](/docs/en/agent-sdk/sessions#fork-to-explore-alternatives) into a writable stream that your application passes in. Use it in place of [`forkSession()`](#forksession) to keep each message's UUID |
| `copySubagentsForFork()` | Copies subagent transcripts from a session to its fork |
| `loadRemoteControlHost()` | Returns functions for serving local folders over [Remote Control](/docs/en/remote-control) from your application |
| `readUsageStats()` | Counts sessions, messages, and tokens from local transcripts the way the [`/stats`](/docs/en/commands#all-commands) command does |

## Types

### `Options`

Configuration object for the `query()` function.
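
As a starting point, the sketch below combines a few properties from the following table, including the spread that keeps inherited variables when you set `env`. `buildOptions`, the app name `my-app`, and the tool choices are assumptions for illustration.

```typescript
type Env = Record<string, string | undefined>;

// Hypothetical helper: returns a small subset of Options
function buildOptions(inheritedEnv: Env, cwd: string) {
  // env replaces the subprocess environment, so copy inherited values such as PATH
  const env: Env = { ...inheritedEnv, CLAUDE_AGENT_SDK_CLIENT_APP: "my-app" };
  return {
    cwd,
    env,
    // Keep a reference to this controller to cancel the query with abort()
    abortController: new AbortController(),
    // Auto-approves Read; other tools stay available
    allowedTools: ["Read"],
    // Scoped rule: Bash stays available, but matching calls are denied
    disallowedTools: ["Bash(rm *)"],
  };
}
```

Use it as `query({ prompt, options: buildOptions(process.env, "/path/to/project") })`.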

| Property | Type | Default | Description |
| :- | :- | :- | :- |
| `abortController` | `AbortController` | `new AbortController()` | Controller for cancelling operations |
| `additionalDirectories` | `string[]` | `[]` | Additional directories Claude can access. The SDK passes each entry to Claude Code as `--add-dir`, so with the `project` setting source Claude Code also [loads the directory's skills, commands, and subagents](/docs/en/permissions#additional-directories-grant-file-access-not-configuration) |
| `agent` | `string` | `undefined` | Agent name for the main thread. The agent must be defined in the `agents` option or in settings |
| `agents` | `Record<string, `[`AgentDefinition`](#agentdefinition)`>` | `undefined` | Programmatically define subagents |
| `agentProgressSummaries` | `boolean` | `false` | When `true`, generate one-line progress summaries for subagents and forward them on [`task_progress`](#sdktaskprogressmessage) events via the `summary` field. Applies to foreground and background subagents |
| `allowDangerouslySkipPermissions` | `boolean` | `false` | Required to switch a session that started in another permission mode to `bypassPermissions` mode through `setPermissionMode()`. See [plan mode](/docs/en/agent-sdk/permissions#plan-mode-plan) for how it interacts with `permissionMode: 'plan'` |
| `allowedTools` | `string[]` | `[]` | Tools to auto-approve, apart from the [calls that still need approval](/docs/en/agent-sdk/permissions#calls-an-allow-rule-never-approves). Claude can still call the session's other tools, so use the `disallowedTools` option to block one. If you name one of the [task-tracking tools](/docs/en/agent-sdk/todo-tracking#model-availability) here, Claude Code also opts the session in |
| `askWhenAutoModeCannotCheck` | `boolean` | `false` | Set to `true` to route tool calls to your `canUseTool` callback, instead of denying them, when [auto mode](/docs/en/permission-modes#eliminate-prompts-with-auto-mode)'s safety check isn't available. Claude Code still denies some calls itself, such as when the check times out, and denies all such calls if the session loads any custom [auto mode block rule](/docs/en/auto-mode-config#override-the-block-and-allow-rules). Set this option only when a person answers the callback, because an allowed call runs unchecked. Requires Agent SDK v0.3.339 or later |
| `betas` | [`SdkBeta`](#sdkbeta)`[]` | `[]` | Enable beta features |
| `canUseTool` | [`CanUseTool`](#canusetool) | `undefined` | Custom permission function, invoked only when the [permission flow](/docs/en/agent-sdk/permissions#how-permissions-are-evaluated) falls through to a prompt. Not invoked for calls auto-approved by `allowedTools`, allow rules, or `permissionMode`. An allow rule doesn't pre-approve the [actions no mode auto-approves](/docs/en/permission-modes#actions-no-mode-auto-approves). See [`CanUseTool`](#canusetool) for details |
| `continue` | `boolean` | `false` | Continue the most recent conversation |
| `cwd` | `string` | `process.cwd()` | Current working directory |
| `debug` | `boolean` | `false` | Enable debug mode for the Claude Code process |
| `debugFile` | `string` | `undefined` | Write debug logs to a specific file path. Implicitly enables debug mode |
| `disallowedTools` | `string[]` | `[]` | Tools to deny. A bare name such as `"Bash"` removes the tool from Claude's context. A scoped rule such as `"Bash(rm *)"` leaves the tool available and denies matching calls in every permission mode, including `bypassPermissions`, for the command [as written](/docs/en/permissions#bash-rule-limits). See [Permissions](/docs/en/agent-sdk/permissions#allow-and-deny-rules) |
| `effort` | `'low' \| 'medium' \| 'high' \| 'xhigh' \| 'max'` | `undefined` | Controls how much effort Claude puts into its response. Works with adaptive thinking to guide thinking depth. See [adjust the effort level](/docs/en/model-config#adjust-effort-level) |
| `enableFileCheckpointing` | `boolean` | `false` | Enable file change tracking for rewinding. See [File checkpointing](/docs/en/agent-sdk/file-checkpointing) |
| `env` | `Record<string, string \| undefined>` | `process.env` | Environment variables. When set, this replaces the subprocess environment instead of merging with `process.env`, so pass `{ ...process.env, YOUR_VAR: 'value' }` to keep inherited variables like `PATH`. See [Handle slow or stalled API responses](#handle-slow-or-stalled-api-responses) for an example of this pattern, and [Environment variables](/docs/en/env-vars) for variables the underlying CLI reads. A settings file's [`env` block](/docs/en/settings-reference#env) can override your values; see [`settingSources`](#settingsource). Set `CLAUDE_AGENT_SDK_CLIENT_APP` to identify your app in the User-Agent header |
| `executable` | `'bun' \| 'deno' \| 'node'` | Auto-detected | JavaScript runtime to use |
| `executableArgs` | `string[]` | `[]` | Arguments to pass to the executable |
| `extraArgs` | `Record<string, string \| null>` | `{}` | Additional command-line arguments to pass to Claude Code. Use `null` as the value for a flag that takes no value |
| `fallbackModel` | `string` | `undefined` | Model to use if the primary model fails. Accepts a comma-separated list. For the order and the cap, see [Fallback model chains](/docs/en/model-config#fallback-model-chains). For guidance, see [Choose a model](/docs/en/agent-sdk/configuration#choose-a-model) |
| `forkSession` | `boolean` | `false` | When resuming with `resume`, fork to a new session ID instead of continuing the original session |
| `forwardSubagentText` | `boolean` | `false` | Forward subagent text and thinking blocks as assistant and user messages with `parent_tool_use_id` set, so consumers can render a nested transcript. Without this option, Claude Code omits the text and thinking blocks of a subagent that runs in the [foreground](/docs/en/sub-agents#run-subagents-in-foreground-or-background). For nested subagents, skills with `context: fork`, and the Claude Code version each needs, see [Follow subagent messages](/docs/en/headless#follow-subagent-messages) |
| `hooks` | `Partial<Record<`[`HookEvent`](#hookevent)`, `[`HookCallbackMatcher`](#hookcallbackmatcher)`[]>>` | `{}` | Hook callbacks for events |
| `includeHookEvents` | `boolean` | `false` | Include hook lifecycle events in the message stream as [`SDKHookStartedMessage`](#sdkhookstartedmessage), [`SDKHookProgressMessage`](#sdkhookprogressmessage), and [`SDKHookResponseMessage`](#sdkhookresponsemessage). Lifecycle events for `SessionStart` and `Setup` hooks are always included and don't need this option. Some hook events, such as `Notification`, `SessionEnd`, `PreCompact`, and `PostCompact`, never produce an `SDKHookStartedMessage`, even with this option. For those events, Claude Code still emits an `SDKHookProgressMessage` while a command hook that runs for more than a second produces output, and emits an `SDKHookResponseMessage` only when a hook [that runs in the background](/docs/en/hooks#run-hooks-in-the-background) finishes |
| `includePartialMessages` | `boolean` | `false` | Include partial message events in the message stream as [stream events](#sdkpartialassistantmessage) |
| `loadTimeoutMs` | `number` | `60000` | *Alpha.* Timeout in milliseconds for each `sessionStore.load()` and `sessionStore.listSubkeys()` call during resume materialization. If the adapter doesn't settle within this window, the query fails instead of hanging. Ignored when `sessionStore` is not set |
| `managedSettings` | `Settings` | `undefined` | Policy-tier settings your host process supplies to the spawned session. On machines with admin-deployed managed settings, Claude Code ignores these unless the admin's highest-priority managed source sets `parentSettingsBehavior: 'merge'`, and never merges them while a [`policyHelper`](/docs/en/settings-reference#policyhelper) supplies managed settings. Merged values pass through a restrictive-only filter; [Restrict parent settings](/docs/en/claude-apps-gateway#restrict-parent-settings) covers what the filter admits and the `allowManaged*Only` locks. A host that sets [`CLAUDE_CODE_PROVIDER_MANAGED_BY_HOST`](/docs/en/env-vars) has three keys read straight from this payload instead: its [model configuration](/docs/en/model-config#restrict-model-selection) on Claude Code v2.1.222 or later, [`modelPricing`](/docs/en/settings-reference#modelpricing) when no managed source sets it on v2.1.246 or later, and its `ENABLE_TOOL_SEARCH` env entry on v2.1.247 or later |
| `maxBudgetUsd` | `number` | `undefined` | Stop the query when the client-side cost estimate reaches this USD value. The estimate can exceed this value, so [leave headroom](/docs/en/agent-sdk/agent-loop#budget-headroom). Counts only the call's own spend; totals restored from a resumed session don't count. For accuracy caveats and reset behavior, see [Track cost and usage](/docs/en/agent-sdk/cost-tracking) |
| `maxThinkingTokens` | `number` | `undefined` | *Deprecated:* Use `thinking` instead. Maximum number of tokens for the thinking process |
| `maxTurns` | `number` | `undefined` | Maximum agentic [turns](/docs/en/agent-sdk/agent-loop#turns-and-messages) |
| `mcpServers` | `Record<string, `[`McpServerConfig`](#mcpserverconfig)`>` | `{}` | MCP server configurations |
| `model` | `string` | Default from CLI | Claude model alias or full model name. See [accepted values and provider-specific IDs](/docs/en/model-config#available-models) |
| `onElicitation` | `(request: ElicitationRequest, options: { signal: AbortSignal }) => Promise<ElicitationResult>` | `undefined` | Callback for handling MCP elicitation requests. Called when an MCP server requests user input and no hook handles it first. When not provided, unhandled elicitation requests are declined automatically |
| `outputFormat` | `{ type: 'json_schema', schema: JSONSchema }` | `undefined` | Define the output format for agent results. See [Structured outputs](/docs/en/agent-sdk/structured-outputs) for details |
| `outputStyle` | `string` | `undefined` | Not an `Options` field. Set `outputStyle` in the inline [`settings`](/docs/en/settings) object or a settings file instead. See [Activate an output style](/docs/en/agent-sdk/modifying-system-prompts#activate-an-output-style) |
| `pathToClaudeCodeExecutable` | `string` | Auto-resolved from bundled native binary | Path to the Claude Code executable. Only needed if optional dependencies were skipped during install, your platform isn't in the supported set, or you [compile to a single executable](#compile-to-a-single-executable) |
| `permissionMode` | [`PermissionMode`](#permissionmode) | `undefined` | Permission mode for the session. If you omit it and nothing else sets a permission mode, such as a [`permissions.defaultMode`](/docs/en/settings-reference#permissions-defaultmode) setting, the session starts in `default`. See [Permission modes](/docs/en/agent-sdk/permissions#permission-modes) |
| `permissionPromptToolName` | `string` | `undefined` | MCP tool name for permission prompts |
| `permissionPrompts` | `'host' \| 'none'` | `'host'` | Who answers permission prompts: `'host'` routes them to your [`canUseTool`](#canusetool) callback or the `permissionPromptToolName` tool, and `'none'` [denies the calls that would have prompted](/docs/en/agent-sdk/permissions#how-permissions-are-evaluated). Requires Claude Code v2.1.259 or later |
| `persistSession` | `boolean` | `true` | When `false`, Claude Code skips writing a transcript to disk, so you can't resume the session later. Some session files are [still saved to disk](/docs/en/claude-directory#plaintext-storage) |
| `planModeInstructions` | `string` | `undefined` | Custom workflow instructions for plan mode. When `permissionMode` is `'plan'`, this string replaces the default plan-mode workflow body. The CLI adds its plan-mode preamble and a footer that tells Claude how to hand over the plan |
| `plugins` | [`SdkPluginConfig`](#sdkpluginconfig)`[]` | `[]` | Load custom plugins from local paths. See [Plugins](/docs/en/agent-sdk/plugins) for details |
| `projectConfigRoot` | `string` | `undefined` | Absolute path of the trusted checkout that `cwd` is a worktree of. Claude Code reads project settings, `.mcp.json`, and the project's `.claude/` commands, agents, skills, workflows, routines, and output styles from this directory instead of `cwd`, and sets `CLAUDE_PROJECT_DIR` to it. Hooks, helper scripts such as `apiKeyHelper`, and stdio MCP servers start with this directory as their working directory. `CLAUDE.md` files and `.claude/rules/` still load from `cwd`. Requires Claude Code v2.1.275 or later |
| `promptSuggestions` | `boolean` | `false` | Enable prompt suggestions. After a turn, Claude Code emits a `prompt_suggestion` message carrying a predicted next user prompt. Claude Code generates no suggestion for some turns, such as while your account is close to or at its usage limit. See [When Claude Code skips suggestions](/docs/en/interactive-mode#when-claude-code-skips-suggestions) |
| `resume` | `string` | `undefined` | Session ID to resume |
| `resumeDropsTurn` | `string` | `undefined` | With `resumeSessionAt`: the prompt UUID of the turn the truncating resume intends to discard. Claude Code refuses the resume when the discarded range contains anything not attributable to that turn, such as absorbed queued messages or task notifications, and names the `--resume-drops-turn` flag in the rejection message. Only the Agent SDK and print-mode resumes read the pair. Requires Claude Code v2.1.223 or later |
| `resumeSessionAt` | `string` | `undefined` | Resume the session at a specific message UUID |
| `sandbox` | [`SandboxSettings`](#sandboxsettings) | `undefined` | Configure sandbox behavior programmatically. See [Sandbox settings](#sandboxsettings) for details |
| `sessionId` | `string` | Auto-generated | Use a specific UUID for the session instead of auto-generating one |
| `sessionStore` | [`SessionStore`](/docs/en/agent-sdk/session-storage#the-sessionstore-interface) | `undefined` | Mirror session transcripts to an external backend so another host can resume them. See [Persist sessions to external storage](/docs/en/agent-sdk/session-storage) |
| `sessionStoreFlush` | `'batched' \| 'eager'` | `'batched'` | *Alpha.* Flush mode for `sessionStore`. Ignored when `sessionStore` is not set |
| `settings` | `string \| Settings` | `undefined` | Inline [settings](/docs/en/settings) object, a settings file path, or an inline JSON string. Populates the flag-settings layer in the [precedence order](/docs/en/settings#settings-precedence). Change at runtime with [`applyFlagSettings()`](#applyflagsettings) |
| `settingsDelivery` | `'argv' \| 'initialize'` | `'argv'` | How the inline `settings` and `sandbox` options reach Claude Code. The `'argv'` value passes them as a command-line argument, and `'initialize'` sends them over stdin. Requires Agent SDK v0.3.345 or later. The `'initialize'` value also requires Claude Code v2.1.327 or later |
| `settingSources` | [`SettingSource`](#settingsource)`[]` | CLI defaults (all sources) | Control which filesystem settings to load. Pass `[]` to disable user, project, and local settings. [Endpoint-managed policy](/docs/en/managed-settings#delivery-mechanisms) loads regardless; server-managed settings are fetched when the session authenticates with an organization credential on an [eligible configuration](/docs/en/server-managed-settings#platform-availability). See [Use Claude Code features](/docs/en/agent-sdk/claude-code-features#what-settingsources-does-not-control) |
| `skills` | `string[] \| 'all'` | `undefined` | Limits the main agent's skills. Pass `'all'` to enable every discovered skill, or a list of skill names. Pass exact names only. On Agent SDK v0.3.221 or later, the SDK rejects malformed and wildcard-form names with an error before starting the Claude Code process. If you also pass `tools`, include `'Skill'` in that list. See [Skills](/docs/en/agent-sdk/skills) |
| `spawnClaudeCodeProcess` | `(options: SpawnOptions) => SpawnedProcess` | `undefined` | Custom function to spawn the Claude Code process. Use to run Claude Code in VMs, containers, or remote environments |
| `stderr` | `(data: string) => void` | `undefined` | Callback for stderr output |
| `strictMcpConfig` | `boolean` | `false` | Use the MCP servers passed in `mcpServers` and ignore project `.mcp.json`, user settings, plugin-provided MCP servers, and [claude.ai connectors](/docs/en/mcp#use-mcp-servers-from-claude-ai) |
| `systemPrompt` | `string \| string[] \| { type: 'custom'; prompt: string \| string[]; snapshot?: boolean } \| { type: 'preset'; preset: 'claude_code'; append?: string; excludeDynamicSections?: boolean; snapshot?: boolean }` | `undefined` (minimal prompt) | System prompt configuration. Pass a string for a custom prompt, or `{ type: 'preset', preset: 'claude_code' }` to use Claude Code's system prompt. Pass an array of strings with the exported `SYSTEM_PROMPT_DYNAMIC_BOUNDARY` constant between the static and per-request parts to [cache the static part of a custom prompt](/docs/en/agent-sdk/modifying-system-prompts#cache-the-static-part-of-a-custom-prompt). When using the preset object form, add `append` to extend it with additional instructions, and set `excludeDynamicSections: true` to move per-session context into the first user message for [better prompt-cache reuse across machines](/docs/en/agent-sdk/modifying-system-prompts#improve-prompt-caching-across-users-and-machines). Set `snapshot: false` to rebuild the prompt on every request instead of [reusing the prompt the session recorded on its first request](/docs/en/agent-sdk/modifying-system-prompts#change-the-prompt-of-an-existing-session). To set `snapshot` on a custom prompt, pass the `{ type: 'custom', prompt }` form. The `{ type: 'custom' }` form and the `snapshot` field require TypeScript Agent SDK v0.3.257 or later |
| `taskBudget` | `{ total: number }` | `undefined` | *Alpha.* API-side task budget in tokens. When set, the model is told its remaining token budget so it can pace tool use and wrap up before the limit |
| `thinking` | [`ThinkingConfig`](#thinkingconfig) | `{ type: 'adaptive' }` for supported models | Controls Claude's thinking behavior. See [`ThinkingConfig`](#thinkingconfig) for options |
| `title` | `string` | `undefined` | Display title for the session. When resuming via `resume` or `continue`, the resumed session's persisted title takes precedence; use [`renameSession()`](#renamesession) to retitle an existing session |
| `toolAliases` | `Record<string, string>` | `undefined` | Map built-in tool names to MCP tool names so Claude calls your MCP implementation in place of the built-in. For example, `{ Bash: 'mcp__workspace__bash' }` |
| `toolConfig` | [`ToolConfig`](#toolconfig) | `undefined` | Configuration for built-in tool behavior. See [`ToolConfig`](#toolconfig) for details |
| `tools` | `string[] \| { type: 'preset'; preset: 'claude_code' }` | `undefined` | Tool configuration. Pass an array of tool names or use the preset to get Claude Code's default tools |
| `verbatimPrompts` | `boolean` | `false` | Deliver every prompt as written. The SDK sends each user message with `client_composed: true`. See [`client_composed`](#sdkusermessage) for what Claude Code skips on those messages. Use this option when your prompt text includes content the end user didn't type. For per-turn control, leave it off and set `client_composed` on individual streamed messages instead. Requires TypeScript Agent SDK v0.3.280 or later and Claude Code v2.1.248 or later; the Claude Code version bundled with those SDK versions satisfies the Claude Code requirement |
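
The following is a minimal sketch of how several options from the table combine for a bounded run, and how `resume` and `forkSession` branch an earlier session. `RunOptions` is a narrowed local stand-in for `Options`, and the helper names, tool lists, limits, and appended prompt text are hypothetical choices rather than recommended values.

```typescript theme={null}
// Hypothetical, narrowed stand-in for the Options fields used here.
type RunOptions = {
  allowedTools?: string[];
  disallowedTools?: string[];
  maxTurns?: number;
  maxBudgetUsd?: number;
  settingSources?: ("user" | "project" | "local")[];
  systemPrompt?: { type: "preset"; preset: "claude_code"; append?: string };
  resume?: string;
  forkSession?: boolean;
};

// Hypothetical helper: options for a bounded review run. Values are examples.
function reviewOptions(): RunOptions {
  return {
    // Auto-approves these tools; it doesn't block the session's other tools.
    allowedTools: ["Read", "Grep"],
    // A scoped rule keeps Bash available but denies matching calls.
    disallowedTools: ["Bash(rm *)"],
    maxTurns: 10,
    // The estimate can exceed this value, so set it below your hard limit.
    maxBudgetUsd: 2,
    // Skip user, project, and local settings files.
    settingSources: [],
    systemPrompt: {
      type: "preset",
      preset: "claude_code",
      append: "Report findings without editing files.",
    },
  };
}

// Hypothetical helper: resume into a new session ID, leaving `base` unchanged.
function forkFrom(sessionId: string, base: RunOptions): RunOptions {
  return { ...base, resume: sessionId, forkSession: true };
}
```

Pass either result as the `options` field of `query()`. To remove a tool from Claude's context entirely, list its bare name, such as `"Bash"`, in `disallowedTools`.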

#### Handle slow or stalled API responses

The CLI subprocess reads several environment variables that control API timeouts and stall detection. Pass them through the `env` option:

```typescript theme={null}
import { query } from "@anthropic-ai/claude-agent-sdk";

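const result = query({
  prompt: "Analyze this code",
  options: {
    env: {
      // `env` replaces the subprocess environment, so keep inherited variables.
      ...process.env,
      API_TIMEOUT_MS: "120000", // 2 minutes per attempt to receive response headers
      CLAUDE_CODE_MAX_RETRIES: "2",
      CLAUDE_ASYNC_AGENT_STALL_TIMEOUT_MS: "120000", // 2 minutes without a subagent stream event
    },
  },
});

// Iterate the query to receive its messages.
for await (const message of result) {
  console.log(message.type);
}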
```

* [`API_TIMEOUT_MS`](/docs/en/env-vars): how long each request attempt can wait for response headers, in milliseconds. It doesn't limit how long a streaming response runs after the headers arrive. Default `600000`. Applies to the main loop and all subagents.
* `CLAUDE_CODE_MAX_RETRIES`: maximum API retries. Default `10`, capped at `15`. Each retry gets its own `API_TIMEOUT_MS` window.

  For unattended runs that need to wait through longer outages, set [`CLAUDE_CODE_RETRY_WATCHDOG=1`](/docs/en/errors#tune-retry-behavior) to keep retrying transient capacity errors. With `CLAUDE_CODE_RETRY_WATCHDOG` set on v2.1.199 or later, the cap doesn't apply, and the default for other transient errors is `300`.
* `CLAUDE_ASYNC_AGENT_STALL_TIMEOUT_MS`: stall watchdog for subagents. While the stream watchdog is on, the default is `CLAUDE_STREAM_IDLE_TIMEOUT_MS` plus 5 minutes, which comes to `600000` unless you raise that variable. With the stream watchdog off, the default is `600000`. Before v2.1.257, the default was always `600000`.

  The timer resets on each stream event. On a stall, Claude Code aborts the subagent and reports the stall to the parent. For a background subagent, it also marks the task failed and attaches any partial result.
* `CLAUDE_ENABLE_STREAM_WATCHDOG` with `CLAUDE_STREAM_IDLE_TIMEOUT_MS`: stream watchdog that aborts the request when headers have arrived but the response body stops streaming. The watchdog is on by default for all providers; set `CLAUDE_ENABLE_STREAM_WATCHDOG=0` to disable it. `CLAUDE_STREAM_IDLE_TIMEOUT_MS` defaults to `300000`, which is also its minimum; lower values are raised to it. What Claude Code does after the abort depends on how far the response had progressed; see [Automatic retries](/docs/en/errors#automatic-retries).

  A gateway behind `ANTHROPIC_BASE_URL` can hold a response open with keep-alive pings. While the watchdog waits out such a response, a host that sets `includePartialMessages` keeps receiving `ping` [stream events](#sdkpartialassistantmessage). Treat those frames as a sign of liveness rather than timing the session out on silence. Before v2.1.257, the frames stopped 5 minutes after the last real stream event.
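
To size a host-side deadline, it can help to work the defaults above through in code. This sketch isn't Claude Code's own logic. It assumes v2.1.257 or later, `CLAUDE_CODE_RETRY_WATCHDOG` unset, retries counted on top of the first attempt, no allowance for delays between retries, and the clamped idle value feeding the stall default. The function names are hypothetical.

```typescript theme={null}
type Env = Record<string, string | undefined>;

const FIVE_MINUTES_MS = 300_000;

// Hypothetical helper: subagent stall timeout implied by the variables above.
function stallTimeoutMs(env: Env): number {
  const explicit = env.CLAUDE_ASYNC_AGENT_STALL_TIMEOUT_MS;
  if (explicit !== undefined) return Number(explicit);
  if (env.CLAUDE_ENABLE_STREAM_WATCHDOG === "0") return 600_000;
  // Assumption: the default builds on the idle timeout after clamping.
  const idle = Math.max(
    FIVE_MINUTES_MS,
    Number(env.CLAUDE_STREAM_IDLE_TIMEOUT_MS ?? FIVE_MINUTES_MS),
  );
  return idle + FIVE_MINUTES_MS;
}

// Hypothetical helper: total time spent waiting for headers if every attempt
// times out. Assumption: attempts = 1 + retries; delays between retries ignored.
function headerWaitCeilingMs(env: Env): number {
  const retries = Math.min(15, Number(env.CLAUDE_CODE_MAX_RETRIES ?? 10));
  const perAttempt = Number(env.API_TIMEOUT_MS ?? 600_000);
  return (retries + 1) * perAttempt;
}

console.log(stallTimeoutMs({})); // 600000
console.log(
  headerWaitCeilingMs({ API_TIMEOUT_MS: "120000", CLAUDE_CODE_MAX_RETRIES: "2" }),
); // 360000
```

The header figure covers only the wait before a response starts, since `API_TIMEOUT_MS` doesn't limit streaming time.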

### `Query` object

Interface returned by the `query()` function.

```typescript theme={null}
interface Query extends AsyncGenerator<SDKMessage, void> {
  interrupt(): Promise<SDKControlInterruptResponse | undefined>;
  rewindFiles(
    userMessageId: string,
    options?: { dryRun?: boolean }
  ): Promise<RewindFilesResult>;
  setPermissionMode(mode: PermissionMode): Promise<void>;
  setModel(model?: string): Promise<void>;
  setMaxThinkingTokens(maxThinkingTokens: number | null): Promise<void>;
  applyFlagSettings(settings: {
    [K in keyof Settings]?: K extends 'effortLevel'
      ? 'low' | 'medium' | 'high' | 'xhigh' | 'max' | null
      : Settings[K] | null;
  }): Promise<void>;
  updateSettings(
    source: 'localSettings' | 'userSettings',
    settings: Record<string, unknown>,
  ): Promise<void>;
  initializationResult(): Promise<SDKControlInitializeResponse>;
  reinitialize(): Promise<SDKControlInitializeResponse>;
  supportedCommands(): Promise<SlashCommand[]>;
  supportedModels(): Promise<ModelInfo[]>;
  supportedAgents(): Promise<AgentInfo[]>;
  mcpServerStatus(): Promise<McpServerStatus[]>;
  getContextUsage(opts?: {
    detail?: 'summary' | 'full';
  }): Promise<SDKControlGetContextUsageResponse>;
  readFile(
    path: string,
    options?: { maxBytes?: number; encoding?: 'utf-8' | 'base64' }
  ): Promise<SDKControlReadFileResponse | null>;
  reloadPlugins(options?: {
    holdOnCacheImpact?: boolean;
    addPlugins?: SdkPluginConfig[];
  }): Promise<SDKControlReloadPluginsResponse>;
  reloadSkills(): Promise<SDKControlReloadSkillsResponse>;
  reloadOutputStyles(): Promise<SDKControlReloadOutputStylesResponse>;
  seedReadState(path: string, mtime: number): Promise<void>;
  accountInfo(): Promise<AccountInfo>;
  reconnectMcpServer(serverName: string): Promise<void>;
  toggleMcpServer(serverName: string, enabled: boolean): Promise<void>;
  setMcpServers(servers: Record<string, McpServerConfig>): Promise<McpSetServersResult>;
  setMcpPermissionModeOverride(
    serverName: string,
    mode: 'default' | 'auto' | null
  ): Promise<{ warning?: string }>;
  readMcpResource(serverName: string, uri: string): Promise<SDKControlMcpReadResourceResponse>;
  streamInput(stream: AsyncIterable<SDKUserMessage>): Promise<void>;
  stopTask(taskId: string): Promise<void>;
  backgroundTasks(toolUseId?: string): Promise<boolean>;
  close(): void;
}
```
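
A `Query` is both an async generator of messages and a handle with control methods, so one object can serve both roles. This minimal sketch iterates the messages and calls `close()` after a period of silence. The `ClosableStream` type and `consumeWithIdleLimit` helper are hypothetical. `close()` forcefully ends the query and terminates the underlying process.

```typescript theme={null}
// Hypothetical, narrowed stand-in for the parts of Query used here.
type ClosableStream<M> = AsyncIterable<M> & { close(): void };

// Hypothetical helper: closes the query if no message arrives within idleMs.
async function consumeWithIdleLimit<M>(
  q: ClosableStream<M>,
  idleMs: number,
  onMessage: (message: M) => void,
): Promise<"done" | "idle"> {
  let timedOut = false;
  let timer: ReturnType<typeof setTimeout> | undefined;

  const arm = () => {
    clearTimeout(timer);
    timer = setTimeout(() => {
      timedOut = true;
      q.close(); // Forcefully ends the query and cleans up all resources.
    }, idleMs);
  };

  arm();
  try {
    for await (const message of q) {
      arm(); // Any message, including a ping stream event, restarts the timer.
      onMessage(message);
    }
  } catch (error) {
    // Suppress errors only once the idle timer has closed the query.
    if (!timedOut) throw error;
  } finally {
    clearTimeout(timer);
  }
  return timedOut ? "idle" : "done";
}
```

Pass the object that `query()` returns as `q`. Keep `idleMs` longer than the slowest tool call you expect.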

#### Methods

| Method | Description |
| :- | :- |
| `interrupt()` | Interrupts the query. Only available in streaming input mode. When the CLI advertises the `interrupt_receipt_v1` capability in [`SDKSystemMessage.capabilities`](#sdksystemmessage), resolves with an [`SDKControlInterruptResponse`](#sdkcontrolinterruptresponse) listing the messages that were pending when the interrupt arrived. Resolves `undefined` on CLIs before v2.1.205 |
| `rewindFiles(userMessageId, options?)` | Restores files to their state at the specified user message. Pass `{ dryRun: true }` to preview changes. Requires `enableFileCheckpointing: true`. See [File checkpointing](/docs/en/agent-sdk/file-checkpointing) |
| `setPermissionMode(mode)` | Changes the permission mode (only available in streaming input mode) |
| `setModel(model?)` | Changes the model (only available in streaming input mode). Passing `undefined` or the string `"default"` resets to [Claude Code's default model](/docs/en/model-config). A session in `auto` mode [changes to `default` mode](/docs/en/agent-sdk/permissions#auto-mode-auto) if the new model doesn't support auto mode |
| `setMaxThinkingTokens(maxThinkingTokens)` | *Deprecated:* Use the `thinking` option instead. Changes the maximum thinking tokens. Pass `null` to undo earlier calls and restore the `thinking` or `maxThinkingTokens` option the session started with |
| `applyFlagSettings(settings)` | Merges settings into the session's flag settings layer at runtime (only available in streaming input mode). See [`applyFlagSettings()`](#applyflagsettings) |
| `updateSettings(source, settings)` | Writes one allowlisted key to the project's local settings file or your user settings file, so the value persists for later sessions. See [`updateSettings()`](#updatesettings). Requires TypeScript SDK v0.3.257 or later, which bundles Claude Code v2.1.257 |
| `initializationResult()` | Returns the full initialization result including supported commands, models, account info, and output style configuration |
| `reinitialize()` | Re-sends the `initialize` control request to the running CLI and returns a fresh result instead of the cached first-connect result. Use it after a transport gap, such as reattaching to a session after a disconnect, so pending permission requests reach your `canUseTool` callback again. Make the callback idempotent per request ID, because a request whose response was lost is dispatched again. Requires Claude Code v2.1.195 or later |
| `supportedCommands()` | Returns available commands. From Agent SDK v0.3.216 the list reflects mid-session command changes; see [`SDKCommandsChangedMessage`](#sdkcommandschangedmessage) |
| `supportedModels()` | Returns available models with display info |
| `supportedAgents()` | Returns available subagents as [`AgentInfo`](#agentinfo)`[]` |
| `mcpServerStatus()` | Returns the status of connected MCP servers as [`McpServerStatus`](#mcpserverstatus)`[]` |
| `getContextUsage(opts?)` | Returns an [`SDKControlGetContextUsageResponse`](#sdkcontrolgetcontextusageresponse) breaking down the session's context window usage by category, skill, and tool. With the default `detail`, it includes the data `/context` shows in an interactive session, computed with token-counting API requests that don't appear in the message stream; see [how these requests are handled](#sdkcontrolgetcontextusageresponse). The [`detail` option](#sdkcontrolgetcontextusageresponse) requires Agent SDK v0.3.257 or later |
| `readFile(path, options?)` | Reads a file from the session's filesystem. Claude Code resolves the path against `cwd`; [What `readFile()` can read](#what-readfile-can-read) lists the files it serves. Pass `{ maxBytes }` to change the read cap (default 1 MB, ceiling 10 MB) and `{ encoding: 'base64' }` for binary files such as images. Resolves with an [`SDKControlReadFileResponse`](#sdkcontrolreadfileresponse), or `null` on permission denial, a missing file, or a transport error. Requires TypeScript SDK v0.2.121 or later |
| `reloadPlugins(options?)` | Reloads plugins from disk, so plugins you install or edit mid-session reach the running session. Resolves with an [`SDKControlReloadPluginsResponse`](#sdkcontrolreloadpluginsresponse) listing the session's commands, subagents, plugins, and MCP server status. Requires Agent SDK v0.2.85 or later. The [`holdOnCacheImpact` option](#sdkcontrolreloadpluginsresponse) requires Agent SDK v0.3.268 or later. The [`addPlugins` option](#load-more-plugin-folders-with-addplugins) requires Agent SDK v0.3.301 or later |
| `reloadSkills()` | Reloads skills from disk, so skills you add or edit mid-session become available to the running session. Resolves with an [`SDKControlReloadSkillsResponse`](#sdkcontrolreloadskillsresponse) listing the skills available after the reload. Requires Agent SDK v0.3.163 or later |
| `reloadOutputStyles()` | Re-reads [output styles](/docs/en/output-styles) from disk, so a style file you add or edit mid-session becomes available to the running session. Resolves with an [`SDKControlReloadOutputStylesResponse`](#sdkcontrolreloadoutputstylesresponse) listing the style names available after the reload. Requires Agent SDK v0.3.261 or later |
| `seedReadState(path, mtime)` | Marks a file as already read so a later Edit doesn't fail with `File has not been read yet`. See [`seedReadState()`](#seedreadstate). Requires TypeScript SDK v0.2.83 or later |
| `accountInfo()` | Returns account information |
| `reconnectMcpServer(serverName)` | Reconnects an MCP server by name. If the name also matches an entry in a settings file such as `.mcp.json` or `~/.claude.json`, Claude Code reconnects the server you configured through [`mcpServers`](#options) or `setMcpServers()`, not the settings-file entry. That resolution order requires Claude Code v2.1.257 or later |
| `toggleMcpServer(serverName, enabled)` | Enables or disables an MCP server by name, with the same name resolution as `reconnectMcpServer()`. Disabling a server disconnects it and removes its tools. See [`toggleMcpServer()`](#togglemcpserver) for the Claude Code version this needs for each kind of server |
| `setMcpServers(servers)` | Replaces the MCP servers this method manages: servers added through it and [in-process SDK servers](#createsdkmcpserver). Resolves with an [`McpSetServersResult`](#mcpsetserversresult) listing the servers added, the servers removed, and any errors; that section says which other servers stay connected |
| `setMcpPermissionModeOverride(serverName, mode)` | Overrides the permission mode for one MCP server's tools with a stricter mode than the session's, or clears the override with `null`. Only available in streaming input mode. See [`setMcpPermissionModeOverride()`](#setmcppermissionmodeoverride). Requires TypeScript SDK v0.3.187 or later |
| `readMcpResource(serverName, uri)` | *Alpha.* Reads one MCP Apps `ui://` resource from a connected MCP server so your application can render a tool's widget. Resolves with an [`SDKControlMcpReadResourceResponse`](#sdkcontrolmcpreadresourceresponse). Requires TypeScript Agent SDK v0.3.280 or later |
| `streamInput(stream)` | Streams user messages to the session. The SDK closes the session's input when the stream ends |
| `stopTask(taskId)` | Stops a running background task by ID |
| `backgroundTasks(toolUseId?)` | Moves the running Bash commands and subagents that the turn is waiting on to the background, the same as pressing Ctrl+B in the interactive terminal. See [`backgroundTasks()`](#backgroundtasks). Requires TypeScript SDK v0.2.139 or later |
| `close()` | Forcefully ends the query, terminates the underlying process, and cleans up all resources |
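
Because `reinitialize()` can dispatch a permission request a second time, the callback should return the earlier decision instead of prompting again. One way to do that is to memoize the callback by request ID, as in this sketch. The `idempotentById` wrapper is hypothetical, and `getId` is a placeholder you supply; check [`CanUseTool`](#canusetool) for which argument carries a stable identifier.

```typescript theme={null}
// Hypothetical wrapper: runs `handler` once per ID and replays the outcome.
function idempotentById<Args extends unknown[], Result>(
  handler: (...args: Args) => Promise<Result>,
  getId: (...args: Args) => string, // Assumption: you map the arguments to an ID.
): (...args: Args) => Promise<Result> {
  const decisions = new Map<string, Promise<Result>>();

  return (...args) => {
    const id = getId(...args);
    const existing = decisions.get(id);
    if (existing) return existing;

    // Store the promise, not the value, so a redelivery that arrives while
    // the first prompt is still open shares that prompt.
    const pending = handler(...args);
    decisions.set(id, pending);
    // Forget failures so a redelivered request can try again.
    pending.catch(() => decisions.delete(id));
    return pending;
  };
}
```

The map grows with each request, so scope it to one session or evict old entries in a long-running host.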

#### `setMcpPermissionModeOverride()`

Overrides the permission mode for one MCP server's tools with a stricter mode than the session's, or clears the override with `null`. Use it when a session runs in a mode that skips per-action prompts but one server's tools should still be reviewed. Requires TypeScript SDK v0.3.187 or later.

Pass one of three values as `mode`:

* `'default'`: Claude Code evaluates that server's tool calls as [Manual mode](/docs/en/permission-modes#available-modes) does.
* `'auto'`: Claude Code routes that server's tool calls through the [auto mode](/docs/en/permission-modes#eliminate-prompts-with-auto-mode) classifier. Claude Code rejects this value when the classifier isn't available to the session.
* `null`: clears the override.

The override only takes effect while the session is in a mode that skips per-action prompts: `bypassPermissions` or `auto`. In any other session mode Claude Code ignores the override, so it can never widen what the session allows.

The promise resolves with `{ warning }` when no server by that name is known yet. Claude Code stores the override anyway and applies it once a server with that exact name connects, so the warning is a typo check, not a failure.

Like `setModel()` and `setPermissionMode()`, this method is only available in streaming input mode.
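
A minimal sketch of requiring review for one server for the duration of a task, then clearing the override. `McpOverrideControl` is a narrowed copy of the `Query` method signature, and `withManualReview` is a hypothetical helper.

```typescript theme={null}
// Narrowed copy of the Query method used here.
interface McpOverrideControl {
  setMcpPermissionModeOverride(
    serverName: string,
    mode: "default" | "auto" | null,
  ): Promise<{ warning?: string }>;
}

// Hypothetical helper: applies the 'default' override while `task` runs.
async function withManualReview<T>(
  q: McpOverrideControl,
  serverName: string,
  task: () => Promise<T>,
): Promise<T> {
  const { warning } = await q.setMcpPermissionModeOverride(serverName, "default");
  if (warning) {
    // The override is stored anyway; the name may be misspelled or not yet connected.
    console.warn(warning);
  }
  try {
    return await task();
  } finally {
    // Clear the override even if the task throws.
    await q.setMcpPermissionModeOverride(serverName, null);
  }
}
```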

#### `seedReadState()`

Marks a file as already read so a later Edit doesn't fail with `File has not been read yet`. Use it when your application has dropped an earlier `Read` result from the conversation context and Claude will edit that file next. Requires TypeScript SDK v0.2.83 or later.

Pass `mtime` as the file's modification time at the moment of that earlier read, in whole milliseconds since the epoch, for example `Math.floor(stat.mtimeMs)`. If the file on disk changed after that time, Claude Code skips the mark.

The promise resolves whether or not the file was marked, so a resolved promise doesn't tell you which happened.
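
The timestamp has to come from the earlier read, not from the moment you seed, so the application needs to record it up front. This sketch shows one way to do that. The `ReadLog` class is hypothetical, and it assumes you can stat the file when the `Read` happens.

```typescript theme={null}
// Narrowed copy of the Query method used here.
interface SeedControl {
  seedReadState(path: string, mtime: number): Promise<void>;
}

// Hypothetical helper: remembers each file's mtime at the time it was read.
class ReadLog {
  private readonly mtimes = new Map<string, number>();

  // Call when the Read happens, with the file's stat result.
  record(path: string, stat: { mtimeMs: number }): void {
    this.mtimes.set(path, Math.floor(stat.mtimeMs)); // whole milliseconds
  }

  // Call after dropping the Read result from the context. Returns false when
  // no read was recorded; true means only that the request was sent.
  async seed(q: SeedControl, path: string): Promise<boolean> {
    const mtime = this.mtimes.get(path);
    if (mtime === undefined) return false;
    await q.seedReadState(path, mtime);
    return true;
  }
}
```

With Node.js, `log.record(path, await stat(path))` works with `stat` from `node:fs/promises`. Taking a fresh stat at seed time would hide any change made after the read.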

#### `backgroundTasks()`

Moves the running Bash commands and subagents that the turn is waiting on to the background, the same as pressing Ctrl+B in the interactive terminal. Pass the `toolUseId` of a tool call to background only the Bash command or subagent that call started, or omit it to background every foreground task. Requires TypeScript SDK v0.2.139 or later.

Each backgrounded tool call returns to Claude immediately with a running-in-the-background result, the turn continues, and Claude Code emits an [`SDKTaskNotificationMessage`](#sdktasknotificationmessage) when the task finishes.

In a session where background tasks are enabled, the promise resolves to a boolean:

* **`true`**: a task was backgrounded, or you omitted `toolUseId`.
* **`false`**: the `toolUseId` you passed matched no foreground task.

If background tasks are disabled for the session, such as with [`CLAUDE_CODE_DISABLE_BACKGROUND_TASKS`](/docs/en/env-vars), the promise rejects instead and nothing is backgrounded.
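The two resolved values and the rejection can be folded into one result. In this sketch, `tryBackground`, `BackgroundControl`, and the outcome labels are hypothetical names, not part of the SDK.

```typescript theme={null}
// Assumed subset of the Query object that this sketch needs.
interface BackgroundControl {
  backgroundTasks(toolUseId?: string): Promise<boolean>;
}

// Hypothetical labels for the three outcomes.
type BackgroundOutcome = "accepted" | "no_match" | "rejected";

async function tryBackground(
  q: BackgroundControl,
  toolUseId?: string
): Promise<BackgroundOutcome> {
  try {
    // true also covers an omitted toolUseId, so it doesn't prove a task moved.
    return (await q.backgroundTasks(toolUseId)) ? "accepted" : "no_match";
  } catch {
    // For example, background tasks are disabled for the session.
    return "rejected";
  }
}
```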

#### `applyFlagSettings()`

Changes [settings](/docs/en/settings) on a running session without restarting the query. Use it when a setting that has no dedicated setter needs to change mid-session, such as tightening `permissions` after the agent reads untrusted input. `setModel()` and `setPermissionMode()` are dedicated setters for those two keys; `applyFlagSettings()` is the general form that accepts any subset of the settings keys.

To change the permission mode mid-session, call the `setPermissionMode()` method. If you pass the `permissions.defaultMode` key to `applyFlagSettings()`, the running session keeps its permission mode.

Only some keys take effect mid-session:

* **Applied on the next turn**: `ultracode`, `permissions` rules, `permissions.additionalDirectories`, `hooks`, `skillOverrides`, `agent`. Switching `agent` also applies that agent's model override, hooks, and system prompt on the next turn. In a session that [reuses a recorded system prompt](/docs/en/agent-sdk/modifying-system-prompts#change-the-prompt-of-an-existing-session), the agent's system prompt applies once the session is compacted instead.
* **Applied by the next turn**: `fastMode`. Turning it off can apply sooner.
* **Applied during the current turn**: `model`. If you switch `model` while Claude is working on a turn, the response Claude is already generating finishes on the old model, and the rest of the turn, starting with the next call Claude Code makes to the model, uses the new one. Subagents keep their own model. Before v2.1.212, a mid-turn switch waited for the next turn.
* **Applied by the next turn**: `effortLevel`. The level applies from Claude Code's next call to the model. If [changing effort keeps the prompt cache](/docs/en/prompt-caching#changing-effort-level), as on Claude Opus 5.5 with an API key or a Claude subscription, expect it on the next turn instead.
* **No effect mid-session**: the system prompt options. These are resolved once at startup, so the running session keeps the original value even though the call succeeds. To change them, start a new session.

`effortLevel` accepts an [effort level](/docs/en/model-config#adjust-effort-level) name. It also accepts `"ultracode"`, which requests `xhigh` effort with [ultracode](/docs/en/workflows#let-claude-decide-with-ultracode) on. The `"ultracode"` value requires Claude Code v2.1.203 or later and is accepted only by `applyFlagSettings()`, not by the `effortLevel` key in a settings file.

The type that `applyFlagSettings()` declares for `effortLevel` omits `"ultracode"`, so in TypeScript pass `{ ultracode: true, effortLevel: "xhigh" }` for the same result. To turn ultracode on at the session's current effort level, pass the [`ultracode`](/docs/en/settings-reference#ultracode) key alone. Before v2.1.284, the `ultracode` key alone also set the level to `xhigh`.

The values are written to the flag-settings layer, merged over what the inline `settings` option of `query()` set at startup. This is the same tier the [on-page precedence section](#settings-precedence) calls programmatic options. `effortLevel` is an exception: the level you pass replaces one from `--effort` or settings, managed settings included, as the [effort resolution order](/docs/en/model-config#adjust-effort-level) shows.

Successive calls shallow-merge top-level keys. A second call with `{ permissions: {...} }` replaces the entire `permissions` object from the prior call rather than deep-merging into it.
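To avoid losing earlier rules, you can keep the full `permissions` object in your application and send all of it on every call. This sketch models the shallow merge locally with object spread. `shallowMerge`, `withDenyRule`, and the sample rules are illustrative assumptions, not SDK functions.

```typescript theme={null}
// Simplified, assumed shapes for this illustration.
interface PermissionRules {
  allow?: string[];
  deny?: string[];
}
interface FlagLayer {
  permissions?: PermissionRules;
}

// Local model of the merge: each top-level key is replaced whole.
function shallowMerge(layer: FlagLayer, update: FlagLayer): FlagLayer {
  return { ...layer, ...update };
}

// Hypothetical helper: returns a complete object with one more deny rule.
function withDenyRule(current: PermissionRules, rule: string): PermissionRules {
  const deny = current.deny ?? [];
  return { ...current, deny: deny.includes(rule) ? deny : [...deny, rule] };
}

const initialRules: PermissionRules = { allow: ["Read"] };
const firstCall = shallowMerge({}, { permissions: initialRules });

// Sending only the new rule drops the earlier allow list.
const partialUpdate = shallowMerge(firstCall, { permissions: { deny: ["WebFetch"] } });

// Sending the complete object keeps both lists.
const completeUpdate = shallowMerge(firstCall, {
  permissions: withDenyRule(initialRules, "WebFetch")
});
```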

To clear a key you set with `applyFlagSettings()`, pass `null` for that key. Most keys then fall back first to a value that the `settings` option of `query()` set at startup, then to lower-precedence sources. A cleared `model` resets to [Claude Code's default model](/docs/en/model-config), even when a settings file sets `model`. Passing `undefined` has no effect because JSON serialization drops it.

Three keys besides `model` reset session state instead of falling back:

* `effortLevel: null` returns the session to the model's default effort level, not to the `effort` option of `query()` or an `effortLevel` from a settings file.
* `agent: null` runs the main thread with no agent, starting with the next turn, rather than restoring the `agent` option of `query()` or an `agent` from a settings file. If the cleared agent had applied its own model, the session returns to the model it resolved at startup.
* `ultracode: null` turns ultracode off, as `false` does, rather than restoring an `ultracode` value from a settings file. The session keeps its current effort level, so pass `effortLevel` in the same call to change it.
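This short sketch shows why `null` clears a key while `undefined` does nothing: only `null` survives JSON serialization. The object is a sample argument, and `"high"` stands in for whichever effort level you want.

```typescript theme={null}
// Sample argument: turn ultracode off and set a new effort level in one call.
const flagUpdate = {
  ultracode: null, // survives serialization, so the key is cleared
  effortLevel: "high", // example level; ultracode: null alone keeps the current one
  agent: undefined // dropped by serialization, so the agent is unchanged
};

const serializedUpdate = JSON.stringify(flagUpdate);
console.log(serializedUpdate);
// prints {"ultracode":null,"effortLevel":"high"}
```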

Only available in streaming input mode, the same constraint as `setModel()` and `setPermissionMode()`.

The example below switches the active model mid-session, then clears the override so the model resets to [Claude Code's default model](/docs/en/model-config).

```typescript theme={null}
import { query } from "@anthropic-ai/claude-agent-sdk";

const q = query({ prompt: messageStream });

// Override the model for the rest of the session
await q.applyFlagSettings({ model: "claude-opus-4-6" });

// Later: clear the override; the model resets to Claude Code's default
await q.applyFlagSettings({ model: null });
```

> [!NOTE]
>
> `applyFlagSettings()` is TypeScript-only. The Python SDK does not expose an equivalent method.

#### `updateSettings()`

Writes one allowlisted key to a settings file on disk, so the value persists for later sessions that load that source. Each source accepts one key, with a string value:

* **`"localSettings"`**: accepts `outputStyle` and merges it into the project's local settings file, `.claude/settings.local.json`. The new style takes effect on the session's next request.
* **`"userSettings"`**: accepts `effortLevel` and saves it as the default [effort level](/docs/en/model-config#adjust-effort-level) for the session's current model, under [`modelSettings`](/docs/en/settings-reference#modelsettings) in your user settings file. Passing `max` writes nothing, because `max` is session-only. The running session keeps its current effort level either way, so call [`applyFlagSettings()`](#applyflagsettings) when you also want to change that. This source requires TypeScript SDK v0.3.277 or later, which bundles Claude Code v2.1.277.

The call rejects when the request carries any other key, when the session runs over a remote transport, and when the session's [`settingSources`](#options) exclude the source you name. Deleting a key isn't supported.
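To change the effort level for the running session and save it for later sessions, you can pair the two methods. This is a minimal sketch: `setEffortNowAndLater`, `EffortControl`, and `EffortName` are hypothetical names. `updateSettings()` takes the source name first and the settings object second.

```typescript theme={null}
type EffortName = "low" | "medium" | "high" | "xhigh" | "max";

// updateSettings() takes (source, settings) positionally.
interface EffortControl {
  applyFlagSettings(settings: { effortLevel: EffortName }): Promise<unknown>;
  updateSettings(
    source: "userSettings",
    settings: { effortLevel: string }
  ): Promise<unknown>;
}

// Hypothetical helper. Returns true when the level was also saved to disk.
async function setEffortNowAndLater(q: EffortControl, level: EffortName): Promise<boolean> {
  // Change the running session.
  await q.applyFlagSettings({ effortLevel: level });

  // max is session-only, so there is nothing to save.
  if (level === "max") return false;

  // Save the default for the session's current model.
  await q.updateSettings("userSettings", { effortLevel: level });
  return true;
}
```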

#### `toggleMcpServer()`

Disabling a server disconnects it and removes its tools from the session. For servers you added mid-session and for in-process servers, that behavior requires a minimum Claude Code version:

* A stdio, SSE, or HTTP server you added mid-session with `setMcpServers()`: removing its tools requires Claude Code v2.1.285 or later.
* An in-process server you created with [`createSdkMcpServer()`](#createsdkmcpserver), whether you passed it in `mcpServers` or with `setMcpServers()`: disconnecting it and removing its tools requires Claude Code v2.1.286 or later. Disabling one also fails its tool calls that are still running, so Claude receives an error result for each of them immediately, without waiting for your handler to return.

For a stdio, SSE, or HTTP server, Claude Code also [saves your choice for the project](/docs/en/mcp#disable-a-server-without-removing-it).

### `WarmQuery`

Handle returned by [`startup()`](#startup). The subprocess is already spawned and initialized, so calling `query()` on this handle writes the prompt directly to a ready process with no startup latency.

```typescript theme={null}
interface WarmQuery extends AsyncDisposable {
  query(prompt: string | AsyncIterable<SDKUserMessage>): Query;
  close(): void;
}
```

#### Methods

| Method | Description |
| :- | :- |
| `query(prompt)` | Send a prompt to the pre-warmed subprocess and return a [`Query`](#query-object). Can only be called once per `WarmQuery` |
| `close()` | Close the subprocess without sending a prompt. Use this to discard a warm query that is no longer needed |

`WarmQuery` implements `AsyncDisposable`, so it can be used with `await using` for automatic cleanup.
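Without `await using`, each handle should end in either one `query()` call or a `close()` call. This sketch shows that choice with a hypothetical `useOrDiscard` helper and a simplified stand-in for the interface.

```typescript theme={null}
// Simplified stand-in for WarmQuery; Q is the Query type that query() returns.
interface WarmHandle<Q> {
  query(prompt: string): Q;
  close(): void;
}

// Hypothetical helper: send the prompt if there is one, otherwise discard the process.
function useOrDiscard<Q>(warm: WarmHandle<Q>, prompt: string | undefined): Q | undefined {
  if (prompt === undefined) {
    warm.close();
    return undefined;
  }
  return warm.query(prompt);
}
```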

### `SpareProcess`

*Alpha.* Handle returned by [`prewarm()`](#prewarm): a started Claude Code process that isn't bound to a session yet and can be claimed once. Requires TypeScript Agent SDK v0.3.282 or later.

```typescript theme={null}
interface SpareProcess extends AsyncDisposable {
  claim(params: {
    prompt: string | AsyncIterable<SDKUserMessage>;
    options: ClaimOptions;
  }): Query;
  readonly claimed: Promise<{ cwd: string; sessionId: string; parkedMs?: number; sdkMcpSettled: boolean }>;
  readonly exited: Promise<void>;
  close(): void;
}
```

#### Members

| Member | Description |
| :- | :- |
| `claim({ prompt, options })` | Bind the spare to a session in `options.cwd` and send its first message. Returns a [`Query`](#query-object) synchronously, as `query()` does. Can only be called once |
| `claimed` | Resolves with the session's working directory and ID once Claude Code accepts the claim. Rejects when Claude Code refuses the claim, when the process exited or was closed first, and, with a message that starts with `option_not_applied`, when the session is running without the `model` or `maxThinkingTokens` you asked for |
| `exited` | Settles when the process exits, claimed or not. Replace a spare that exits before you claim it |
| `close()` | Terminate the process. Before a claim this discards the spare and rejects `claimed` |

`options.cwd` is required. A claim can also set `additionalDirectories`, `model`, `permissionMode`, `maxThinkingTokens`, a flag-settings overlay in `settings`, `appendSystemPrompt`, `title`, `agents`, and per-session tokens in `env`.

Claude Code can refuse a claim, for example when the folder doesn't exist or its project settings set `env`, `agent`, or `model`. After a refusal, a prompt that `claim()` already sent gets an error result whose text starts with `not_claimed`, and the returned query then throws. Wrap the query's loop in a `try` block to continue past the throw.

When `claimed` rejects with a message that starts with `option_not_applied`, the session is running without the `model` or `maxThinkingTokens` you asked for. After any other rejection your prompt hasn't run, so start the session with `query()` instead.
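The decision about falling back to `query()` can be sketched as a check on how `claimed` settles. `classifyClaim` and its labels are hypothetical, and the sketch assumes the rejection value is an `Error` or converts to a readable string.

```typescript theme={null}
// Hypothetical labels for the three ways a claim can end.
type ClaimOutcome = "claimed" | "running_without_option" | "restart_with_query";

// Pass the spare's `claimed` promise.
async function classifyClaim(claimed: Promise<unknown>): Promise<ClaimOutcome> {
  try {
    await claimed;
    return "claimed";
  } catch (err) {
    // Assumption: the rejection is an Error or stringifies to its message.
    const message = err instanceof Error ? err.message : String(err);
    return message.startsWith("option_not_applied")
      ? "running_without_option" // the session is running, so don't resend the prompt
      : "restart_with_query"; // the prompt hasn't run
  }
}
```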

### `SDKControlInitializeResponse`

Return type of `initializationResult()`. Contains session initialization data.

```typescript theme={null}
type SDKControlInitializeResponse = {
  commands: SlashCommand[];
  agents: AgentInfo[];
  output_style: string;
  available_output_styles: string[];
  models: ModelInfo[];
  account: AccountInfo;
  fast_mode_state?: "off" | "cooldown" | "on";
  fast_mode_disabled_reason?: FastModeDisabledReason;
  hooks_applied?: boolean;
  sdk_mcp_manifests_parked?: Record<
    string,
    | "parked"
    | "already_connected"
    | "protocol_version_mismatch"
    | "malformed"
    | "not_honoured"
  >;
  claude_code_version?: string;
};
```

`hooks_applied` reports whether Claude Code registered the `hooks` that the `initialize` request carried. The SDK sends that request once when the session starts and again on each [`reinitialize()`](#query-object) call. The field requires Agent SDK v0.3.238 or later.

Claude Code omits the field when the request carried no hooks. When the request carried hooks, the value depends on whether the request is the session's first initialize and, for a repeated one, on how it reached the session:

* `true`: Claude Code registered the hooks. A session's first initialize returns this value. A repeated initialize sent over the CLI's stdin also returns `true`. In that case the hooks in the new request replace the hooks registered earlier.
* `false`: Claude Code ignored the hooks. A repeated initialize sent to a remote session returns this value, so a second client that joins a session can't replace the hooks the first client registered.

Before Agent SDK v0.3.238, the response never carried the field, and Claude Code ignored `hooks` on every repeated initialize.
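An absent field has two possible meanings, so reading it correctly depends on whether you sent hooks. This sketch uses a hypothetical `hookStatus` helper and labels to cover each case.

```typescript theme={null}
// Hypothetical labels for the possible readings of hooks_applied.
type HookStatus = "registered" | "ignored" | "none_sent" | "unknown";

function hookStatus(
  sentHooks: boolean,
  init: { hooks_applied?: boolean }
): HookStatus {
  if (init.hooks_applied === true) return "registered";
  if (init.hooks_applied === false) return "ignored";
  // Absent: either no hooks were sent, or the version predates the field.
  return sentHooks ? "unknown" : "none_sent";
}
```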

The request's `sdkMcpServerManifests` field and the response's `sdk_mcp_manifests_parked` field are for the in-process [SDK MCP servers](/docs/en/agent-sdk/custom-tools) you created with [`createSdkMcpServer()`](#createsdkmcpserver). Your application doesn't set or read either field.

`claude_code_version` is the Claude Code version of the process that runs the session's turns. It is the same value the [`SDKSystemMessage`](#sdksystemmessage) init message carries, so you can read the CLI version before the first turn.

* The field requires Agent SDK v0.3.296 or later, which bundles Claude Code v2.1.296.
* If the field is `undefined` and you set `pathToClaudeCodeExecutable`, point it at Claude Code v2.1.296 or later.
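To gate a feature on this value, compare the version parts as numbers, since a string comparison would sort `2.1.301` before `2.1.40`. This is a minimal sketch with a hypothetical `versionAtLeast` helper, assuming a plain dotted numeric version string.

```typescript theme={null}
// Hypothetical helper. Assumes versions look like "2.1.296".
// Returns undefined when the response didn't carry claude_code_version.
function versionAtLeast(
  version: string | undefined,
  minimum: string
): boolean | undefined {
  if (version === undefined) return undefined;
  const parse = (v: string) => v.split(".").map((part) => parseInt(part, 10));
  const actual = parse(version);
  const required = parse(minimum);
  for (let i = 0; i < required.length; i++) {
    const part = actual[i] ?? 0;
    // The first differing part decides the comparison.
    if (part !== required[i]) return part > required[i];
  }
  return true;
}
```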

The response always reports `fast_mode_state`, and when something blocks [fast mode](/docs/en/fast-mode), `fast_mode_disabled_reason` carries the reason code alongside it, so you can explain the blocked state instead of re-deriving availability. Both behaviors require Claude Code v2.1.219 or later. Before v2.1.219, the response omitted `fast_mode_state` when fast mode wasn't available and never carried a reason. For the reason codes and their meanings, see [`fast_mode_disabled_reason`](#sdkresultmessage) on the result message.

The control-response wrapper for a successful `initialize` also carries a `pending_permission_requests` array. The field is on the response wrapper itself, not in the `SDKControlInitializeResponse` payload above. Each entry is a complete `control_request` message with the same `{ type: "control_request", request_id, request }` shape the session streams for permission requests while running.

The array lists the permission requests that this Claude Code process has issued and not yet resolved. The SDK reads the array for you and dispatches each entry to your [`canUseTool`](#canusetool) callback, the same redelivery that [`reinitialize()`](#query-object) triggers after a transport gap. Handle repeated request IDs idempotently, because an entry can repeat a request the callback already received before the connection dropped.

On Claude Code v2.1.268 or later, the array is always present on a successful `initialize` response and is empty when this process has no unresolved permission request. Earlier versions could omit the field, so if you parse the wire protocol yourself, treat a missing field as an older CLI rather than as proof that nothing is pending.
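One way to handle redelivered requests idempotently is to cache each decision by request ID, so a repeat reuses the first answer instead of prompting the user again. `createDecisionCache` is a hypothetical helper, and the sketch assumes your application has a stable ID for each request.

```typescript theme={null}
// Hypothetical helper: runs decide() once per request ID.
function createDecisionCache<T>() {
  const decisions = new Map<string, Promise<T>>();

  return function decideOnce(requestId: string, decide: () => Promise<T>): Promise<T> {
    const existing = decisions.get(requestId);
    // Caching the promise also covers a repeat that arrives mid-decision.
    if (existing) return existing;

    const pending = decide();
    decisions.set(requestId, pending);
    // Forget failed decisions so a redelivery can retry.
    pending.catch(() => decisions.delete(requestId));
    return pending;
  };
}
```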

### `SDKControlInterruptResponse`

The interrupt receipt: the value [`interrupt()`](#query-object) resolves with on a CLI that advertises the `interrupt_receipt_v1` capability in [`SDKSystemMessage.capabilities`](#sdksystemmessage). Requires Claude Code v2.1.205 or later. Earlier CLIs answer the interrupt with an empty success payload, so `interrupt()` resolves to `undefined`.

```typescript theme={null}
type SDKControlInterruptResponse = {
  still_queued: string[];
  cancelled?: string[];
};
```

`still_queued` lists the UUIDs of the user messages that were pending when the interrupt arrived: messages still in the queue, plus any messages Claude Code had already taken off the queue for the next turn. Once the session's first turn has started, Claude Code processes the listed messages after the interrupt unless you cancel them first, and can merge several into one turn. If you interrupt before the first turn starts, Claude Code aborts that turn as soon as it starts, and the listed messages in that turn get no response.

Use the receipt to decide whether to resend anything. A listed message that you don't cancel enters the conversation whether or not it gets a response, so resending it delivers it to Claude twice.

Interpret the list with these caveats:

* Only messages that were enqueued with a UUID appear. An empty array doesn't mean nothing else will run.
* Only main-thread messages are listed. Messages addressed to a subagent are out of scope.
* The list can include UUIDs your client never sent, such as [session-scoped scheduled task](/docs/en/scheduled-tasks) triggers. Ignore UUIDs you don't recognize instead of treating them as an error.
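These rules can be sketched as a filter that finds which of your own messages must not be resent. `ownQueuedMessages` is a hypothetical helper, and the sketch assumes your application tracks the UUIDs it sent.

```typescript theme={null}
// Hypothetical helper. `receipt` is the value interrupt() resolved with.
// Returns undefined when an older CLI sent no receipt, so the queue state is unknown.
function ownQueuedMessages(
  receipt: { still_queued: string[] } | undefined,
  sentUuids: ReadonlySet<string>
): string[] | undefined {
  if (receipt === undefined) return undefined;
  // Skip UUIDs this client never sent, such as scheduled task triggers.
  return receipt.still_queued.filter((uuid) => sentUuids.has(uuid));
}
```

Each returned UUID still enters the conversation unless you cancel it, so leave it out of any resend.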

A client that drives the CLI's control protocol directly, rather than through `interrupt()`, can set `cancel_queued: true` on the `interrupt` control request. Claude Code v2.1.219 and later advertises support with the `interrupt_cancel_queued_v1` capability in [`SDKSystemMessage.capabilities`](#sdksystemmessage); older CLIs ignore the field and leave queued messages to run as usual. Such an interrupt also cancels every message that would otherwise be listed under `still_queued`: the receipt lists them under `cancelled` instead, `still_queued` is empty, and none of them run.

The `cancelled` list carries the same caveats as `still_queued`. The `interrupt()` method never sends `cancel_queued`, so receipts it resolves with don't carry `cancelled`.

The receipt is a snapshot taken at the moment the interrupt is processed, and on a clean interrupt it arrives before the interrupted turn's [`SDKResultMessage`](#sdkresultmessage). Read the receipt rather than inspecting the queue after that result: the loop starts the next queued turn immediately, so the queue you inspect after the result has already changed.

### `SDKControlGetContextUsageResponse`

Return type of [`getContextUsage()`](#query-object). With the default `detail`, the response includes the payload Claude Code renders for the `/context` command in an interactive session. Alongside the token counts, that payload carries display fields such as `color` and `gridRows` that Claude Code uses to draw the `/context` usage grid.

The method's optional `detail` argument chooses how Claude Code counts each category. The `detail` argument requires Agent SDK v0.3.257 or later.

* **`'full'`**: the default. Claude Code counts each category with [token-counting](https://platform.claude.com/docs/en/build-with-claude/token-counting) API requests. These requests don't appear in the message stream, so cost tracking that reads the stream won't see them. On the Anthropic API, token counting isn't billed.
* **`'summary'`**: pass `{ detail: 'summary' }` to get an answer from the last response's usage and local estimates instead. No token-count requests go out, and the per-category numbers are approximate.

When you send `/context` as a prompt instead of calling the method, Claude Code attaches an [`SDKContextUsage`](#sdkcontextusage) payload to the `context_usage` field of the assistant message that delivers the result. That field requires Agent SDK v0.3.232 or later.

In `SDKControlGetContextUsageResponse`, `categories[].id`, `mcpInstructions`, and the `pluginId` and `path` fields of `agents` and `skills.skillFrontmatter` entries require Agent SDK v0.3.304 or later.

```typescript theme={null}
type SDKControlGetContextUsageResponse = {
  categories: {
    id?:
      | "system_prompt"
      | "system_tools"
      | "mcp_tools"
      | "mcp_instructions"
      | "mcp_tools_deferred"
      | "system_tools_deferred"
      | "custom_agents"
      | "memory_files"
      | "skills"
      | "messages"
      | "autocompact_buffer"
      | "compact_buffer"
      | "free_space";
    name: string;
    tokens: number;
    color: string;
    isDeferred?: boolean;
    kind: "used" | "free" | "buffer" | "deferred";
  }[];
  totalTokens: number;
  maxTokens: number;
  rawMaxTokens: number;
  percentage: number;
  gridRows: {
    color: string;
    isFilled: boolean;
    categoryName: string;
    tokens: number;
    percentage: number;
    squareFullness: number;
  }[][];
  model: string;
  memoryFiles: {
    path: string;
    type: string;
    tokens: number;
  }[];
  mcpTools: {
    name: string;
    serverName: string;
    tokens: number;
    isLoaded?: boolean;
  }[];
  mcpInstructions?: {
    serverName: string;
    tokens: number;
  }[];
  deferredBuiltinTools?: {
    name: string;
    tokens: number;
    isLoaded: boolean;
  }[];
  systemTools?: {
    name: string;
    tokens: number;
  }[];
  systemPromptSections?: {
    name: string;
    tokens: number;
  }[];
  agents: {
    agentType: string;
    source: string;
    pluginId?: string;
    path?: string;
    tokens: number;
  }[];
  slashCommands?: {
    totalCommands: number;
    includedCommands: number;
    tokens: number;
  };
  skills?: {
    totalSkills: number;
    includedSkills: number;
    tokens: number;
    skillFrontmatter: {
      name: string;
      source: string;
      pluginName?: string;
      pluginId?: string;
      path?: string;
      tokens: number;
    }[];
  };
  autoCompactThreshold?: number;
  isAutoCompactEnabled: boolean;
  messageBreakdown?: {
    toolCallTokens: number;
    toolResultTokens: number;
    attachmentTokens: number;
    assistantMessageTokens: number;
    userMessageTokens: number;
    redirectedContextTokens: number;
    unattributedTokens: number;
    toolCallsByType: {
      name: string;
      callTokens: number;
      resultTokens: number;
    }[];
    attachmentsByType: {
      name: string;
      tokens: number;
    }[];
  };
  apiUsage: {
    input_tokens: number;
    output_tokens: number;
    cache_creation_input_tokens: number;
    cache_read_input_tokens: number;
  } | null;
};
```

Read token attribution from the collection fields:

* `categories` holds the per-category totals. Each entry's `kind` classifies the row with the same values as [`SDKContextUsageCategory`](#sdkcontextusagecategory). Classify rows on `kind` rather than on the display `name`. The `kind` field requires Agent SDK v0.3.268 or later.
* `mcpTools` and `agents` attribute tokens to individual MCP tools and subagents.
* `memoryFiles` lists each loaded memory file with its cost.
* `skills.skillFrontmatter` attributes the skill listing's tokens to each included skill. The per-skill counts measure each skill's listing entry as Claude Code actually sends it, which can be shorter than the skill's full frontmatter. Compare `skills.totalSkills` with `skills.includedSkills` to see whether every discovered skill made it into the listing.
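This sketch totals `categories` by `kind` and counts the skills left out of the listing. `tokensByKind` and `omittedSkillCount` are hypothetical helpers that read only the fields they declare.

```typescript theme={null}
type CategoryKind = "used" | "free" | "buffer" | "deferred";

// Hypothetical helper: sums tokens per kind instead of matching display names.
function tokensByKind(
  categories: { kind: CategoryKind; tokens: number }[]
): Record<CategoryKind, number> {
  const totals: Record<CategoryKind, number> = { used: 0, free: 0, buffer: 0, deferred: 0 };
  for (const { kind, tokens } of categories) {
    totals[kind] += tokens;
  }
  return totals;
}

// Hypothetical helper: discovered skills that didn't make it into the listing.
function omittedSkillCount(skills?: { totalSkills: number; includedSkills: number }): number {
  return skills ? skills.totalSkills - skills.includedSkills : 0;
}
```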

`totalTokens` is the session's current context usage, and `maxTokens` is the window that usage is measured against. That window is the model's context window, or the lower auto-compaction window when one applies. `rawMaxTokens` carries the same value as `maxTokens`, and `percentage` is `totalTokens` as a rounded percentage of that window. `apiUsage` holds the usage from the latest API response, not a running total for the session.
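The relationship between these fields can be sketched as follows. `contextHeadroom` and the sample numbers are illustrative, and the sketch assumes round-to-nearest, so prefer the response's own `percentage` for display.

```typescript theme={null}
// Hypothetical helper. Assumes percentage rounds to the nearest integer.
function contextHeadroom(usage: { totalTokens: number; maxTokens: number }) {
  return {
    remaining: Math.max(0, usage.maxTokens - usage.totalTokens),
    percentage: Math.round((usage.totalTokens / usage.maxTokens) * 100)
  };
}

// Sample numbers: 50,000 of 200,000 tokens used.
const headroom = contextHeadroom({ totalTokens: 50_000, maxTokens: 200_000 });
// headroom.remaining is 150000 and headroom.percentage is 25
```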

The type declares `deferredBuiltinTools`, `systemTools`, and `systemPromptSections` as optional fields, but the response doesn't include them.

#### Find a row by ID, a server's instruction tokens, or an entry's plugin and file

MCP server instructions are the usage notes that connected servers supply and Claude Code adds to context, and the `mcp_instructions` row of `categories` counts their tokens. Use these [`getContextUsage()`](#query-object) fields to pick out one `categories` row by `id`, split the `mcp_instructions` tokens by server, or find the plugin and file behind an agent or skill entry:

| Field | Found on | What it holds |
| :- | :- | :- |
| `id` | Each `categories` row | The row's identifier, one of the values the [response type](#sdkcontrolgetcontextusageresponse) lists, such as `mcp_instructions`. Match on `id` to pick out one row, or on `kind` to group rows. A later Claude Code version can send a value your installed types don't list, so treat an `id` you don't recognize as absent |
| `mcpInstructions` | The response | One `{ serverName, tokens }` entry per connected MCP server that supplies instructions, or an empty array when none does. The `tokens` values are estimates that add up to the `mcp_instructions` row's `tokens`. `serverName` is the `name` that [`mcpServerStatus()`](#query-object) reports for that server |
| `pluginId` | `agents` and `skills.skillFrontmatter` entries | Names the plugin the entry comes from, as an ID in the form `name@marketplace`, and is absent for an entry that doesn't come from a plugin. When the plugin didn't come from a marketplace, the part after `@` names [its origin](/docs/en/plugins/loading#find-where-a-plugin-came-from) instead, such as `inline` for one you loaded through the [`plugins`](#options) option |
| `path` | `agents` and `skills.skillFrontmatter` entries | Absolute path of the file that defines the agent or skill, on the machine where Claude Code runs. The field is absent when no file defines the entry, for example an agent from the [`agents`](#options) option or a skill built into Claude Code |

This example matches on `id` to find the `mcp_instructions` row:

```typescript theme={null}
// q is the Query object that query() returned
const usage = await q.getContextUsage();
// undefined if no connected server supplies instructions
const row = usage.categories.find((c) => c.id === "mcp_instructions");
```

### `SDKControlReadFileResponse`

Return type of [`readFile()`](#query-object).

```typescript theme={null}
type SDKControlReadFileResponse = {
  contents: string;
  absPath: string;
  truncated?: boolean;
  encoding?: 'base64';
  lossy?: boolean;
};
```

`contents` holds the file text, or base64 data when you requested `encoding: 'base64'`; the response's `encoding` field is set to `'base64'` in that case. `absPath` is the resolved absolute path. `truncated` is set when the file was longer than the `maxBytes` cap and the contents were cut at that limit.

When `lossy` is `true`, the bytes read weren't all valid UTF-8, so read the file again with `encoding: 'base64'`. `lossy` requires Claude Code v2.1.317 or later.

#### What `readFile()` can read

`readFile()` serves a narrower set of files than the Read tool:

* A regular file inside one of the session's working directories, such as `cwd` and `additionalDirectories`
* A few of Claude Code's own files for the session, such as tool results

`Read` deny and ask rules still block a matching path, and a broad `Read` allow rule doesn't open the rest of the filesystem to `readFile()`. For anything else the call resolves with `null`.
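A caller has to handle both a `null` result and a `lossy` one. This is a minimal sketch: `readTextOrBase64` and `SessionFileSource` are hypothetical names, and it assumes `readFile()` takes the path first and an options object with `encoding` second.

```typescript theme={null}
type ReadFileResult = {
  contents: string;
  absPath: string;
  truncated?: boolean;
  encoding?: "base64";
  lossy?: boolean;
};

// Assumption: readFile() takes (path, options) positionally.
interface SessionFileSource {
  readFile(path: string, options?: { encoding?: "base64" }): Promise<ReadFileResult | null>;
}

// Hypothetical helper: reads as text, then rereads as base64 if the text was lossy.
async function readTextOrBase64(
  q: SessionFileSource,
  path: string
): Promise<ReadFileResult | null> {
  const asText = await q.readFile(path);
  // null means readFile() doesn't serve this path.
  if (asText === null || !asText.lossy) return asText;
  return q.readFile(path, { encoding: "base64" });
}
```

Check `encoding` on the result before you use `contents`, since it can hold either form.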

### `SDKControlReloadPluginsResponse`

Return type of [`reloadPlugins()`](#query-object).

```typescript theme={null}
type SDKControlReloadPluginsResponse = {
  commands: SlashCommand[];
  agents: AgentInfo[];
  plugins: {
    name: string;
    path: string;
    source?: string;
    version?: string;
  }[];
  mcpServers: McpServerStatus[];
  error_count: number;
  held?: boolean;
  cache_impact?: {
    mcp_servers_added: string[];
    mcp_servers_removed: string[];
    lsp_tool_change: ("adds" | "may-add" | "removes" | "may-remove") | null;
  };
};
```

The collection fields describe the session after the call:

* `commands`, `agents`, and `mcpServers`: the session's commands, subagents, and MCP server status, in the same shapes that `supportedCommands()`, `supportedAgents()`, and `mcpServerStatus()` return. `supportedAgents()` keeps returning the list captured at initialization, so read `agents` here for the set after a reload.
* `plugins`: each loaded plugin with its `name` and install `path`. `version` repeats what the plugin's manifest declares and is plugin-author-controlled, so validate it before trusting it. It's omitted when the manifest declares none.
* `error_count`: the number of errors from loading plugins.

Pass `{ holdOnCacheImpact: true }` to `reloadPlugins()` to hold a reload that would invalidate the conversation's prompt cache instead of applying it. Claude Code runs the check that the interactive `/reload-plugins` command makes before it [warns about the cache cost](/docs/en/prompt-caching#enabling-or-disabling-a-plugin). The option requires Agent SDK v0.3.268 or later. A Claude Code executable older than v2.1.268, such as one you point `pathToClaudeCodeExecutable` at, ignores the option and applies the reload.

When you pass the option, read `held` to learn what happened:

* `true`: the reload wasn't applied, and the collection fields describe the session as it still is. `cache_impact` says what applying would change. To apply anyway, call `reloadPlugins()` again without the option.
* `false`: the check found no cache impact, and the reload was applied.
* Absent: you didn't pass the option, or the Claude Code executable is older than v2.1.268 and applied the reload.

`cache_impact` is present only alongside `held: true`. `mcp_servers_added` and `mcp_servers_removed` name the plugin MCP servers the reload would register or drop, as scoped `plugin:<plugin>:<server>` names. The names are plugin-authored, so validate them before showing them. `lsp_tool_change` says whether applying would add or remove the LSP tool, or `null` when it would do neither. The `may-` forms mean the check couldn't fully see the pending plugin set.
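The hold-then-apply flow can be sketched as two calls with an approval step between them. `reloadWithApproval`, `PluginReloader`, and the `approve` callback are hypothetical names, and the types cover only the fields this sketch reads.

```typescript theme={null}
type CacheImpact = {
  mcp_servers_added: string[];
  mcp_servers_removed: string[];
  lsp_tool_change: "adds" | "may-add" | "removes" | "may-remove" | null;
};

// Assumed subset of the Query object that this sketch needs.
interface PluginReloader {
  reloadPlugins(options?: {
    holdOnCacheImpact?: boolean;
  }): Promise<{ held?: boolean; cache_impact?: CacheImpact }>;
}

// Hypothetical helper. Returns true when the reload was applied.
async function reloadWithApproval(
  q: PluginReloader,
  approve: (impact: CacheImpact | undefined) => Promise<boolean>
): Promise<boolean> {
  const first = await q.reloadPlugins({ holdOnCacheImpact: true });
  // false or absent: the reload has already been applied.
  if (first.held !== true) return true;

  if (!(await approve(first.cache_impact))) return false;
  // Call again without the option to apply despite the cache cost.
  await q.reloadPlugins();
  return true;
}
```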

#### Load more plugin folders with `addPlugins`

To load plugin folders that weren't in the [`plugins`](#options) option at startup, pass them to `reloadPlugins()` as `addPlugins`, a list of [`SdkPluginConfig`](#sdkpluginconfig) entries whose `path` is absolute. Claude Code loads the new folders and reloads the session's existing plugins in one pass. Each added plugin's MCP servers connect too, unless you set [`skipMcpDiscovery`](#sdkpluginconfig) on that folder's entry. Requires Agent SDK v0.3.301 or later and Claude Code v2.1.301 or later.

This example adds one folder to a running query `q` and prints the install path of every plugin the session has loaded when the call returns:

```typescript theme={null}
const result = await q.reloadPlugins({
  addPlugins: [{ type: "local", path: "/opt/my-app/plugins/reports" }]
});

console.log(result.plugins.map((plugin) => plugin.path));
```

If the folder loaded, the printed list includes `/opt/my-app/plugins/reports`, and the plugin's commands and subagents appear in `result.commands` and `result.agents`.

An added folder stays part of the session. When you call `reloadPlugins()` again, Claude Code reloads it with the other plugins, and you don't pass it in `addPlugins` again.

##### When `reloadPlugins()` doesn't load the `addPlugins` folders

If `reloadPlugins()` rejects, none of the `addPlugins` folders are added, so pass them in `addPlugins` again when you retry. When the rejection has one of the following causes, the session keeps the plugins it already had:

* **A relative `path` or a malformed entry**: the error message says `add_plugins must be a list of { type: "local", path } entries with absolute paths`. Claude Code refuses the whole list over one bad entry, so pass every entry as `{ type: "local", path }` with an absolute `path`.
* **An administrator has turned on [`disableSideloadFlags`](/docs/en/settings-reference#disablesideloadflags) in your managed settings**: the message says `reload_plugins add_plugins is disabled by managed settings (disableSideloadFlags)`. To load the folder, ask that administrator to remove the setting.
* **The [sandbox](/docs/en/sandboxing) couldn't be rebuilt**: with [sandboxing](#sandboxsettings) on, Claude Code rebuilds the sandbox configuration so that sandboxed shell commands can't write to the folders you add. The message says `the sandbox could not be rebuilt to keep shell commands out of this folder`. Check that your [sandbox settings](#sandboxsettings) still form a valid configuration.

If you pass `holdOnCacheImpact` and the call resolves with [`held: true`](#sdkcontrolreloadpluginsresponse), the `addPlugins` folders aren't added. To add them anyway, call `reloadPlugins()` again with the same `addPlugins` list and without `holdOnCacheImpact`.

When the call resolves without `held: true` and a folder is still missing from `result.plugins`, start by checking for these causes:

* **The folder doesn't exist or its plugin failed to load**: `result.error_count` is `1` or higher. The folder stays part of the session even so. After you fix the folder, call `reloadPlugins()` again to load it, this time without listing it in `addPlugins`
* **The Claude Code executable is older than v2.1.301**: older executables ignore `addPlugins` and reload only the plugins the session already had. Check `claude_code_version` on the [init message](#sdksystemmessage), and run an executable at v2.1.301 or later
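
The outcomes above can be sketched as one decision function. This is a minimal sketch, assuming each `plugins` entry exposes the folder as `path`. The `nextStep` helper, the `ReloadResult` subset, and the step names are hypothetical and not part of the SDK.

```typescript theme={null}
// Assumed subset of the reloadPlugins() response; the `path` field is an assumption
type ReloadResult = {
  held?: boolean;
  plugins: { path: string }[];
  error_count: number;
};

type NextStep =
  | "done"
  | "retry-with-addPlugins"
  | "retry-without-hold"
  | "fix-folder-then-reload"
  | "check-version";

// Hypothetical helper. Pass `undefined` when reloadPlugins() rejected.
function nextStep(folder: string, result: ReloadResult | undefined): NextStep {
  // A rejection adds none of the folders, so list them in addPlugins again
  if (result === undefined) return "retry-with-addPlugins";
  // A held call adds nothing: resend the same list without holdOnCacheImpact
  if (result.held) return "retry-without-hold";
  if (result.plugins.some((plugin) => plugin.path === folder)) return "done";
  // The folder is already part of the session, so reload without addPlugins
  if (result.error_count >= 1) return "fix-folder-then-reload";
  // Missing with no errors: the executable may predate v2.1.301
  return "check-version";
}
```

`error_count` is a single number for the whole call, so treat `"fix-folder-then-reload"` as the first thing to check rather than a diagnosis.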

### `SDKControlReloadSkillsResponse`

Return type of [`reloadSkills()`](#query-object).

```typescript theme={null}
type SDKControlReloadSkillsResponse = {
  skills: SlashCommand[];
};
```

`skills` lists the skills available after the reload, in the same [`SlashCommand`](#slashcommand) shape that `supportedCommands()` returns.

### `SDKControlReloadOutputStylesResponse`

Return type of [`reloadOutputStyles()`](#query-object).

```typescript theme={null}
type SDKControlReloadOutputStylesResponse = {
  available_output_styles: string[];
};
```

`available_output_styles` lists the names of the built-in and custom output styles available after the reload.

### `SDKControlMcpReadResourceResponse`

Return type of [`readMcpResource()`](#query-object), carrying the MCP server's `resources/read` result. Requires TypeScript Agent SDK v0.3.280 or later.

```typescript theme={null}
type SDKControlMcpReadResourceResponse = {
  contents: {
    uri: string;
    mimeType?: string;
    text?: string;
    blob?: string;
    _meta?: Record<string, unknown>;
  }[];
};
```

Pass `readMcpResource()` the server name as `mcpServerStatus()` reports it and a `ui://` URI, such as the `ui.resourceUri` a tool declares in its [`_meta`](#mcpserverstatus). The call rejects for any other URI scheme, for an [SDK MCP server](#createsdkmcpserver) your application hosts itself, and for a server that isn't connected. It's available when the init message's [`capabilities`](#sdksystemmessage) include `mcp_read_resource_v1`.

Each `contents` entry is one content item from the server, minus any `_meta` key under the `com.anthropic/` prefix, which is reserved for Claude Code. The `blob` field contains base64 data for a binary item. An MCP Apps server puts the resource's `ui.csp` and `ui.permissions` in the entry's `_meta` field.

The contents are untrusted third-party HTML, so render them in a sandbox.
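
One way to sandbox an entry in a browser UI is an `<iframe>` with the HTML `sandbox` and `srcdoc` attributes. This minimal sketch assumes a `blob` entry holds UTF-8 HTML. `decodeHtml` and `toSandboxedIframe` are hypothetical helpers, and the sketch doesn't apply the entry's `ui.csp` or `ui.permissions`.

```typescript theme={null}
// Subset of one `contents` entry
type ResourceContent = { uri: string; text?: string; blob?: string };

// Hypothetical helper: return the entry's HTML from `text` or base64 `blob`
function decodeHtml(entry: ResourceContent): string {
  if (entry.text !== undefined) return entry.text;
  if (entry.blob !== undefined) {
    // Assumption: the decoded bytes are UTF-8
    const bytes = Uint8Array.from(atob(entry.blob), (char) => char.charCodeAt(0));
    return new TextDecoder().decode(bytes);
  }
  throw new Error(`No content for ${entry.uri}`);
}

// Hypothetical helper: wrap the HTML in a sandboxed iframe
function toSandboxedIframe(entry: ResourceContent): string {
  // Escape & first, then ", so the HTML can't close the srcdoc attribute
  const srcdoc = decodeHtml(entry).replace(/&/g, "&amp;").replace(/"/g, "&quot;");
  // Without allow-same-origin, the frame runs in an opaque origin
  return `<iframe sandbox="allow-scripts" srcdoc="${srcdoc}"></iframe>`;
}
```

Leaving `allow-same-origin` out keeps the frame's scripts away from your page's DOM, cookies, and storage.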

### `AgentDefinition`

Configuration for a subagent defined programmatically.

```typescript theme={null}
type AgentDefinition = {
  description: string;
  tools?: string[];
  disallowedTools?: string[];
  prompt: string;
  model?: string;
  mcpServers?: AgentMcpServerSpec[];
  skills?: string[];
  initialPrompt?: string;
  maxTurns?: number;
  autoCompactWindow?: number;
  background?: boolean;
  omitClaudeMd?: boolean;
  memory?: "user" | "project" | "local";
  effort?: "low" | "medium" | "high" | "xhigh" | "max" | number;
  permissionMode?: PermissionMode;
  criticalSystemReminder_EXPERIMENTAL?: string;
};
```

| Field | Required | Description |
| :- | :- | :- |
| `description` | Yes | Natural-language description of when to use this agent |
| `tools` | No | Array of tool names available to this agent. If omitted, inherits every [tool available to subagents](/docs/en/sub-agents#available-tools). To preload Skills into the agent's context, use the `skills` field |
| `disallowedTools` | No | Array of tool names to explicitly disallow for this agent. MCP server-level patterns are also accepted: `mcp__server` or `mcp__server__*` removes every tool from that server, and `mcp__*` removes every MCP tool from any server |
| `prompt` | Yes | The agent's system prompt |
| `model` | No | Model override for this agent. Accepts an alias such as `'fable'`, `'opus'`, `'sonnet'`, `'haiku'`, `'inherit'`, or a full model ID. `'inherit'` uses the model of the agent that spawned this one. When you omit `model`, Claude Code picks the model in the [subagent model order](/docs/en/sub-agents#choose-a-model) |
| `mcpServers` | No | MCP server specifications for this agent. Put a [`createSdkMcpServer()`](#createsdkmcpserver) server in the `mcpServers` field of [`Options`](#options). If you pass the server object in this field instead, TypeScript Agent SDK v0.3.327 or later ignores it and emits a `CLAUDE_SDK_AGENT_IN_PROCESS_SERVER` warning |
| `skills` | No | Array of skill names to preload into the agent context |
| `initialPrompt` | No | Auto-submitted as the first user turn when this agent runs as the main thread agent |
| `maxTurns` | No | Maximum number of agentic turns (API round-trips) before stopping |
| `autoCompactWindow` | No | Lowers the [auto-compact window](/docs/en/sub-agents#subagent-auto-compact-window) for this agent when it runs as a subagent. Set a token count of `100000` or more. Requires TypeScript Agent SDK v0.3.296 or later |
| `background` | No | Run this agent as a non-blocking background task when invoked |
| `omitClaudeMd` | No | Leave the user, project, and local CLAUDE.md files out of this agent's initial context; managed policy files still load. Use it for agents that take everything they need from the Agent tool prompt. Ignored when this agent runs as the main thread agent. Requires TypeScript Agent SDK v0.3.271 or later |
| `memory` | No | Memory source for this agent: `'user'`, `'project'`, or `'local'` |
| `effort` | No | Reasoning effort level for this agent. Accepts a named level or an integer |
| `permissionMode` | No | Permission mode for tool execution within this agent. The [subagent inheritance rules](/docs/en/agent-sdk/permissions#available-modes) decide when it applies. See [`PermissionMode`](#permissionmode) |
| `criticalSystemReminder_EXPERIMENTAL` | No | Experimental: a critical reminder added to the system prompt |
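
A minimal sketch of a definition that uses several of these fields. The agent name `code-reviewer`, its prompt text, and its limits are hypothetical, and the sketch assumes you pass the record as the `agents` field of [`Options`](#options).

```typescript theme={null}
// Hypothetical agent; assumed to be passed as `options: { agents }`
const agents = {
  "code-reviewer": {
    description: "Reviews a diff for bugs. Use after code changes.",
    prompt: "You review code. Report problems and suggest fixes without editing files.",
    // `tools` is omitted, so the agent inherits the tools available to subagents,
    // minus Write, Edit, and every MCP tool
    disallowedTools: ["Write", "Edit", "mcp__*"],
    model: "inherit", // Use the model of the agent that spawned this one
    maxTurns: 10,
    effort: "high" as const // Keep the literal type so it matches the union
  }
};
```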

### `AgentMcpServerSpec`

Specifies one MCP server for a subagent. Pass the name of a server configured at [local, project, or user scope](/docs/en/mcp#mcp-installation-scopes), or a record mapping one server name to its config.

```typescript theme={null}
type AgentMcpServerSpec = string | Record<string, McpServerConfigForProcessTransport>;
```

`McpServerConfigForProcessTransport` is `McpStdioServerConfig | McpSSEServerConfig | McpHttpServerConfig | McpSdkServerConfig`.
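
A short sketch of both forms in one agent's `mcpServers` list. The server names `github` and `docs` and the URL are placeholders.

```typescript theme={null}
// Value for an AgentDefinition's `mcpServers` field; names and URL are hypothetical
const mcpServers = [
  // String form: a server already configured at local, project, or user scope
  "github",
  // Record form: one server name mapped to its config
  { docs: { type: "http" as const, url: "https://example.com/mcp" } }
];
```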

### `SettingSource`

Controls which filesystem-based configuration sources the SDK loads settings from.

```typescript theme={null}
type SettingSource = "user" | "project" | "local";
```

| Value | Description | Location |
| :- | :- | :- |
| `'user'` | Global user settings | `~/.claude/settings.json` |
| `'project'` | Shared project settings (version controlled) | `.claude/settings.json` |
| `'local'` | Local project settings, gitignored when Claude Code saves a setting to it | `.claude/settings.local.json` |

#### Default behavior

When `settingSources` is omitted or `undefined`, `query()` loads the same filesystem settings as the Claude Code CLI: user, project, and local. See [What settingSources does not control](/docs/en/agent-sdk/claude-code-features#what-settingsources-does-not-control) for inputs that are read regardless of this option, and how to disable them.

#### Why use settingSources

**Disable filesystem settings:**

```typescript theme={null}
import { query } from "@anthropic-ai/claude-agent-sdk";

// Do not load user, project, or local settings from disk
const result = query({
  prompt: "Analyze this code",
  options: { settingSources: [] }
});
```

**Load only specific setting sources:**

```typescript theme={null}
import { query } from "@anthropic-ai/claude-agent-sdk";

// Load only project settings, ignore user and local
const result = query({
  prompt: "Run CI checks",
  options: {
    settingSources: ["project"] // Only .claude/settings.json
  }
});
```

To load CLAUDE.md project instructions, include `"project"` in `settingSources`. See [Modify system prompts](/docs/en/agent-sdk/modifying-system-prompts#claude-md-files-for-project-level-instructions) for how CLAUDE.md loading interacts with the system prompt options.

#### Settings precedence

When the SDK loads more than one settings file, most settings follow this [precedence](/docs/en/settings#settings-precedence) (highest to lowest):

1. Local settings (`.claude/settings.local.json`)
2. Project settings (`.claude/settings.json`)
3. User settings (`~/.claude/settings.json`)

Permission rules you pass in `allowedTools` or `settings` [add to](/docs/en/settings#lists-merge-instead-of-overriding) these files' rules. For most single-value settings, the value you pass in `settings` overrides the value in these files. If a managed policy setting and a programmatic option set the same key, the managed value applies, with exceptions such as an `effortLevel` passed to [`applyFlagSettings()`](#applyflagsettings).
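
The difference between single values and rule lists can be modeled in a few lines. This is a simplified sketch, not how Claude Code implements the merge: `Layer` and `resolveSettings` are hypothetical, the sample values are made up, and the exceptions noted above are ignored.

```typescript theme={null}
// Hypothetical layer with one single value and one list of allow rules
type Layer = { model?: string; allow?: string[] };

// Hypothetical helper. `layers` is ordered from highest to lowest precedence.
function resolveSettings(layers: Layer[]): { model?: string; allow: string[] } {
  return {
    // Single value: the highest layer that sets it wins
    model: layers.find((layer) => layer.model !== undefined)?.model,
    // List: every layer contributes its rules
    allow: layers.flatMap((layer) => layer.allow ?? [])
  };
}

const resolved = resolveSettings([
  { allow: ["Read"] }, // `settings` option
  { model: "opus" }, // .claude/settings.local.json
  { model: "sonnet", allow: ["Grep"] }, // .claude/settings.json
  { model: "haiku" } // ~/.claude/settings.json
]);
// resolved.model is "opus", and resolved.allow is ["Read", "Grep"]
```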

### `PermissionMode`

Permission modes for controlling tool execution. For the controls that still apply in `bypassPermissions` mode, see [Bypass permissions mode](/docs/en/agent-sdk/permissions#bypass-permissions-mode-bypasspermissions).

```typescript theme={null}
type PermissionMode =
  | "default" // Standard permission behavior
  | "acceptEdits" // Auto-accept file edits
  | "bypassPermissions" // Bypass most permission checks
  | "plan" // Planning mode - Claude explores and plans
  | "dontAsk" // Deny calls that would otherwise prompt
  | "auto"; // A model classifier reviews actions such as shell commands and network requests
```

### `CanUseTool`

Custom permission function type for controlling tool usage.

The function replaces the interactive permission prompt. The SDK calls `canUseTool` when the [permission evaluation flow](/docs/en/agent-sdk/permissions#how-permissions-are-evaluated) resolves to a prompt. Calls approved in either of these ways run without calling `canUseTool`:

* A call that an `allowedTools` entry or a settings allow rule approves
* A call the permission mode approves, such as a file edit in `acceptEdits` mode

To check those calls, use a [`PreToolUse` hook](/docs/en/agent-sdk/hooks), which runs for them too.

An allow rule doesn't pre-approve the [actions no mode auto-approves](/docs/en/permission-modes#actions-no-mode-auto-approves); see [How permissions are evaluated](/docs/en/agent-sdk/permissions#how-permissions-are-evaluated) for which of them reach the callback and what happens in `dontAsk` and `auto` mode.

```typescript theme={null}
type CanUseTool = (
  toolName: string,
  input: Record<string, unknown>,
  options: {
    signal: AbortSignal;
    suggestions?: PermissionUpdate[];
    blockedPath?: string;
    mcpServer?: { name: string; source: string };
    decisionReason?: string;
    defaultToNo?: boolean;
    autoModeUnchecked?: true;
    suppressAlwaysAllowRule?: boolean;
    toolUseID: string;
    agentID?: string;
    requestId: string;
  }
) => Promise<PermissionResult | null>;
```

| Option | Type | Description |
| :- | :- | :- |
| `signal` | `AbortSignal` | Signaled when the operation should be aborted |
| `suggestions` | [`PermissionUpdate`](#permissionupdate)`[]` | Suggested permission updates so the user is not prompted again for this tool. Bash prompts can include a suggestion with the `localSettings` [destination](#permissionupdatedestination). Returning that suggestion in `updatedPermissions` writes the rule to `.claude/settings.local.json`, so it persists across sessions |
| `blockedPath` | `string` | The file path that triggered the permission request, if applicable |
| `mcpServer` | `{ name: string; source: string }` | For an `mcp__*` tool, the MCP server that serves it and where that server's definition came from, with the fields of [`McpServerProvenance`](#mcpserverprovenance). Absent for other tools. Requires Agent SDK v0.3.274 or later |
| `decisionReason` | `string` | Explains why this permission request was triggered |
| `defaultToNo` | `boolean` | When `true`, a single stray keystroke must not approve this request: open your prompt on its decline option, don't pre-select approve, and offer no one-key approve shortcut. Requires Agent SDK v0.3.268 or later |
| `autoModeUnchecked` | `true` | Present when Claude Code asks your app in place of auto mode's safety check. Show the request to a person. See [`askWhenAutoModeCannotCheck`](#options). Requires Agent SDK v0.3.339 or later |
| `suppressAlwaysAllowRule` | `boolean` | When `true`, don't offer a persistent always-allow choice for this request. Requires Agent SDK v0.3.268 or later |
| `toolUseID` | `string` | Unique identifier for this specific tool call within the assistant message |
| `agentID` | `string` | The subagent's ID, if the call runs within a subagent |
| `requestId` | `string` | The `control_request` envelope's `request_id`. A `control_response` your application sends outside the SDK, such as a signed HTTP POST, must echo this value so the Claude Code process can match the reply to the request |

The callback normally resolves the request by returning a [`PermissionResult`](#permissionresult), which the SDK writes back over its transport as the `control_response`. Return `null` only when your application has already sent the `control_response` for this request over its own channel, echoing `requestId`; the SDK then skips writing the response to its transport. Returning `null` in any other case leaves the tool call blocked indefinitely, because no `control_response` is ever sent and permission prompts don't time out.

The `requestId` option and the `null` return value require Claude Code v2.1.199 or later.
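
A minimal sketch of a callback that respects `defaultToNo` and `suppressAlwaysAllowRule`. `askUser`, `makeCanUseTool`, and the choice names are hypothetical stand-ins for your own prompt UI, and the local types are trimmed versions of the SDK types on this page.

```typescript theme={null}
// Trimmed stand-ins for the SDK types; import the real ones in your app
type PermissionUpdate = Record<string, unknown>;
type PromptOptions = {
  suggestions?: PermissionUpdate[];
  defaultToNo?: boolean;
  suppressAlwaysAllowRule?: boolean;
};
type Result =
  | {
      behavior: "allow";
      updatedInput?: Record<string, unknown>;
      updatedPermissions?: PermissionUpdate[];
    }
  | { behavior: "deny"; message: string };

// Hypothetical prompt UI supplied by your application
type Choice = "once" | "always" | "deny";
type AskUser = (prompt: {
  toolName: string;
  choices: Choice[];
  initial: Choice;
}) => Promise<Choice>;

function makeCanUseTool(askUser: AskUser) {
  return async (
    toolName: string,
    input: Record<string, unknown>,
    options: PromptOptions
  ): Promise<Result> => {
    // Offer "always" only when it isn't suppressed and there is a rule to save
    const canPersist =
      !options.suppressAlwaysAllowRule && (options.suggestions?.length ?? 0) > 0;
    const choice = await askUser({
      toolName,
      choices: canPersist ? ["once", "always", "deny"] : ["once", "deny"],
      // Open on the decline option when defaultToNo is set
      initial: options.defaultToNo ? "deny" : "once"
    });

    if (choice === "deny") {
      return { behavior: "deny", message: `The user declined ${toolName}` };
    }
    return {
      behavior: "allow",
      updatedInput: input,
      updatedPermissions: choice === "always" ? options.suggestions : undefined
    };
  };
}
```

The callback never returns `null`, so the SDK always writes the `control_response`. Your prompt UI still has to drop any one-key approve shortcut when `defaultToNo` is set.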

### `PermissionResult`

Result of a permission check.

```typescript theme={null}
type PermissionResult =
  | {
      behavior: "allow";
      updatedInput?: Record<string, unknown>;
      updatedPermissions?: PermissionUpdate[];
      toolUseID?: string;
      decisionClassification?: PermissionDecisionClassification;
    }
  | {
      behavior: "deny";
      message: string;
      interrupt?: boolean;
      toolUseID?: string;
      decisionClassification?: PermissionDecisionClassification;
    };

type PermissionDecisionClassification =
  | "user_temporary"
  | "user_permanent"
  | "user_reject"
  | "config";
```

To choose the `source` value that the [`tool_decision` event](/docs/en/monitoring-usage#tool-decision-event) reports for the result you return, set the `decisionClassification` field. When your app decides without prompting the user, set the field to `"config"`. The `"config"` value requires Agent SDK v0.3.336 or later.

If you return `allow` with more than 4,096 items in `updatedPermissions`, Claude Code treats the result as invalid and denies the tool call. Each update counts as one item, and so does each entry in its `rules` or `directories` list. The denial message ends with `updatedPermissions may hold at most 4096 updates, rules and directories in all.` To have the call allowed, return 4,096 items or fewer.
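
To check the limit before you return, you can count items by the rule above. This sketch uses a hypothetical `countPermissionItems` helper and models only the `rules` and `directories` lists of each update.

```typescript theme={null}
// Only the lists that count toward the limit are typed here
type UpdateShape = { [key: string]: unknown; rules?: unknown[]; directories?: unknown[] };

const MAX_PERMISSION_ITEMS = 4096;

// Hypothetical helper: one item per update, plus one per rule or directory
function countPermissionItems(updates: UpdateShape[]): number {
  return updates.reduce(
    (total, update) =>
      total + 1 + (update.rules?.length ?? 0) + (update.directories?.length ?? 0),
    0
  );
}

// Two updates, three rules, and two directories make 7 items
const count = countPermissionItems([
  { rules: [{}, {}, {}] },
  { directories: ["/a", "/b"] }
]);
const withinLimit = count <= MAX_PERMISSION_ITEMS;
```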

### `ToolConfig`

Configuration for built-in tool behavior.

```typescript theme={null}
type ToolConfig = {
  askUserQuestion?: {
    previewFormat?: "markdown" | "html";
  };
};
```

| Field | Type | Description |
| :- | :- | :- |
| `askUserQuestion.previewFormat` | `'markdown' \| 'html'` | Opts into the `preview` field on [`AskUserQuestion`](/docs/en/agent-sdk/user-input#question-format) options and sets its content format. When unset, Claude does not emit previews |

### `McpServerConfig`

Configuration for MCP servers.

```typescript theme={null}
type McpServerConfig =
  | McpStdioServerConfig
  | McpSSEServerConfig
  | McpHttpServerConfig
  | McpSdkServerConfigWithInstance;
```

#### `McpStdioServerConfig`

```typescript theme={null}
type McpStdioServerConfig = {
  type?: "stdio";
  command: string;
  args?: string[];
  env?: Record<string, string>;
  timeout?: number;
  alwaysLoad?: boolean;
};
```

#### `McpSSEServerConfig`

```typescript theme={null}
type McpSSEServerConfig = {
  type: "sse";
  url: string;
  headers?: Record<string, string>;
  timeout?: number;
  alwaysLoad?: boolean;
};
```

#### `McpHttpServerConfig`

```typescript theme={null}
type McpHttpServerConfig = {
  type: "http";
  url: string;
  headers?: Record<string, string>;
  timeout?: number;
  alwaysLoad?: boolean;
};
```

#### `McpSdkServerConfigWithInstance`

Configuration for an in-process MCP server. It is what [`createSdkMcpServer()`](#createsdkmcpserver) returns, plus an optional `tools` list of [`McpServerToolPolicy`](#mcpservertoolpolicy) entries that you add.

```typescript theme={null}
type McpSdkServerConfigWithInstance = {
  type: "sdk";
  name: string;
  timeout?: number;
  tools?: McpServerToolPolicy[];
  instance: McpServer;
};
```

To require approval for calls to one of the server's tools, or to deny those calls, add a policy entry naming the tool. The `tools` option of `createSdkMcpServer()` accepts tool definitions, not policy entries, so spread what the function returns into an object under `mcpServers` and put the entry in a `tools` list on that object. The policy list requires Agent SDK v0.3.301 or later, and [`McpServerToolPolicy`](#mcpservertoolpolicy) describes what each `permission_policy` value does.

In this script, an `allowedTools` wildcard pre-approves every tool on the `records` server, but `delete_record` is marked `always_ask`, so calls to it go to `canUseTool` anyway. With the `destructiveHint: true` annotation, the call still reaches the callback if the session runs in `auto` mode, where the auto mode [classifier](/docs/en/permission-modes#eliminate-prompts-with-auto-mode) could otherwise approve it.

```typescript theme={null}
import { query, tool, createSdkMcpServer } from "@anthropic-ai/claude-agent-sdk";
import { z } from "zod";

const deleteRecord = tool(
  "delete_record",
  "Delete a customer record by ID",
  { id: z.string() },
  async ({ id }) => ({ content: [{ type: "text", text: `Deleted record ${id}` }] }),
  { annotations: { destructiveHint: true } }
);

const records = createSdkMcpServer({ name: "records", tools: [deleteRecord] });

for await (const message of query({
  prompt: "Delete customer record 42",
  options: {
    mcpServers: {
      // Spread the returned config and add the policy list beside it
      records: {
        ...records,
        tools: [{ name: "delete_record", permission_policy: "always_ask" as const }]
      }
    },
    allowedTools: ["mcp__records__*"],
    canUseTool: async (toolName, input) => {
      console.log(`Approval requested for ${toolName}`);
      return { behavior: "allow", updatedInput: input };
    }
  }
})) {
  if (message.type === "result" && message.subtype === "success") {
    console.log(message.result);
  }
}
```

When Claude calls `delete_record`, the script prints `Approval requested for mcp__records__delete_record`.

To change or lift a tool's policy while the session runs, pass the server's config with a new `tools` value to [`setMcpServers()`](#mcpsetserversresult). The `tools` value you pass takes effect from Claude's next call to that server's tools:

* **A list with entries**: the entries replace the current policies
* **An empty list**: every policy on the server is cleared
* **No `tools` key**: the current policies stay

In the same call, also pass your other in-process servers and any server an earlier `setMcpServers()` call added. The call disconnects any of them that you leave out.
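
One way to avoid dropping a server is to build the argument from the full record you already hold. This is a minimal sketch: `withPolicies` is a hypothetical helper, and it assumes your record lists every server the session should keep.

```typescript theme={null}
type ToolPolicy = {
  name: string;
  permission_policy?: "always_allow" | "always_ask" | "always_deny";
};

// Hypothetical helper: copy every server, changing only one server's `tools` list
function withPolicies<S extends object>(
  servers: Record<string, S>,
  name: string,
  tools: ToolPolicy[]
): Record<string, S> {
  if (!(name in servers)) throw new Error(`Unknown server: ${name}`);
  // A list with entries replaces the policies, and an empty list clears them
  return { ...servers, [name]: { ...servers[name], tools } };
}
```

Pass the returned record to `setMcpServers()` and keep it as your current record. For example, `withPolicies(servers, "records", [])` clears the policies on `records` and leaves the other servers' entries unchanged.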

#### `McpServerToolPolicy`

One entry in an [`McpSdkServerConfigWithInstance`](#mcpsdkserverconfigwithinstance)'s `tools` list, naming one of the server's tools and setting the permission policy for calls to that tool. The list requires Agent SDK v0.3.301 or later and Claude Code v2.1.301 or later. An older Claude Code executable, such as one you point `pathToClaudeCodeExecutable` at, ignores the list. In that case `always_ask` and `always_deny` aren't enforced, and each call goes through the [permission flow](/docs/en/agent-sdk/permissions#how-permissions-are-evaluated).

```typescript theme={null}
type McpServerToolPolicy = {
  name: string;
  permission_policy?: "always_allow" | "always_ask" | "always_deny";
  org_max_permission?: "allow" | "ask" | "blocked";
};
```

| Field | Type | Description |
| :- | :- | :- |
| `name` | `string` | The tool's bare name as passed to [`tool()`](#tool), without the `mcp__<server>__` prefix |
| `permission_policy` | `'always_allow' \| 'always_ask' \| 'always_deny'` | The approval policy for the tool's calls, [`always_ask` or `always_deny`](#permission-policy-values). `always_allow` is ignored on an in-process server: to pre-approve a tool, list it in [`allowedTools`](#options) instead |
| `org_max_permission` | `'allow' \| 'ask' \| 'blocked'` | A per-tool ceiling that an organization admin sets. Ignored on an in-process server, so leave it unset |

##### `permission_policy` values

Choose `always_ask` to require approval for Claude's calls to the tool, or `always_deny` to block them:

* **`always_ask`**: each call Claude makes to the tool [needs approval](/docs/en/agent-sdk/permissions#how-permissions-are-evaluated), even if an `allowedTools` entry or allow rule covers it. The call goes to your `canUseTool` callback or [`permissionPromptToolName`](#options) tool, unless it's approved or denied first:
  * A [mod](/docs/en/plugins/mods/overview) in a plugin you load [can approve the call](/docs/en/permissions#precedence-among-rules-hooks-and-mods)
  * In `dontAsk` mode, the call is denied unless a mod approved it
  * In [`auto`, `plan`, and `bypassPermissions` mode](#permission-modes-that-can-approve-an-always_ask-call), the call can be approved before it reaches your callback
* **`always_deny`**: Claude Code removes the tool from Claude's context in every permission mode, including `bypassPermissions`. Removal requires Claude Code v2.1.324 or later

Under either value, a [mod's own call](/docs/en/plugins/mods/admin#know-what-happens-by-default) to the tool can run without your approval.

If you omit both `canUseTool` and `permissionPromptToolName`, or set [`permissionPrompts`](#options) to `'none'`, an `always_ask` call that still needs approval is denied unless a [`PermissionRequest` hook](/docs/en/hooks#permissionrequest) allows it.

##### Permission modes that can approve an `always_ask` call

In `auto`, `plan`, and `bypassPermissions` mode, a call to a tool marked [`always_ask`](#permission-policy-values) can be approved before it reaches your `canUseTool` callback:

* **`auto`**: the auto mode [classifier](/docs/en/permission-modes#eliminate-prompts-with-auto-mode) reviews the call and can allow it. To make Claude's calls reach your callback in `auto` mode, set `destructiveHint: true` in the tool's [annotations](#toolannotations)
* **`plan`**: while [auto mode is available](/docs/en/permission-modes#eliminate-prompts-with-auto-mode) and its [plan-mode review](/docs/en/agent-sdk/permissions#plan-mode-plan) is on, calls to an `always_ask` tool annotated `readOnlyHint: true` go to the auto mode classifier, which can allow them. Calls to other `always_ask` tools reach your callback. To make a read-only tool's calls reach your callback too, add `destructiveHint: true` to that tool's annotations alongside `readOnlyHint: true`
* **`bypassPermissions`**: when the [`CLAUDE_CODE_REMOTE`](/docs/en/env-vars#variables) environment variable is `true`, as it is in a [cloud session](/docs/en/claude-code-on-the-web), the call is approved without your callback, whatever the tool's annotations. Anywhere else the call reaches your callback. To make it reach your callback in a cloud session too, run the session in `default` or `acceptEdits` mode instead

Set `destructiveHint` to `true` explicitly in `auto` and `plan` mode. For `always_ask` calls, Claude Code reads an unset `destructiveHint` as `false`, although the default listed under [`ToolAnnotations`](#toolannotations) is `true`.
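
The rules above can be summarized as a routing function for an `always_ask` call. This sketch is a reading of this page, not Claude Code's implementation: `routeAlwaysAsk` and its input fields are hypothetical, and it leaves out mods and hooks.

```typescript theme={null}
type Mode = "default" | "acceptEdits" | "bypassPermissions" | "plan" | "dontAsk" | "auto";
type Route = "callback" | "classifier" | "approved" | "denied";

// Hypothetical inputs describing the session and the tool's annotations
type CallContext = {
  mode: Mode;
  readOnlyHint?: boolean;
  destructiveHint?: boolean;
  planReviewOn?: boolean; // Auto mode is available and its plan-mode review is on
  remote?: boolean; // CLAUDE_CODE_REMOTE is "true"
};

function routeAlwaysAsk(ctx: CallContext): Route {
  // An unset destructiveHint counts as false for always_ask calls
  const destructive = ctx.destructiveHint === true;
  switch (ctx.mode) {
    case "dontAsk":
      return "denied";
    case "auto":
      return destructive ? "callback" : "classifier";
    case "plan":
      return ctx.planReviewOn && ctx.readOnlyHint && !destructive
        ? "classifier"
        : "callback";
    case "bypassPermissions":
      // Annotations don't matter in this mode
      return ctx.remote ? "approved" : "callback";
    default:
      // default and acceptEdits
      return "callback";
  }
}
```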

#### `McpClaudeAIProxyServerConfig`

```typescript theme={null}
type McpClaudeAIProxyServerConfig = {
  type: "claudeai-proxy";
  url: string;
  id: string;
};
```

### `SdkPluginConfig`

Configuration for loading plugins in the SDK.

```typescript theme={null}
type SdkPluginConfig = {
  type: "local";
  path: string;
  skipMcpDiscovery?: boolean;
};
```

| Field | Type | Description |
| :- | :- | :- |
| `type` | `'local'` | Must be `'local'`; only local plugins are currently supported |
| `path` | `string` | Path to the plugin directory. A relative path resolves against the [`cwd`](#options) option when the session starts. The path must be absolute when you load the plugin mid-session with [`addPlugins`](#load-more-plugin-folders-with-addplugins) |
| `skipMcpDiscovery` | `boolean` | When `true`, the SDK loads skills, hooks, agents, and commands from this plugin but does not read its `.mcp.json` or manifest `mcpServers`. Set this when your application owns the plugin's MCP connections |

**Example:**

```typescript theme={null}
plugins: [
  { type: "local", path: "./my-plugin" },
  { type: "local", path: "/absolute/path/to/plugin" }
];
```

For complete information on creating and using plugins, see [Plugins](/docs/en/agent-sdk/plugins).

## Message Types

### `SDKMessage`

Union type of every message that `query()` can yield.

```typescript theme={null}
type SDKMessage =
  | SDKAssistantMessage
  | SDKUserMessage
  | SDKUserMessageReplay
  | SDKResultMessage
  | SDKSystemMessage
  | SDKPartialAssistantMessage
  | SDKCompactBoundaryMessage
  | SDKStatusMessage
  | SDKLocalCommandOutputMessage
  | SDKHookStartedMessage
  | SDKHookProgressMessage
  | SDKHookResponseMessage
  | SDKPluginInstallMessage
  | SDKToolProgressMessage
  | SDKAuthStatusMessage
  | SDKTaskNotificationMessage
  | SDKTaskStartedMessage
  | SDKTaskProgressMessage
  | SDKTaskUpdatedMessage
  | SDKBackgroundTasksChangedMessage
  | SDKThinkingTokensMessage
  | SDKSessionStateChangedMessage
  | SDKWorkerShuttingDownMessage
  | SDKCommandsChangedMessage
  | SDKNotificationMessage
  | SDKFilesPersistedEvent
  | SDKToolUseSummaryMessage
  | SDKMemoryRecallMessage
  | SDKRateLimitEvent
  | SDKElicitationCompleteMessage
  | SDKPermissionDeniedMessage
  | SDKPromptSuggestionMessage
  | SDKAPIRetryMessage
  | SDKControlRequestProgressMessage
  | SDKModelRefusalFallbackMessage
  | SDKModelRefusalNoFallbackMessage
  | SDKMirrorErrorMessage
  | SDKInformationalMessage
  | SDKSessionWritesLostMessage
  | SDKConversationResetMessage;
```

Three messages in this union report control-request progress and model refusals. Each has `type: "system"`, so tell them apart by the `subtype` listed with each one:

* `SDKControlRequestProgressMessage`, `subtype: "control_request_progress"`: reports progress on a long-running control request that your client sent. `request_id` matches the message to that request, and `status` is `"started"` or `"api_retry"`. Requires Agent SDK v0.3.203 or later.
* `SDKModelRefusalFallbackMessage`, `subtype: "model_refusal_fallback"`: emitted when the model ends the stream with a refusal and the turn is retried on a fallback model. Carries `original_model` and `fallback_model`. Requires Agent SDK v0.3.170 or later.
* `SDKModelRefusalNoFallbackMessage`, `subtype: "model_refusal_no_fallback"`: emitted when the model ends the stream with a refusal and no retry runs, for example because no fallback model is configured. Carries `original_model`. Requires Agent SDK v0.3.193 or later.
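
Because the three messages share `type: "system"`, a `switch` on `subtype` narrows them. This minimal sketch types only the fields listed above and assumes the model fields are strings. `describeSystemMessage` is a hypothetical helper.

```typescript theme={null}
// Trimmed shapes; the string types of the model fields are an assumption
type ProgressOrRefusal =
  | {
      type: "system";
      subtype: "control_request_progress";
      request_id: string;
      status: "started" | "api_retry";
    }
  | {
      type: "system";
      subtype: "model_refusal_fallback";
      original_model: string;
      fallback_model: string;
    }
  | { type: "system"; subtype: "model_refusal_no_fallback"; original_model: string };

// Hypothetical helper: turn each message into a log line
function describeSystemMessage(message: ProgressOrRefusal): string {
  switch (message.subtype) {
    case "control_request_progress":
      return `Request ${message.request_id}: ${message.status}`;
    case "model_refusal_fallback":
      return `${message.original_model} refused, retrying on ${message.fallback_model}`;
    case "model_refusal_no_fallback":
      return `${message.original_model} refused, no retry`;
  }
}
```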

### `SDKAssistantMessage`

Assistant response message.

```typescript theme={null}
type SDKAssistantMessage = {
  type: "assistant";
  uuid: UUID;
  session_id: string;
  message: BetaMessage; // From Anthropic SDK
  parent_tool_use_id: string | null;
  error?: SDKAssistantMessageError;
  aborted?: true;
  agent_id?: string;
  timestamp?: string;
  context_usage?: SDKContextUsage;
  usage_report?: SDKUsageReport;
  user_message_uuid?: string;
  user_message_uuids?: string[];
  resume_reason?: string;
  supersedes?: UUID[];
};
```

The `message` field is a [`BetaMessage`](https://platform.claude.com/docs/en/api/messages/create) from the Anthropic SDK. It includes fields like `id`, `content`, `model`, `stop_reason`, and `usage`.

`SDKAssistantMessageError` is one of: `'authentication_failed'`, `'oauth_org_not_allowed'`, `'account_on_hold'`, `'billing_error'`, `'rate_limit'`, `'overloaded'`, `'invalid_request'`, `'model_not_found'`, `'server_error'`, `'max_output_tokens'`, `'cloud_credential_error'`, or `'unknown'`. Four of these values mean more than their names say:

* `'model_not_found'`: the selected model doesn't exist or isn't available to your account or deployment
* `'overloaded'`: appears on [`api_retry` events](/docs/en/headless#handle-api-retries) when the API returns a 529 because the server is at capacity. When an HTTP 529 ends the turn, the assistant message carries `'server_error'`. A 429 against your quota is `'rate_limit'`
* `'account_on_hold'`: [your account is on hold](/docs/en/errors#your-account-is-on-hold)
* `'cloud_credential_error'`: Claude Code couldn't obtain usable AWS, Google Cloud, or Azure credentials on the machine it runs on. See the fixes for [AWS or Google Cloud credentials](/docs/en/errors#could-not-load-aws-or-google-cloud-credentials) and [Azure credentials](/docs/en/troubleshoot-install#bedrock-agent-platform-or-foundry-credentials-not-loading). Requires TypeScript Agent SDK v0.3.267 or later, which bundles Claude Code v2.1.267. For Azure, the value requires Claude Code v2.1.317 or later

`aborted` is `true` when an interrupt or abort truncated the assistant message before the stream completed: the message has no `stop_reason` and the content may end mid-word. The field is absent on normally completed messages. It requires Agent SDK v0.3.214 or later.

`supersedes` lists the UUIDs of earlier messages that this message replaces. Remove those messages from your display when this one arrives.
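
A minimal sketch of that update, assuming your display is an array in arrival order and the new message goes at the end. `applyAssistantMessage` is a hypothetical helper.

```typescript theme={null}
type Displayable = { uuid: string; supersedes?: string[] };

// Hypothetical helper: drop superseded messages, then append the new one
function applyAssistantMessage<T extends Displayable>(display: T[], incoming: T): T[] {
  const replaced = new Set(incoming.supersedes ?? []);
  return [...display.filter((shown) => !replaced.has(shown.uuid)), incoming];
}
```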

`agent_id` identifies the subagent that produced the message and is absent on main-thread messages. The value equals the `task_id` on that subagent's [`task_started`](#sdktaskstartedmessage) and other task events, and is unchanged when the subagent is [resumed](/docs/en/agent-sdk/subagents#resume-subagents). On messages from a [nested subagent](/docs/en/sub-agents#let-subagents-spawn-their-own-subagents), it names the nested subagent, not the subagent that spawned it. The field requires Agent SDK v0.3.292 or later.

Match a subagent's messages to its task events on `agent_id` rather than pairing a message's `parent_tool_use_id` with a task event's `tool_use_id`. When a tool call resumes the subagent, the task events carry that call's `tool_use_id`, while the messages keep the `parent_tool_use_id` of the tool call that first started the subagent, so the two no longer match.
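
The sketch below shows the mismatch after a resume. The IDs are made up, the types keep only the fields involved, and `messagesForTask` is a hypothetical helper.

```typescript theme={null}
type AgentMessage = { agent_id?: string; parent_tool_use_id: string | null };
type TaskEvent = { task_id: string; tool_use_id?: string };

// Hypothetical helper: agent_id equals task_id and survives a resume
function messagesForTask(task: TaskEvent, messages: AgentMessage[]): AgentMessage[] {
  return messages.filter((message) => message.agent_id === task.task_id);
}

// Made-up IDs: call-1 started the subagent and call-2 resumed it
const task: TaskEvent = { task_id: "agent-1", tool_use_id: "call-2" };
const messages: AgentMessage[] = [
  { agent_id: "agent-1", parent_tool_use_id: "call-1" },
  { parent_tool_use_id: null } // Main-thread message
];

const byAgentId = messagesForTask(task, messages); // One match
const byToolUseId = messages.filter((m) => m.parent_tool_use_id === task.tool_use_id); // No match
```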

Claude Code sets `user_message_uuid` and `user_message_uuids` on the turn's first assistant message, under the conditions in [`user_message_uuid`](#user_message_uuid). When the turn continues one that a restart interrupted, the assistant messages that carry those fields also carry [`resume_reason`](#resume_reason).

`timestamp` is the ISO 8601 time when the message's content finished generating on the process that produced it. The value comes from that machine's clock, so use it for display only and don't order messages by it. One API turn can produce several assistant messages that share a `message.id`, each with its own `timestamp`. When the field is absent, fall back to the time you received the message.

`context_usage` is a structured copy of the `/context` report, typed as [`SDKContextUsage`](#sdkcontextusage), and requires Agent SDK v0.3.232 or later. When you send `/context` as a prompt, Claude Code delivers the report as an assistant message whose `message.content` holds the markdown table, and attaches `context_usage` to that same message. Claude Code doesn't set the field on any other assistant message, and earlier versions deliver the `/context` table without it, so read the breakdown from the field when it's present and fall back to the markdown text when it isn't.

`usage_report` is a structured copy of the `/usage` report, typed as [`SDKUsageReport`](#sdkusagereport), and requires Agent SDK v0.3.273 or later. When you send `/usage` as a prompt, Claude Code delivers the report as an assistant message whose `message.content` holds the text. It attaches `usage_report` to that same message only when the session meets all of these conditions:

* The session authenticates with a claude.ai credential
* The credential shows a known plan type or carries the `user:profile` scope
* The account isn't on usage-based billing

A token from `claude setup-token`, passed as `CLAUDE_CODE_OAUTH_TOKEN`, doesn't qualify by default, because it carries only the `user:inference` scope. Other sessions, such as API-key sessions, deliver the text without the field, and so do earlier versions. Read the report from the field when it's present and fall back to the text when it isn't.
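Both reports follow the same pattern: read the field first and fall back to the text. A minimal sketch, assuming trimmed local types in place of the SDK's and a hypothetical `readCommandReport` helper:

```typescript theme={null}
// Trimmed local shape (assumption): the structured reports are left as unknown.
type ReportMessage = {
  message: { content: { type: string; text?: string }[] };
  context_usage?: unknown;
  usage_report?: unknown;
};

type CommandReport =
  | { kind: "context" | "usage"; data: unknown }
  | { kind: "text"; text: string };

// Hypothetical helper: prefers a structured field and falls back to the text blocks.
function readCommandReport(msg: ReportMessage): CommandReport {
  if (msg.context_usage !== undefined) return { kind: "context", data: msg.context_usage };
  if (msg.usage_report !== undefined) return { kind: "usage", data: msg.usage_report };
  const text = msg.message.content
    .filter((block) => block.type === "text")
    .map((block) => block.text ?? "")
    .join("\n");
  return { kind: "text", text };
}
```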

### `SDKUserMessage`

User input message.

```typescript theme={null}
type SDKUserMessage = {
  type: "user";
  uuid?: UUID;
  session_id?: string;
  agent_id?: string;
  message: MessageParam; // From Anthropic SDK
  pasted_content?: MessageParam["content"][];
  parent_tool_use_id: string | null;
  isSynthetic?: boolean;
  shouldQuery?: boolean;
  client_composed?: true;
  tool_use_result?: unknown;
  priority?: "now" | "next" | "later";
  origin?: SDKMessageOrigin;
  inline_pastes?: string[];
};
```

Set `pasted_content` to send content the user pasted into your prompt UI rather than typed, one entry per paste, each a string or an array of content blocks. Claude Code appends each entry's text after the typed text, in order, and may wrap each paste in `<pasted_content>` tags. Blocks other than text are ignored, so send images and documents in `message.content`. Requires Agent SDK v0.3.277 or later.

Set `inline_pastes` to tell Claude Code which parts of `message.content` the user pasted, one string per paste. Claude Code may wrap each listed paste in `<pasted_content>` tags where it stands, so Claude can tell pasted material from the user's own words. Requires TypeScript Agent SDK v0.3.280 or later.

Each paste field has limits:

* `pasted_content`: if the entries plus the content blocks inside them number more than 1,000, Claude Code ignores the whole field.
* `inline_pastes`: Claude Code uses the first 100 entries that aren't blank and ignores the rest.
* `inline_pastes` with several text blocks in `message.content`: Claude Code wraps only pastes that are in the last text block or fill a whole block.
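You can check the first limit before you send. This sketch uses a hypothetical helper name.

```typescript theme={null}
// Trimmed local shape: an entry is a string or an array of blocks.
type PasteEntry = string | { type: string; text?: string }[];

// Hypothetical helper: true when entries plus nested blocks number at most 1,000.
function pastedContentFits(entries: PasteEntry[]): boolean {
  const count = entries.reduce(
    // Each entry adds 1, and an array entry also adds its blocks.
    (total, entry) => total + 1 + (typeof entry === "string" ? 0 : entry.length),
    0,
  );
  return count <= 1000;
}
```

The limits fail differently. An oversized `pasted_content` loses every entry, while `inline_pastes` keeps the first 100 entries that aren't blank and loses the rest.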

Set `shouldQuery`, `client_composed`, or `priority` to change how Claude Code handles a message you send:

* `shouldQuery`: set it to `false` to append the message to the transcript without triggering an assistant turn. The message is held and merged into the next user message that does trigger a turn. Use this to inject context, such as the output of a command you ran out of band, without spending a model call on it.
* `client_composed`: set it to `true` to have Claude Code deliver the message text as written. Claude Code then doesn't expand `@path` mentions, and doesn't run text that starts with `/` as a command. While the [`verbatimPrompts`](#options) option is on, the SDK sets the field on every message. Requires TypeScript Agent SDK v0.3.280 or later and Claude Code v2.1.248 or later.
* `priority`: controls when a message you send during a running turn reaches Claude:
  * `'next'`, or no `priority` field: Claude reads the message in the same turn, as soon as the tool calls it is running finish. If the turn ends first, the message starts the next turn.
  * `'later'`: Claude Code holds the message until the turn ends and sends it as a new turn.
  * `'now'` with a `uuid` field and [`origin: { kind: "human" }`](#sdkmessageorigin): on Claude Code v2.1.286 or later, work that can continue moves to the background. Claude then reads the message in the same turn. That work includes shell commands, subagents, MCP tool calls, and on v2.1.287 or later, WebFetch and WebSearch calls. Otherwise Claude Code interrupts the turn and Claude reads the message next.
  * `'now'` without that origin: Claude Code interrupts the turn and Claude reads the message next.

This message, sent while a turn is running, asks Claude to change course without losing a shell command that is still running:

```typescript theme={null}
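import { randomUUID } from "node:crypto";
import type { SDKUserMessage } from "@anthropic-ai/claude-agent-sdk";

const message: SDKUserMessage = {
  type: "user",
  message: { role: "user", content: "Skip the integration tests and summarize what you have so far" },
  parent_tool_use_id: null,
  // With "now", the uuid and human origin let running work move to the background
  uuid: randomUUID(),
  priority: "now",
  origin: { kind: "human" },
};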
```
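To inject context without spending a model call, send a `shouldQuery: false` message ahead of the prompt that uses it. A minimal sketch, with a trimmed local type and a hypothetical `withContext` helper:

```typescript theme={null}
// Trimmed local copy of SDKUserMessage (assumption): string content only.
type OutgoingMessage = {
  type: "user";
  message: { role: "user"; content: string };
  parent_tool_use_id: null;
  shouldQuery?: boolean;
  client_composed?: true;
};

// Hypothetical helper: returns the two messages in the order to send them.
function withContext(commandOutput: string, question: string): OutgoingMessage[] {
  return [
    {
      type: "user",
      message: { role: "user", content: commandOutput },
      parent_tool_use_id: null,
      shouldQuery: false, // held and merged into the next message that starts a turn
      client_composed: true, // no @path expansion or slash-command handling
    },
    {
      type: "user",
      message: { role: "user", content: question },
      parent_tool_use_id: null, // shouldQuery is unset, so this one starts the turn
    },
  ];
}
```

The sketch sets `client_composed` on the first message because command output can start with `/` or contain `@` by coincidence.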

A user message that a subagent produces, such as the `tool_result` for one of its own tool calls, carries `agent_id`. See [`SDKAssistantMessage`](#sdkassistantmessage), which defines the field and its version requirement.

On a message that carries a `tool_result` block, `tool_use_result` is the tool's structured output object rather than the text sent to the model. Its shape depends on the tool named by the matching `tool_use` block, so the field is typed `unknown`; the built-in shapes are listed under [Tool Output Types](#tool-output-types). These results need handling beyond their listed shape:

* The `Agent` tool: `tool_use_result` is [`AgentOutput`](#agent-2). Render from it rather than parsing the `tool_result` text. A `completed` result's `content` holds the subagent's report, or, for a subagent whose report goes through a `SubagentHandback` tool call, a short note about that hand-back in place of the report. In [auto mode](/docs/en/permission-modes#eliminate-prompts-with-auto-mode) on Claude Code v2.1.271 or later, every subagent that produces a `completed` result reports that way unless it is a [fork](/docs/en/sub-agents#fork-the-current-conversation), and Claude receives the report as a separate message from the subagent.
* A WebFetch or WebSearch call that Claude Code moved to the background to deliver a `'now'` message: the user message carrying that call's `tool_result` has `tool_use_result` set to `{ detachedToolCall: true }`. The call is still running, and Claude receives its result once it finishes. No second `tool_result` for that `tool_use_id` follows, so if your application draws a row for each tool call, mark the call's row as moved to the background when the message arrives. Requires Claude Code v2.1.287 or later.
* An MCP tool whose result contains `resource_link` blocks: `tool_use_result` is an object with a `resourceLinks` array of [`SDKMcpResourceLink`](#sdkmcpresourcelink) entries. Claude receives each link as a line of text in the `tool_result` block, so read `resourceLinks` to render the files the server returned instead of parsing that text. Claude Code omits `resourceLinks` when the result has no links and on results from subagents, keeps at most 50 links per result, and stops adding links once the array reaches 64 KiB of serialized JSON. `resourceLinks` requires Agent SDK v0.3.257 or later.
* An MCP tool that returns [`structuredContent`](#calltoolresult): `tool_use_result` is an object whose `structuredContent` member holds what the server sent and whose `content` member holds the [`McpOutput`](#mcpoutput) value. Results from subagents don't carry `structuredContent`.
* An MCP tool whose `structuredContent` serializes to more than 1,048,576 characters of JSON: Claude Code leaves `structuredContent` off `tool_use_result` and sets `structuredContentOmitted: true` in its place. Claude Code v2.1.287 or later applies this cap. The cap differs for these tools:
  * Tools from [in-process SDK servers](/docs/en/agent-sdk/custom-tools) are exempt and deliver the object whole.
  * A tool whose `tools/list` entry declares an [MCP Apps `ui://` resource](#mcpserverstatus) has a limit of 8,388,608 characters on Claude Code v2.1.295 or later, and versions before v2.1.295 exempt it.
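Because the field is `unknown`, each member needs a check before you read it. This sketch covers the backgrounded and MCP cases; the `ToolRow` type and `toToolRow` helper are hypothetical, and links are left untyped:

```typescript theme={null}
// Hypothetical view model for one tool-call row in your UI.
type ToolRow =
  | { state: "backgrounded" }
  | { state: "done"; links: unknown[]; structured: unknown; structuredOmitted: boolean };

// Hypothetical helper: narrows tool_use_result one member at a time.
function toToolRow(toolUseResult: unknown): ToolRow {
  // Non-object results are treated as having none of the optional members.
  const fields: Record<string, unknown> =
    typeof toolUseResult === "object" && toolUseResult !== null
      ? (toolUseResult as Record<string, unknown>)
      : {};

  // No second tool_result follows for a detached call.
  if (fields.detachedToolCall === true) return { state: "backgrounded" };

  return {
    state: "done",
    links: Array.isArray(fields.resourceLinks) ? fields.resourceLinks : [],
    structured: fields.structuredContent,
    // Tells "dropped for size" apart from "the server sent none".
    structuredOmitted: fields.structuredContentOmitted === true,
  };
}
```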

### `SDKUserMessageReplay`

Replayed user message with required UUID.

```typescript theme={null}
type SDKUserMessageReplay = {
  type: "user";
  uuid: UUID;
  session_id: string;
  message: MessageParam;
  parent_tool_use_id: string | null;
  isSynthetic?: boolean;
  client_composed?: true;
  tool_use_result?: unknown;
  origin?: SDKMessageOrigin;
  isReplay: true;
};
```

To receive replays of user turns on the stream, set the [`extraArgs` option](#options) to `{ "replay-user-messages": null }`. Replays include these turns:

* Messages that your app sends without `isSynthetic: true`
* Turns whose [`origin`](#sdkmessageorigin) kind is `peer` or `channel`
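Replays share `type: "user"` with other user messages, so `isReplay` is the field to check. A minimal sketch of the option and the filter, with a trimmed local type and a hypothetical `replayedUuids` helper:

```typescript theme={null}
// Merge this into the options you pass to query().
const replayOptions = { extraArgs: { "replay-user-messages": null } };

// Trimmed local shape (assumption): only the fields this sketch reads.
type StreamMessage = { type: string; uuid?: string; isReplay?: boolean };

// Hypothetical helper: collects the UUIDs of replayed user turns.
function replayedUuids(messages: StreamMessage[]): string[] {
  const uuids: string[] = [];
  for (const m of messages) {
    if (m.type === "user" && m.isReplay === true && m.uuid !== undefined) {
      uuids.push(m.uuid);
    }
  }
  return uuids;
}
```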

### `SDKResultMessage`

Final result message.

```typescript theme={null}
type SDKResultMessage =
  | {
      type: "result";
      subtype: "success";
      uuid: UUID;
      session_id: string;
      duration_ms: number;
      duration_api_ms: number;
      is_error: boolean;
      api_error_status?: number | null;
      num_turns: number;
      result: string;
      stop_reason: string | null;
      ttft_ms?: number;
      ttft_stream_ms?: number;
      time_to_request_ms?: number;
      user_message_uuid?: string;
      user_message_uuids?: string[];
      resume_reason?: string;
      local_command?: string;
      request_sent_wall_ms?: number;
      first_content_frame_ms?: number;
      first_stream_post_ms?: number;
      first_stream_post_ack_ms?: number;
      first_stream_post_queue_wait_ms?: number;
      first_stream_post_queued_behind?: "durable_post" | "ephemeral_post" | "retry_backoff" | "hold" | "none";
      first_stream_post_wall_ms?: number;
      first_text_post_ms?: number;
      first_text_post_queue_wait_ms?: number;
      first_text_post_queued_behind?: "durable_post" | "ephemeral_post" | "retry_backoff" | "hold" | "none";
      first_text_post_wall_ms?: number;
      total_cost_usd: number;
      usage: NonNullableUsage;
      modelUsage: { [modelName: string]: ModelUsage };
      permission_denials: SDKPermissionDenial[];
      queued_turn_count?: number;
      structured_output?: unknown;
      deferred_tool_use?: { id: string; name: string; input: Record<string, unknown> };
      terminal_reason?: TerminalReason;
      result_index?: number;
      credential_expires_at?: string;
      fast_mode_state?: FastModeState;
      fast_mode_disabled_reason?: FastModeDisabledReason;
      origin?: SDKMessageOrigin;
    }
  | {
      type: "result";
      subtype:
        | "error_max_turns"
        | "error_during_execution"
        | "error_max_budget_usd"
        | "error_max_structured_output_retries";
      uuid: UUID;
      session_id: string;
      duration_ms: number;
      duration_api_ms: number;
      is_error: boolean;
      num_turns: number;
      stop_reason: string | null;
      total_cost_usd: number;
      usage: NonNullableUsage;
      modelUsage: { [modelName: string]: ModelUsage };
      permission_denials: SDKPermissionDenial[];
      queued_turn_count?: number;
      errors: string[];
      startup_failure_reason?: SDKStartupFailureReason;
      user_message_uuid?: string;
      user_message_uuids?: string[];
      resume_reason?: string;
      terminal_reason?: TerminalReason;
      result_index?: number;
      credential_expires_at?: string;
      fast_mode_state?: FastModeState;
      fast_mode_disabled_reason?: FastModeDisabledReason;
      origin?: SDKMessageOrigin;
    };
```
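The union narrows on `subtype`: `result` exists only on the success arm and `errors` only on the error arm. A `success` result can still have `is_error: true`, so check both fields. A minimal sketch, with a trimmed local type and a hypothetical `summarizeResult` helper:

```typescript theme={null}
// Trimmed local copy of SDKResultMessage (assumption): only the fields read here.
type ResultSummaryInput =
  | { subtype: "success"; is_error: boolean; result: string; api_error_status?: number | null }
  | {
      subtype:
        | "error_max_turns"
        | "error_during_execution"
        | "error_max_budget_usd"
        | "error_max_structured_output_retries";
      errors: string[];
    };

// Hypothetical helper: reduces either arm to an ok flag and display text.
function summarizeResult(r: ResultSummaryInput): { ok: boolean; text: string } {
  if (r.subtype !== "success") {
    return { ok: false, text: `${r.subtype}: ${r.errors.join("; ")}` };
  }
  if (r.is_error) {
    // != null covers both an absent field and an explicit null.
    const code = r.api_error_status != null ? ` (HTTP ${r.api_error_status})` : "";
    return { ok: false, text: `${r.result}${code}` };
  }
  return { ok: true, text: r.result };
}
```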

Several fields on the result carry diagnostic detail beyond `subtype`:

* `is_error`: `true` on a `success` result when the turn ended in an error such as a failed API request. See [Handle the result](/docs/en/agent-sdk/agent-loop#handle-the-result).
* `api_error_status`: the HTTP status code of the API error that terminated the conversation. Absent or `null` when the turn ended without an API error.
* `ttft_ms`: time to first token in milliseconds, measured when the first complete assistant message arrives. Present on the success arm only.
* `ttft_stream_ms`: time in milliseconds until the first `message_start` stream event, when the response stream opens. Lower than `ttft_ms`; the gap between the two is time spent streaming the first message. Present on the success arm only.
* `time_to_request_ms`: time in milliseconds from the start of the turn until Claude Code sends the API request. Present on the success arm only. Requires Claude Code v2.1.162 or later.
* `user_message_uuid`: the `uuid` of the message you sent that this turn answered. See [`user_message_uuid`](#user_message_uuid) for which results carry it.
* `user_message_uuids`: the `uuid`s of every message you sent that Claude Code answered in this turn. See [`user_message_uuids`](#user_message_uuids).
* `resume_reason`: why this turn continues one that a restart interrupted. Present on both arms. See [`resume_reason`](#resume_reason).
* `local_command`: the name of the command the turn dispatched, on the success result of a turn that a command completed without entering the agent loop, such as `/compact`. The name is folded to lowercase letters and underscores, so `/reload-plugins` reports `reload_plugins`. A command that an MCP server provides, and the built-in `/mcp`, report `mcp`. A command you defined yourself reports `custom`. The arguments are never included. Absent on every turn that entered the agent loop and on sends that ran no command. Requires Agent SDK v0.3.268 or later.
* `request_sent_wall_ms`: epoch milliseconds at which Claude Code dispatched the API request, for joins against server-side timestamps. Present only together with [`user_message_uuid`](#user_message_uuid), on a success result whose turn sent an API request.
* `first_content_frame_ms`: time in milliseconds until the first `content_block_start` or `content_block_delta` stream event, counting thinking blocks as content. Present on the success arm only. Requires Agent SDK v0.3.260 or later.
* `first_stream_post_ms`, `first_stream_post_ack_ms`, `first_stream_post_wall_ms`: timings for uploading the turn's first stream event. Claude Code records them only in sessions it streams to claude.ai, such as [cloud sessions](/docs/en/claude-code-on-the-web), and the results `query()` yields don't carry them. Requires Agent SDK v0.3.260 or later.
* `usage`: token usage for the main agent loop only. Excludes subagent and auxiliary model calls, and is per-turn in streaming-input sessions. Prefer `modelUsage` for token and cost accounting.
* `modelUsage`: per-model totals for every model call made through the query pipeline during this `query()` call, including the main loop, subagents, and internal calls such as compaction and Workflow agents. Some helper calls outside that pipeline, such as token-counting requests, are excluded.

  A call that resumes a session also counts the [per-model totals restored from the session's earlier calls](/docs/en/agent-sdk/cost-tracking#accumulate-costs-across-multiple-calls). In streaming-input sessions the totals are cumulative across turns, so read the latest result rather than summing across results. See [Track costs in streaming input mode](/docs/en/agent-sdk/cost-tracking#track-costs-in-streaming-input-mode) for resets and [Recover totals after a session crash](/docs/en/agent-sdk/cost-tracking#recover-totals-after-a-session-crash) for zeroed results.
* `total_cost_usd`: cumulative estimated cost in USD, covering the same calls as `modelUsage` and reset at the same points. A call that resumes a session also counts the [totals restored from the session's earlier calls](/docs/en/agent-sdk/cost-tracking#accumulate-costs-across-multiple-calls). It is an estimate, not a billing statement. See [Track cost and usage](/docs/en/agent-sdk/cost-tracking) for accuracy caveats.
* `queued_turn_count`: the number of messages you sent with `origin: { kind: "human" }` that were still waiting when Claude Code produced the result. See [`queued_turn_count`](#queued_turn_count) for what `0` and an absent field tell you.
* `result_index`: where this result falls in the run's delivery order, counting from 0 across every result the process writes. Present on both arms. A result whose write fails still consumes its number, so a gap in the sequence means a result was lost. Requires Agent SDK v0.3.268 or later.
* `credential_expires_at`: the expected end of the stored claude.ai login or [Enterprise Admin Console sign-in](/docs/en/authentication#log-in-to-claude-code), whichever comes first, as an ISO 8601 timestamp. The login can end up to three days before its date. Absent for other credentials or when no date is known. Requires Agent SDK v0.3.318 or later, or v0.3.347 or later for the Admin Console sign-in.
* `startup_failure_reason`: why Claude Code refused to start, on the `error_during_execution` result it writes before exiting on a known startup failure. See [`startup_failure_reason`](#startup_failure_reason) for the values and which failures carry it. Requires Agent SDK v0.3.274 or later.
* `terminal_reason`: why the loop ended. One of `"completed"`, `"max_turns"`, `"tool_deferred"`, `"aborted_streaming"`, `"aborted_tools"`, `"hook_stopped"`, `"stop_hook_prevented"`, `"background_requested"`, `"blocking_limit"`, `"rapid_refill_breaker"`, `"prompt_too_long"`, `"image_error"`, `"model_error"`, `"api_error"`, `"malformed_tool_use_exhausted"`, `"budget_exhausted"`, `"structured_output_retry_exhausted"`, `"tool_deferred_unavailable"`, or `"turn_setup_failed"`.
* `fast_mode_state`: one of `"on"`, `"off"`, or `"cooldown"`.
* `fast_mode_disabled_reason`: why [fast mode](/docs/en/fast-mode) isn't available right now. Absent when nothing blocks fast mode, though a request may still run at standard speed. During the cooldown after a fast mode rate limit, Claude Code reports `fast_mode_state: "cooldown"` with no reason code and re-enables fast mode when the cooldown expires. Requires Claude Code v2.1.219 or later.
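Two of these fields need state across results: `total_cost_usd` is cumulative, and `result_index` reveals lost results only as gaps. This sketch tracks both with a hypothetical `ResultTracker` class. It assumes a single process observed from its first result, and it doesn't handle resets or zeroed results after a crash:

```typescript theme={null}
// Trimmed local shape (assumption): only the fields this sketch reads.
type TrackedResult = { total_cost_usd: number; result_index?: number };

// Hypothetical tracker for the results of one process.
class ResultTracker {
  latestCostUsd = 0;
  readonly lostIndexes: number[] = [];
  private nextIndex = 0;

  observe(result: TrackedResult): void {
    // The total is cumulative, so overwrite it instead of adding to it.
    this.latestCostUsd = result.total_cost_usd;

    // Earlier SDK versions omit result_index.
    if (result.result_index === undefined) return;
    // Any skipped number belongs to a result whose write failed.
    for (let i = this.nextIndex; i < result.result_index; i++) {
      this.lostIndexes.push(i);
    }
    this.nextIndex = result.result_index + 1;
  }
}
```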

Use the `fast_mode_disabled_reason` code to explain in your own UI why fast mode is off, instead of re-deriving availability. Each code names the check that blocked fast mode:

| Reason code | Meaning |
| - | - |
| `free` | The account doesn't have the paid subscription or usage credits fast mode requires |
| `preference` | The organization has disabled fast mode |
| `extra_usage_disabled` | Usage credits are turned off for the account |
| `network_error` | The [availability check](/docs/en/fast-mode#use-fast-mode-behind-proxies-and-llm-gateways) couldn't reach `api.anthropic.com` |
| `unknown` | Claude Code couldn't determine availability |
| `not_first_party` | The session uses a provider that doesn't offer fast mode |
| `disabled_by_env` | [`CLAUDE_CODE_DISABLE_FAST_MODE`](/docs/en/env-vars) is set, or the model's region on [Google Cloud's Agent Platform](/docs/en/fast-mode#use-fast-mode-on-agent-platform) doesn't offer fast mode |
| `model_not_allowed` | The fast mode model isn't in the organization's [`availableModels`](/docs/en/model-config#restrict-model-selection) allowlist, or the provider refused fast mode for the session's model |
| `sdk_opt_in_required` | The session hasn't opted in to fast mode: pass `fastMode: true` in the [`settings`](#options) option or through [`applyFlagSettings()`](#applyflagsettings) |
| `pending` | The availability check hasn't completed yet |

`fast_mode_state` and `fast_mode_disabled_reason` also appear on [`SDKSystemMessage`](#sdksystemmessage) and on the [`SDKControlInitializeResponse`](#sdkcontrolinitializeresponse), so you can read the fast mode state before the first turn.
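One function can therefore serve all three message types. In this sketch, the `fastModeNotice` helper and its UI strings are hypothetical, and only a few reason codes are mapped:

```typescript theme={null}
// Trimmed local shape (assumption): the reason code is typed as a plain string.
type FastModeFields = {
  fast_mode_state?: "on" | "off" | "cooldown";
  fast_mode_disabled_reason?: string;
};

// Hypothetical UI strings for a subset of the reason codes.
const fastModeHints: Record<string, string | undefined> = {
  preference: "Your organization has disabled fast mode.",
  sdk_opt_in_required: "Pass fastMode: true in settings to opt in.",
  pending: "Checking fast mode availability.",
};

// Hypothetical helper: returns text to show, or null when nothing blocks fast mode.
function fastModeNotice(msg: FastModeFields): string | null {
  // Cooldown carries no reason code, so check the state first.
  if (msg.fast_mode_state === "cooldown") return "Fast mode resumes after the cooldown.";
  const reason = msg.fast_mode_disabled_reason;
  if (reason === undefined) return null;
  // Unmapped codes fall back to a generic line that names the code.
  return fastModeHints[reason] ?? `Fast mode is unavailable (${reason}).`;
}
```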

The `origin` field holds the [`SDKMessageOrigin`](#sdkmessageorigin) that Claude Code assigned to the user message that triggered this result, not a copy of the `origin` you sent. Results that carry `origin: { kind: "task-notification" }` include:

* **Synthetic follow-up turns**: when the SDK injects a synthetic follow-up turn, such as for a finished background task, the resulting `SDKResultMessage` carries this kind
* **Fired scheduled tasks and messages from other sessions**: cloud scheduled tasks whose trigger fired and server-verified messages from your other sessions arrive with this kind too, each with the `subkind` described in [Task-notification subkinds](#task-notification-subkinds)

Check `kind` to distinguish results that answer your prompt from injected follow-ups before routing or suppressing them. If your application [declares scheduled runs](#declare-a-scheduled-run), their results carry `kind: "task-notification"` too, so don't suppress on `kind` alone.

When several background-task completions are queued together, Claude Code can answer them in one turn rather than one turn each. Each completion still produces its own result with this origin. All but the last of the completions Claude Code answers together produce empty results with `num_turns: 0`, in order, and the last one's result carries the turn that answers them all.

`origin` is absent when Claude Code assigned none, such as:

* On a turn you start with a message that has neither `origin` nor [`isSynthetic`](#sdkusermessage)
* On results emitted before any user turn, such as startup errors
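These rules can be combined into one routing step. This sketch assumes your application sets a `uuid` on each scheduled run it declares and remembers those values, so it can recognize their results by `user_message_uuid`. The `routeResult` helper and its labels are hypothetical:

```typescript theme={null}
// Trimmed local shape (assumption): only the fields this sketch reads.
type RoutableResult = {
  num_turns: number;
  origin?: { kind: string };
  user_message_uuid?: string;
};

// Hypothetical routing labels.
type Route = "conversation" | "scheduled-run" | "merged-notification" | "follow-up";

function routeResult(r: RoutableResult, scheduledRunUuids: Set<string>): Route {
  // Covers an absent origin as well as every other kind.
  if (r.origin?.kind !== "task-notification") return "conversation";

  // Assumption: declared scheduled runs were sent with a uuid the app recorded.
  if (r.user_message_uuid !== undefined && scheduledRunUuids.has(r.user_message_uuid)) {
    return "scheduled-run";
  }

  // Empty result for a completion that a later result answers.
  if (r.num_turns === 0) return "merged-notification";
  return "follow-up";
}
```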

When a `PreToolUse` hook returns `permissionDecision: "defer"`, the result has `stop_reason: "tool_deferred"` and `deferred_tool_use` carries the pending tool's `id`, `name`, and `input`. Read this field to surface the request in your own UI, then resume with the same `session_id` to continue. See [Defer a tool call for later](/docs/en/hooks#defer-a-tool-call-for-later) for the full round trip.
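A minimal sketch of pulling out what your UI needs from a deferred result. The trimmed type and the `pendingApproval` helper are hypothetical, and it assumes you continue by passing the session ID as the `resume` option:

```typescript theme={null}
// Trimmed local shape (assumption): only the fields this sketch reads.
type DeferrableResult = {
  session_id: string;
  stop_reason: string | null;
  deferred_tool_use?: { id: string; name: string; input: Record<string, unknown> };
};

// Hypothetical helper: returns null unless the turn stopped on a deferred call.
function pendingApproval(r: DeferrableResult) {
  if (r.stop_reason !== "tool_deferred" || r.deferred_tool_use === undefined) return null;
  return {
    tool: r.deferred_tool_use, // show the name and input to the user
    resumeOptions: { resume: r.session_id }, // assumption: passed to the next query() call
  };
}
```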

#### `user_message_uuid`

The `uuid` of the [`SDKUserMessage`](#sdkusermessage) the turn is answering, echoed so you can match Claude Code's reply to the message you sent. Set the optional `uuid` field on each message you want to match, because Claude Code echoes a `uuid` only if the message has one.

Which of your messages a turn answers depends on how the turn started:

* **A regular message you sent**, meaning one without `isSynthetic: true`: the turn answers that message for its whole run. When you send several messages close together, Claude Code can merge them into one turn, and the field then carries only the last message's `uuid`. To match the reply to any of the merged messages, use [`user_message_uuids`](#user_message_uuids).
* **A message you sent with `isSynthetic: true`**: the turn answers that message at first. If Claude Code picks up a regular message of yours between tool calls, the turn answers the picked-up message from then on. Echoing a synthetic message's `uuid` requires Agent SDK v0.3.265 or later; earlier versions echo nothing on synthetic turns.
* **The prompt Claude Code generates to continue an interrupted turn under [`CLAUDE_CODE_RESUME_INTERRUPTED_TURN`](/docs/en/env-vars)**: when the interrupted turn's last prompt is a regular message you sent, whether it opened the turn or Claude Code picked it up during the turn, the continued turn answers that message at first. [`resume_reason`](#resume_reason) tells the continued turn's frames from the interrupted attempt's. When the last prompt isn't a regular message of yours, the continued turn answers no message of yours at first. If Claude Code picks up a regular message of yours between tool calls, the turn answers the picked-up message from then on. Echoing the interrupted turn's prompt requires Agent SDK v0.3.268 or later.
* **Any other prompt Claude Code generated itself**: the turn answers no message of yours at first and its frames carry no echo. If Claude Code picks up a regular message of yours between tool calls, the turn answers that message from then on. The pickup echo requires Agent SDK v0.3.265 or later; earlier versions echo nothing on these turns.

Claude Code echoes the answered message's `uuid` on three kinds of frame:

* **The result**: every result of a turn that answered a message you sent, on Agent SDK v0.3.265 or later. Before v0.3.265, the success result of a turn that a regular message started lacked it when the turn sent no API request or ended with a deferred tool call. Before v0.3.246, error results lacked it too, and before v0.3.216 no result carried it.
* **The turn's first reply**: the first [assistant message](#sdkassistantmessage), and with `includePartialMessages` also the first [stream event](#sdkpartialassistantmessage) whose `event.type` isn't `ping`, so you can bind the reply before the result arrives. The first-reply echo requires Agent SDK v0.3.246 or later. Before v0.3.269, with `includePartialMessages`, Claude Code set it on that first stream event only, or on the first assistant message when the turn streamed nothing. When the message the turn is answering changes mid-turn, the first reply after the change carries the field too, on Agent SDK v0.3.265 or later; earlier versions set it on one reply frame per turn.
* **Every [`thinking_tokens`](#sdkthinkingtokensmessage) frame of the turn**: so you can attribute thinking progress to the message you sent without waiting for the turn's first reply. Requires Agent SDK v0.3.260 or later.

Claude Code omits the field in these cases:

* Reply frames other than those first replies
* Subagent frames
* Turns that answer no message of yours, or answer a message you sent without a `uuid`
* Results that answer no message you sent, such as the zeroed result after a crashed worker process

When a [`UserPromptSubmit`](/docs/en/hooks#userpromptsubmit) hook blocks a message that starts its own turn, or stops it with `continue: false`, you receive a success result with `is_error: false` and `num_turns: 0`. The result echoes the message's `uuid` as other results do. It has no `terminal_reason` field, so read the `result` field for the [block message](/docs/en/hooks#what-a-blocked-prompt-leaves-behind) or [stop message](/docs/en/hooks#json-output). For a message blocked while another turn is running, see [`user_message_uuids`](#user_message_uuids).
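The check for such a result has to combine several fields. This sketch is a heuristic with a hypothetical `hookMessage` helper. It excludes `local_command` results and the empty task-notification results of merged completions:

```typescript theme={null}
// Trimmed local shape: only the fields this sketch reads.
type MaybeBlockedResult = {
  subtype: string;
  is_error: boolean;
  num_turns: number;
  result?: string;
  terminal_reason?: string;
  local_command?: string;
  origin?: { kind: string };
};

// Hypothetical heuristic: returns the hook's block or stop message, or null.
function hookMessage(r: MaybeBlockedResult): string | null {
  const looksBlocked =
    r.subtype === "success" &&
    !r.is_error &&
    r.num_turns === 0 &&
    r.terminal_reason === undefined &&
    r.local_command === undefined && // a command ran instead of the agent loop
    !(r.origin?.kind === "task-notification" && !r.result); // merged completions also have num_turns: 0, with an empty result
  return looksBlocked ? r.result ?? "" : null;
}
```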

#### `user_message_uuids`

The `uuid`s of every message you sent that Claude Code answered in this turn. When you send several messages close together, Claude Code can merge them into one turn, and `user_message_uuid` then names only the last of them. To match the reply to any of the merged messages, look for that message's `uuid` anywhere in this list. Requires Agent SDK v0.3.259 or later.

Claude Code sets the list together with `user_message_uuid` on each reply frame that carries that field and on the result. For the full set of turn frames that echo the answered message's `uuid`, and the version each requires, see [`user_message_uuid`](#user_message_uuid). The list always contains `user_message_uuid` and holds at most 64 entries.

When Claude Code picks up a regular message you sent while a turn was running, it adds that message's `uuid` to the result's list. When a [`UserPromptSubmit`](/docs/en/hooks#userpromptsubmit) hook blocks the message at pickup, Claude Code drops it instead: the message never reaches Claude and isn't kept for a later turn. You get no result for it, and its `uuid` appears in no result's list. If a hook can block messages, set a timeout on waiting for a result that lists a message you sent while a turn was running.

Claude Code drops the message only when the hook's output is a block alone. If the output sets `continue: false`, even beside `decision: "block"`, or the hook is a prompt hook that answers [`ok: false`](/docs/en/hooks#response-schema) without `continueOnBlock: true`, Claude Code stops the message instead of dropping it. The message waits for its own turn, you get a result for it, and its text stays in the conversation, so Claude sees it on the next turn.

When a first reply or result carries `user_message_uuid` without the list, it came from an earlier Claude Code version, so fall back to the single field.
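A pending-message table covers the merged, fallback, and dropped cases together. This sketch uses a hypothetical `PendingMessages` class, leaves the timeout length to your application, and takes the current time as an argument instead of starting timers:

```typescript theme={null}
// Trimmed local shape (assumption): only the two echo fields.
type EchoFields = { user_message_uuid?: string; user_message_uuids?: string[] };

// Hypothetical table of sent messages that no result has listed yet.
class PendingMessages {
  private readonly deadlines = new Map<string, number>();

  constructor(private readonly timeoutMs: number) {}

  sent(uuid: string, nowMs: number): void {
    this.deadlines.set(uuid, nowMs + this.timeoutMs);
  }

  // Removes and returns the pending UUIDs this result answers.
  answered(result: EchoFields): string[] {
    // Earlier versions send only the single field.
    const single = result.user_message_uuid !== undefined ? [result.user_message_uuid] : [];
    const listed = result.user_message_uuids ?? single;
    return listed.filter((uuid) => this.deadlines.delete(uuid));
  }

  // Removes and returns UUIDs past their deadline, such as messages a hook dropped.
  expired(nowMs: number): string[] {
    const late: string[] = [];
    this.deadlines.forEach((deadline, uuid) => {
      if (deadline <= nowMs) late.push(uuid);
    });
    late.forEach((uuid) => this.deadlines.delete(uuid));
    return late;
  }
}
```

An expired entry means only that no result listed the message in time. A long-running turn can also cause that, so choose the timeout with your turn lengths in mind.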

#### `resume_reason`

Why this turn continues one that a restart interrupted. Claude Code sets this field on a turn that continues an interrupted one under [`CLAUDE_CODE_RESUME_INTERRUPTED_TURN`](/docs/en/env-vars), so you can tell the continued turn's reply and result from the interrupted attempt's. Requires Agent SDK v0.3.268 or later.

Claude Code sets the field on two kinds of frame:

* **The continued turn's result**: on the success and error arms alike, whether or not the result carries `user_message_uuid`.
* **The continued turn's reply frames**: those that carry [`user_message_uuid`](#user_message_uuid).

The value is a short lowercase token, such as `interrupted_turn`.
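Only some frames carry the field, so a UI that labels a whole continued turn has to remember it until the result arrives. A minimal sketch, assuming main-loop frames in delivery order and a hypothetical `tagContinuedFrames` helper that checks for the field without interpreting its value:

```typescript theme={null}
// Trimmed local shape (assumption): main-loop frames only, in delivery order.
type TurnFrame = { type: "assistant" | "result"; resume_reason?: string };

// Hypothetical helper: true for each frame known to belong to a continued turn.
function tagContinuedFrames(frames: TurnFrame[]): boolean[] {
  let continued = false;
  return frames.map((frame) => {
    if (frame.resume_reason !== undefined) continued = true;
    const tagged = continued;
    // The result ends the turn, so the next turn starts untagged.
    if (frame.type === "result") continued = false;
    return tagged;
  });
}
```

When none of the continued turn's reply frames carry `user_message_uuid`, only its result gets tagged.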

#### `queued_turn_count`

The number of messages you sent with [`origin: { kind: "human" }`](#sdkmessageorigin) that were still waiting in the command queue when Claude Code produced the result. Requires Agent SDK v0.3.242 or later.

What `0` and an absent field tell you:

* **`0`**: a turn can still follow, because Claude Code doesn't count task notifications or messages you sent without that `origin`.
* **Absent**: the final result that Claude Code emits after a crash or fatal startup error omits the field, and [may carry zeroed totals](/docs/en/agent-sdk/cost-tracking#recover-totals-after-a-session-crash).
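The field therefore has three cases, and none of them means the session is idle. A minimal sketch with a hypothetical `queueStatus` helper and labels:

```typescript theme={null}
// Hypothetical labels for the three cases.
type QueueStatus = "messages-waiting" | "none-counted" | "unknown";

function queueStatus(queuedTurnCount: number | undefined): QueueStatus {
  // Absent after a crash or fatal startup error, and on earlier SDK versions.
  if (queuedTurnCount === undefined) return "unknown";
  // 0 isn't "idle": uncounted messages or task notifications can still start a turn.
  return queuedTurnCount > 0 ? "messages-waiting" : "none-counted";
}
```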

#### `startup_failure_reason`

Why Claude Code refused to start, so your application can offer the fix instead of a retry. Claude Code sets it on the `error_during_execution` result it writes before exiting on a known startup failure. That result carries zeroed totals, and its `errors` array carries the failure message. Requires Agent SDK v0.3.274 or later.

To receive this result for every `SDKStartupFailureReason` value, set `CLAUDE_CODE_STARTUP_FAILURE_RESULTS` to `1` in the [`env`](#options) option. When the variable is unset, you receive the result for only some values, so check stderr and the exit code to detect a startup failure.
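This sketch sets the variable and then chooses between a retry and a fix. The helper names are hypothetical, and the set of retryable reasons is an assumption your application should review:

```typescript theme={null}
type EnvMap = Record<string, string | undefined>;

// Hypothetical helper: pass process.env as baseEnv to keep existing variables.
function startupOptions(baseEnv: EnvMap): { env: EnvMap } {
  return { env: { ...baseEnv, CLAUDE_CODE_STARTUP_FAILURE_RESULTS: "1" } };
}

// Trimmed local shape (assumption): the reason is typed as a plain string.
type StartupResult = { subtype: string; errors?: string[]; startup_failure_reason?: string };

// Assumption: reasons this app treats as possibly transient.
const retryableReasons = new Set<string>(["worktree_unverified", "org_config_required_unavailable"]);

// Hypothetical helper: null when the result isn't a known startup failure.
function startupAction(r: StartupResult): { action: "retry" | "fix"; detail: string } | null {
  if (r.subtype !== "error_during_execution" || r.startup_failure_reason === undefined) {
    return null;
  }
  return {
    action: retryableReasons.has(r.startup_failure_reason) ? "retry" : "fix",
    detail: (r.errors ?? []).join("\n"), // the failure message to show the user
  };
}
```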

The `SDKStartupFailureReason` type lists the values `startup_failure_reason` can hold:

```typescript theme={null}
type SDKStartupFailureReason =
  | "org_pin_api_key_conflict"
  | "provider_not_allowed"
  | "org_verify_failed"
  | "org_pin_mismatch"
  | "managed_settings_invalid"
  | "remote_settings_required_unavailable"
  | "gateway_signin_required"
  | "gateway_access_denied"
  | "proxy_invalid"
  | "temp_dir_unusable"
  | "cwd_unavailable"
  | "shell_tool_missing"
  | "session_held_by_background"
  | "worktree_resume_refused"
  | "worktree_unverified"
  | "cli_version_too_old"
  | "bypass_root"
  | "initialize_not_first"
  | "initialize_fields_not_delivered"
  | "org_config_required_unavailable"
  | "org_config_refused"
  | "sandbox_required_unavailable"
  | "config_file_invalid"
  | "sideload_flags_disabled"
  | "resume_target_not_found"
  | "consumer_terms_review_in_terminal"
  | "consumer_terms_accept_on_web"
  | "org_signin_ended";
```

Each value names one refusal:

| Value | What stopped the session |
| :- | :- |
| `org_pin_api_key_conflict` | Managed settings [require a first-party or Cloud gateway sign-in](/docs/en/authentication#restrict-login-to-your-organization), and an API key, auth token, or `apiKeyHelper` is configured instead |
| `provider_not_allowed` | Managed settings [list the API providers this machine may use](/docs/en/settings-reference#allowedproviders), and the session is set up for a provider that isn't listed, or for an endpoint the settings don't pin. Requires Claude Code v2.1.285 or later |
| `org_verify_failed` | The sign-in's organization couldn't be verified against the pin, for example because of a network failure or a revoked token |
| `org_pin_mismatch` | The sign-in belongs to an organization the pin doesn't allow |
| `managed_settings_invalid` | Managed policy settings couldn't be read, the pin names no organization, or [managed model restrictions](/docs/en/errors#managed-settings-block-the-default-model) leave no permitted model for the Default option |
| `remote_settings_required_unavailable` | Managed settings that the organization requires couldn't be loaded |
| `gateway_signin_required` | The [Cloud gateway](/docs/en/claude-apps-gateway) ended this sign-in |
| `gateway_access_denied` | The managed settings request to the Cloud gateway came back with a 403, which the gateway's [troubleshooting table](/docs/en/claude-apps-gateway-deploy#troubleshooting) covers |
| `proxy_invalid` | A proxy setting isn't a complete URL |
| `temp_dir_unusable` | The per-user temporary directory is unsafe or couldn't be created |
| `cwd_unavailable` | The working directory was deleted, moved, or can't be read |
| `shell_tool_missing` | On Windows, no shell tool is available: Git Bash is missing, and PowerShell is missing or turned off with `CLAUDE_CODE_USE_POWERSHELL_TOOL` |
| `session_held_by_background` | The conversation to resume or continue is running as a [background session](/docs/en/agent-view) |
| `worktree_resume_refused` | The session's worktree failed its safety checks, or the resume was launched from inside it. `errors` says whether running the same resume again continues without the worktree |
| `worktree_unverified` | The session's worktree couldn't be verified right now, and retrying may succeed |
| `cli_version_too_old` | This Claude Code version is below the minimum Anthropic requires |
| `bypass_root` | Bypass permissions mode was requested while running as root |
| `initialize_not_first` | The first line on Claude Code's stdin wasn't the expected [`initialize`](#sdkcontrolinitializeresponse) control request. In a wrapper script that starts Claude Code, pass stdin through unchanged. Requires Claude Code v2.1.317 or later |
| `initialize_fields_not_delivered` | Claude Code couldn't use the settings that the SDK sent over stdin, such as when you set [`settingsDelivery`](#options) to `'initialize'` and also pass `--settings` in `extraArgs`. Requires Agent SDK v0.3.345 or later |
| `org_config_required_unavailable` | The session needs the organization's policies and managed settings before it can start, and they couldn't be loaded, for example because of a network failure or an Anthropic server error. Requires Agent SDK v0.3.293 or later |
| `org_config_refused` | Anthropic refused to provide the organization's policies and managed settings for this sign-in, for example because the sign-in expired or was revoked, or the organization doesn't allow Claude Code for this account. Requires Agent SDK v0.3.293 or later |
| `sandbox_required_unavailable` | The sandbox can't start in a session that requires it, such as a session with [`failIfUnavailable`](#sandboxsettings) on. The text in `errors` can end with `Set sandbox.failIfUnavailable=false to allow unsandboxed execution.` Requires Agent SDK v0.3.314 or later |
| `config_file_invalid` | `~/.claude.json` isn't valid JSON. Claude Code leaves the file unchanged, so a retry fails the same way until someone repairs it. See [Configuration error in \~/.claude.json](/docs/en/errors#configuration-error-in-claude-json). Requires TypeScript Agent SDK v0.3.318 or later and Claude Code v2.1.318 or later |
| `sideload_flags_disabled` | A flag or launch option violates managed [`disableSideloadFlags`](/docs/en/settings-reference#disablesideloadflags). Requires TypeScript Agent SDK v0.3.331 or later and Claude Code v2.1.331 or later |
| `resume_target_not_found` | Claude Code found [no conversation to load](/docs/en/errors#no-conversation-found-with-the-session-id) for the session ID to resume. Requires Agent SDK v0.3.334 or later |
| `consumer_terms_review_in_terminal` | The signed-in user needs to run `claude` in a terminal to review the updated [Consumer Terms](https://www.anthropic.com/legal/consumer-terms). Requires Agent SDK v0.3.334 or later |
| `consumer_terms_accept_on_web` | The signed-in user needs to accept the updated Consumer Terms at the claude.ai URL in the `errors` array. Requires Agent SDK v0.3.334 or later |
| `org_signin_ended` | The user's [Enterprise Admin Console sign-in has ended](https://claude.com/docs/third-party/claude-desktop/admin-console-claude-code#when-a-sign-in-ends), so a retry fails until they sign in again. Requires Agent SDK v0.3.336 or later |
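
One way a host might act on these values is to sort them into "try again", "ask the user", and "fix the setup". The sketch below is an illustration only: the `nextStep` helper, the `NextStep` labels, and the grouping itself are assumptions drawn from the descriptions in the table, not part of the SDK.

```typescript theme={null}
// Hypothetical categories: the SDK reports only the reason string.
type NextStep = "retry" | "ask_user" | "fix_setup";

// Assumption: these can be transient, for example after a network failure.
const RETRYABLE = new Set([
  "worktree_unverified",
  "org_verify_failed",
  "org_config_required_unavailable",
]);

// Assumption: these stay blocked until the signed-in user acts.
const NEEDS_USER = new Set([
  "gateway_signin_required",
  "consumer_terms_review_in_terminal",
  "consumer_terms_accept_on_web",
  "org_signin_ended",
]);

function nextStep(reason: string): NextStep {
  if (RETRYABLE.has(reason)) return "retry";
  if (NEEDS_USER.has(reason)) return "ask_user";
  // Everything else, including values added in later releases, is not retried.
  return "fix_setup";
}
```

Cap the number of retries. A value such as `org_verify_failed` can also come from a revoked token, which a retry won't fix.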

### `SDKSystemMessage`

System initialization message.

```typescript theme={null}
type SDKSystemMessage = {
  type: "system";
  subtype: "init";
  uuid: UUID;
  session_id: string;
  agents?: string[];
  apiKeySource: ApiKeySource;
  betas?: string[];
  claude_code_version: string;
  cwd: string;
  tools: string[];
  mcp_servers: {
    name: string;
    status: string;
    source?: string;
  }[];
  model: string;
  permissionMode: PermissionMode;
  slash_commands: string[];
  terminal_slash_commands?: string[];
  output_style: string;
  skills: string[];
  plugins: { name: string; path: string }[];
  plugin_errors?: {
    plugin: string;
    type: string;
    message: string;
    path?: string;
  }[];
  fast_mode_state?: FastModeState;
  fast_mode_disabled_reason?: FastModeDisabledReason;
  effort?: "low" | "medium" | "high" | "xhigh" | "max" | null;
  capabilities?: string[];
};
```

`fast_mode_state` reports the session's [fast mode](/docs/en/fast-mode) state. When something blocks fast mode, `fast_mode_disabled_reason` names the check that blocked it; the field requires Claude Code v2.1.219 or later. For the reason codes and their meanings, see [`fast_mode_disabled_reason`](#sdkresultmessage) on the result message.

`terminal_slash_commands` names the entries in `slash_commands` whose interface is bound to the local terminal, such as `exit`. You can send them like any other entry in `slash_commands`; the field exists so a remote or mobile client can hide them from its command menus. The field is present only when non-empty, and requires Agent SDK v0.3.229 or later.

Two more fields have their own version requirements:

* `source` on each `mcp_servers` entry: where the server's definition came from, with the same values as [`McpServerStatus`](#mcpserverstatus)'s `source`. Requires Agent SDK v0.3.274 or later.
* `effort`: the [effort level](/docs/en/model-config#adjust-effort-level) set for the session's next turn, or `null` when Claude Code sends no level. Claude Code sets the field only on the init message it sends to [Remote Control](/docs/en/remote-control) clients, and omits it from the init message your application reads. Requires Agent SDK v0.3.234 or later.

The `capabilities` array names the protocol behaviors this CLI implements, so you can feature-detect instead of comparing `claude_code_version` strings. It is an open set: ignore values you don't recognize, and check for the specific capability whose behavior you rely on. The field requires Claude Code v2.1.205 or later and is absent on earlier CLIs.

| Capability | Meaning |
| - | - |
| `interrupt_receipt_v1` | [`interrupt()`](#query-object) resolves with an [`SDKControlInterruptResponse`](#sdkcontrolinterruptresponse) receipt listing the messages that were pending when the interrupt arrived |
| `interrupt_cancel_queued_v1` | The `interrupt` control request honors `cancel_queued: true`, cancelling the messages the receipt would otherwise list under `still_queued` and listing them under `cancelled` instead. See [`SDKControlInterruptResponse`](#sdkcontrolinterruptresponse). Requires Claude Code v2.1.219 or later |
| `ask_user_question_unanswered_v1` | Your application can mark a skipped [`AskUserQuestion`](#askuserquestion) question with `unanswered`. Claude Code advertises this capability in v2.1.312 or later |
| `sdk_mcp_manifests` | The `initialize` control request accepts `sdkMcpServerManifests`, MCP handshake results captured from your in-process [SDK MCP servers](/docs/en/agent-sdk/custom-tools). Claude Code advertises this capability in v2.1.286 or later |
| `sdk_mcp_tools_list_changed` | A `tools/list_changed` notification from an [SDK MCP server](/docs/en/agent-sdk/custom-tools) makes Claude Code list that server's tools again, so a tool the server adds mid-session reaches Claude. Claude Code advertises this capability in v2.1.286 or later |
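
A minimal sketch of feature detection against the init message. `InitLike`, `supports`, and `canCancelQueued` are hypothetical names, and `InitLike` keeps only the one field the check reads.

```typescript theme={null}
// Hypothetical subset of SDKSystemMessage.
type InitLike = { capabilities?: string[] };

// Returns false on CLIs older than v2.1.205, where the field is absent.
function supports(init: InitLike, capability: string): boolean {
  return init.capabilities?.includes(capability) ?? false;
}

// Check only the capability you rely on; unrecognized values are ignored.
function canCancelQueued(init: InitLike): boolean {
  return supports(init, "interrupt_cancel_queued_v1");
}
```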

The `plugin_errors` array lists plugin load failures. An entry describes either a plugin that didn't load and is absent from `plugins`, or a plugin that loaded without one of its parts, such as its hooks file. The key is omitted when nothing failed. `SDKSystemMessage` declares `plugin_errors` in Agent SDK v0.3.283 or later.

When a directory or archive from your [`plugins` option](#options) itself fails to load, the entry's `plugin` field holds a positional tag such as `inline[0]` instead of a plugin name. This happens, for example, when the path doesn't exist or the manifest is invalid. Match such an entry to your option by its `path` field.

The table below lists the fields of each `plugin_errors` entry.

| Field | Type | Description |
| - | - | - |
| `plugin` | `string` | The failing plugin's ID, or a positional tag such as `inline[0]` when the plugin directory or archive itself failed to load |
| `type` | `string` | Error category from an open set, such as `path-not-found` or `manifest-validation-error`. Treat a value you don't recognize as a generic failure |
| `message` | `string` | Display text describing the failure |
| `path` | `string` | The absolute path of the plugin directory or archive, present only when that directory or archive itself failed to load. A relative path from your `plugins` option is resolved against the [`cwd`](#options) option |
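
The sketch below matches load failures back to the paths you configured. `failedPluginPaths` is a hypothetical helper, and it assumes that Node's `path.resolve` against `cwd` produces the same absolute string Claude Code reports in `path`.

```typescript theme={null}
import { resolve } from "node:path";

// Same fields as an entry of plugin_errors.
type PluginError = { plugin: string; type: string; message: string; path?: string };

// Hypothetical helper: maps each configured path that failed to its error message.
function failedPluginPaths(
  errors: PluginError[] | undefined,
  pluginPaths: string[],
  cwd: string,
): Record<string, string> {
  const failed: Record<string, string> = {};
  // The key is omitted when nothing failed, so default to an empty list.
  for (const error of errors ?? []) {
    // Entries without a path identify the plugin by ID instead; skip them here.
    if (error.path === undefined) continue;
    // Assumption: resolve() matches how Claude Code builds the absolute path.
    const configured = pluginPaths.find((p) => resolve(cwd, p) === error.path);
    if (configured !== undefined) failed[configured] = error.message;
  }
  return failed;
}
```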

### `SDKPartialAssistantMessage`

Streaming partial message, emitted only when `includePartialMessages` is `true`.

The `parent_tool_use_id` field is always `null`: stream events are emitted for the main session only. For subagent attribution, use complete messages, which carry [`agent_id`](#sdkassistantmessage) and `parent_tool_use_id`, or enable [`forwardSubagentText`](#options) to receive subagent text and thinking as complete messages.

```typescript theme={null}
type SDKPartialAssistantMessage = {
  type: "stream_event";
  event: BetaRawMessageStreamEvent; // From Anthropic SDK
  parent_tool_use_id: string | null;
  uuid: UUID;
  session_id: string;
  ttft_ms?: number; // Time to first token in ms, present only on message_start events
  user_message_uuid?: string;
  user_message_uuids?: string[];
  resume_reason?: string;
};
```

Claude Code sets `user_message_uuid` and `user_message_uuids` on the turn's first non-ping stream event, and again when the message that the turn is answering changes, under the conditions in [`user_message_uuid`](#user_message_uuid). When the turn continues one that a restart interrupted, the stream events that carry those fields also carry [`resume_reason`](#resume_reason).
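
A sketch of accumulating streamed text and time to first token from these messages. It assumes the Anthropic Messages streaming shape, where text arrives in `content_block_delta` events with a `text_delta` delta. `PartialLike`, `StreamState`, and `applyPartial` are hypothetical names that keep only the fields the sketch reads.

```typescript theme={null}
// Hypothetical subset of SDKPartialAssistantMessage and its event.
type PartialLike = {
  event: { type: string; delta?: { type?: string; text?: string } };
  ttft_ms?: number;
};

type StreamState = { text: string; ttftMs?: number };

// Call once per stream_event message, passing in the previous state.
function applyPartial(state: StreamState, msg: PartialLike): StreamState {
  const { event } = msg;
  // ttft_ms is present only on message_start events; keep the first value seen.
  if (event.type === "message_start" && state.ttftMs === undefined) {
    return { ...state, ttftMs: msg.ttft_ms };
  }
  // Assumption: text chunks use the content_block_delta / text_delta shape.
  if (event.type === "content_block_delta" && event.delta?.type === "text_delta") {
    return { ...state, text: state.text + (event.delta.text ?? "") };
  }
  return state;
}
```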

### `SDKCompactBoundaryMessage`

Message indicating a conversation compaction boundary.

```typescript theme={null}
type SDKCompactBoundaryMessage = {
  type: "system";
  subtype: "compact_boundary";
  uuid: UUID;
  session_id: string;
  compact_metadata: {
    trigger: "manual" | "auto";
    pre_tokens: number;
  };
};
```

### `SDKInformationalMessage`

Generic text banner emitted by the agent loop. It carries warnings, notices, and other non-error status lines that Claude Code raises, as well as hook feedback such as a `UserPromptSubmit` hook's block reason.

On Claude Code v2.1.227 or later, a hook's [`systemMessage`](/docs/en/hooks#json-output) can arrive as this message, with each line prefixed by the hook's name, such as `PostToolUse:Bash says:`. Each [event's section](/docs/en/hooks#hook-events) on the hooks page says how that event's output surfaces.

Render `content` as plaintext at the given `level`.

```typescript theme={null}
type SDKInformationalMessage = {
  type: "system";
  subtype: "informational";
  content: string;
  level: "info" | "notice" | "suggestion" | "warning";
  tool_use_id?: string;
  prevent_continuation?: boolean;
  tag?: string;
  uuid: UUID;
  session_id: string;
};
```

A warning whose `tag` is `settings_not_in_effect` means some settings from your app, or from a user, project, or local file, didn't load or were skipped. Follow the steps in `content`. You won't see this warning for every invalid value. Requires TypeScript Agent SDK v0.3.330 or later.
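
A small sketch of turning this message into something a UI can show. `InformationalLike`, `Banner`, and `toBanner` are hypothetical names, and flagging the settings warning separately is one possible design choice.

```typescript theme={null}
// Hypothetical subset of SDKInformationalMessage.
type InformationalLike = {
  content: string;
  level: "info" | "notice" | "suggestion" | "warning";
  tag?: string;
};

type Banner = { level: InformationalLike["level"]; text: string; settingsSkipped: boolean };

function toBanner(msg: InformationalLike): Banner {
  return {
    level: msg.level,
    // Pass content through unchanged; display it as plaintext, not HTML or Markdown.
    text: msg.content,
    // True only for the warning that says some settings didn't take effect.
    settingsSkipped: msg.level === "warning" && msg.tag === "settings_not_in_effect",
  };
}
```

Because the warning doesn't fire for every invalid value, a `false` here doesn't prove that all settings loaded.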

### `SDKWorkerShuttingDownMessage`

Emitted on graceful worker teardown so remote clients can show why the worker exited instead of waiting for a heartbeat timeout. The `reason` is a short snake_case string set by the host CLI, such as `"host_exit"` or `"remote_control_disabled"`. Act on this message only when streaming live. A resumed session replays past instances of it, so ignore those.

```typescript theme={null}
type SDKWorkerShuttingDownMessage = {
  type: "system";
  subtype: "worker_shutting_down";
  reason: string;
  uuid: UUID;
  session_id: string;
};
```
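
A sketch of acting on the message only while streaming live. `shutdownNotice` is a hypothetical helper, and `isLive` is an assumed flag that your application tracks itself, since the message has no field for it.

```typescript theme={null}
// Hypothetical helper: returns text to display, or undefined for a replayed message.
function shutdownNotice(msg: { reason: string }, isLive: boolean): string | undefined {
  // Assumption: isLive is false while a resumed session replays its history.
  if (!isLive) return undefined;
  // reason is snake_case, so replace underscores with spaces for display.
  return `Worker stopped: ${msg.reason.replace(/_/g, " ")}`;
}
```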

### `SDKSessionWritesLostMessage`

Claude Code couldn't save changes to `~/.claude.json` or part of a session transcript because the disk or disk quota was full. Check `lost` for what wasn't saved. The value `global_config` means `~/.claude.json`. [Free up space](/docs/en/errors#could-not-save-because-the-disk-is-full) before the next run. Requires Claude Code v2.1.317 or later.

```typescript theme={null}
type SDKSessionWritesLostMessage = {
  type: "system";
  subtype: "session_writes_lost";
  error_code: "ENOSPC" | "EDQUOT";
  lost: ("transcript" | "global_config")[];
  transcript_session_ids?: string[]; // the sessions whose transcripts lost lines
  uuid: UUID;
  session_id: string;
};
```
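
A minimal sketch of telling the user what wasn't saved. `WritesLostLike`, `describeLostWrites`, and the wording of the message are assumptions for illustration.

```typescript theme={null}
// Hypothetical subset of SDKSessionWritesLostMessage.
type WritesLostLike = {
  error_code: "ENOSPC" | "EDQUOT";
  lost: ("transcript" | "global_config")[];
};

function describeLostWrites(msg: WritesLostLike): string {
  // ENOSPC means the disk is full; EDQUOT means the disk quota is used up.
  const cause = msg.error_code === "ENOSPC" ? "disk full" : "disk quota exceeded";
  // global_config stands for ~/.claude.json.
  const items = msg.lost.map((item) =>
    item === "global_config" ? "~/.claude.json" : "session transcript",
  );
  return `Not saved (${cause}): ${items.join(", ")}`;
}
```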

### `SDKPluginInstallMessage`

Plugin installation progress event. Emitted when [`CLAUDE_CODE_SYNC_PLUGIN_INSTALL`](/docs/en/env-vars) is set, so your Agent SDK application can track marketplace plugin installation before the first turn. The `started` and `completed` statuses bracket the overall install. The `installed` and `failed` statuses report individual marketplaces and include `name`.

```typescript theme={null}
type SDKPluginInstallMessage = {
  type: "system";
  subtype: "plugin_install";
  status: "started" | "installed" | "failed" | "completed";
  name?: string;
  error?: string;
  uuid: UUID;
  session_id: string;
};
```
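
These statuses fit a small reducer that tracks progress until `completed` arrives. The sketch below is one possible approach; `PluginInstallLike`, `InstallProgress`, and `applyInstallEvent` are hypothetical names.

```typescript theme={null}
// Hypothetical subset of SDKPluginInstallMessage.
type PluginInstallLike = {
  status: "started" | "installed" | "failed" | "completed";
  name?: string;
  error?: string;
};

type InstallProgress = {
  done: boolean;
  installed: string[];
  failed: { name: string; error?: string }[];
};

function applyInstallEvent(progress: InstallProgress, msg: PluginInstallLike): InstallProgress {
  // name is typed as optional, so fall back to a placeholder.
  const name = msg.name ?? "unknown";
  switch (msg.status) {
    case "started": // opens the overall install, so reset the state
      return { done: false, installed: [], failed: [] };
    case "installed": // one marketplace succeeded
      return { ...progress, installed: [...progress.installed, name] };
    case "failed": // one marketplace failed
      return { ...progress, failed: [...progress.failed, { name, error: msg.error }] };
    case "completed": // closes the overall install
      return { ...progress, done: true };
  }
}
```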

### `SDKPermissionDeniedMessage`

Stream event emitted when the permission system denies a tool call without an interactive prompt. Use it to render the denial in your UI as it happens, rather than only observing the `is_error` tool result that follows. Which denials it reports depends on how the run handles permission prompts:

* **With a [`canUseTool`](#canusetool) callback** and the default [`permissionPrompts: 'host'`](#options): permission prompts go to your callback, and this event reports the denials Claude Code decides on its own without calling it.
* **With no callback and no MCP prompt tool**: a bare `-p` run, or a `query()` call that sets neither `canUseTool` nor `permissionPromptToolName`, denies any tool call that would have prompted unless a [`PermissionRequest` hook](/docs/en/hooks-guide#limitations) allows it. This event reports those denials as well as the ones Claude Code decides on its own. Before v2.1.223, Claude Code didn't emit this event in runs without a callback.
* **With an MCP prompt tool set in [`permissionPromptToolName`](#options)**: by default, this event doesn't report denied tool calls.
* **With [`permissionPrompts: 'none'`](#options)**: Claude Code denies the calls that would have prompted, even when `canUseTool` or an MCP prompt tool is also set, and this event reports those denials as well as the ones Claude Code decides on its own. Requires Claude Code v2.1.259 or later.

In every configuration, this event skips any denial decided on the `PreToolUse` hook path, whether the hook denied the call itself or a deny rule overrode the hook's allow or ask decision. The event is also best-effort: occasionally Claude Code records a denial without emitting this event, so `permission_denials` on the [result message](#sdkresultmessage) is the authoritative record.

```typescript theme={null}
type SDKPermissionDeniedMessage = {
  type: "system";
  subtype: "permission_denied";
  tool_name: string;
  tool_use_id: string;
  agent_id?: string;
  decision_reason_type?: string;
  decision_reason?: string;
  message: string;
  uuid: UUID;
  session_id: string;
};
```

| Field | Type | Description |
| - | - | - |
| `tool_name` | `string` | Name of the tool that was denied |
| `tool_use_id` | `string` | ID of the `tool_use` block this denial answers |
| `agent_id` | `string` | Subagent ID when the denied call originated inside a subagent. Mirrors the field on `can_use_tool` for host-side routing |
| `decision_reason_type` | `string` | Discriminator for the component that decided, such as `"rule"`, `"mode"`, `"classifier"`, or `"asyncAgent"` |
| `decision_reason` | `string` | Human-readable reason from the deciding component, when available |
| `message` | `string` | Rejection message returned to the model |
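
Because the event is best-effort, a UI can show denials as they stream in and then reconcile against `permission_denials` when the result arrives. A minimal sketch, where `DenialRef` and `missedDenials` are hypothetical names and `tool_use_id` serves as the join key:

```typescript theme={null}
// Hypothetical subset shared by the stream event and the result's denial entries.
type DenialRef = { tool_name: string; tool_use_id: string };

// Returns denials in the result message that never arrived as a stream event.
function missedDenials(streamed: DenialRef[], authoritative: DenialRef[]): DenialRef[] {
  const seen = new Set(streamed.map((d) => d.tool_use_id));
  return authoritative.filter((d) => !seen.has(d.tool_use_id));
}
```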

### `SDKPermissionDenial`

Information about a denied tool use.

```typescript theme={null}
type SDKPermissionDenial = {
  tool_name: string;
  tool_use_id: string;
  tool_input: Record<string, unknown>;
  auto_mode_unchecked?: "no_check_in_session" | "no_verdict";
};
```

The `auto_mode_unchecked` field requires Agent SDK v0.3.337 or later. It says why [auto mode](/docs/en/permission-modes#eliminate-prompts-with-auto-mode) denied the call without a verdict from its safety check:

* **`no_check_in_session`**: the check doesn't run for the session
* **`no_verdict`**: the check gave no verdict on this call

You can receive a `success` [result message](#sdkresultmessage) with `is_error: true` when an entry in its `permission_denials` array has the `auto_mode_unchecked` field. To keep `is_error` false, set the [`CLAUDE_CODE_DISABLE_UNCHECKED_ACTIONS_ERROR`](/docs/en/env-vars#variables) environment variable to `1`.
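
To detect this case, one option is to look for the field on a `success` result that has `is_error` set. A sketch, where `ResultLike` and `uncheckedTools` are hypothetical names and only the fields the check reads are typed:

```typescript theme={null}
// Hypothetical subset of the result message.
type ResultLike = {
  subtype: string;
  is_error: boolean;
  permission_denials: {
    tool_name: string;
    auto_mode_unchecked?: "no_check_in_session" | "no_verdict";
  }[];
};

// Names the tools auto mode denied without a verdict, for a success result flagged as an error.
function uncheckedTools(result: ResultLike): string[] {
  if (result.subtype !== "success" || !result.is_error) return [];
  return result.permission_denials
    .filter((d) => d.auto_mode_unchecked !== undefined)
    .map((d) => d.tool_name);
}
```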

### `SDKContextUsage`

Structured form of the `/context` report, carried as `context_usage` on the [`SDKAssistantMessage`](#sdkassistantmessage) that delivers a `/context` result. Agent SDK v0.3.232 and later export the type. Unlike [`SDKControlGetContextUsageResponse`](#sdkcontrolgetcontextusageresponse), it carries only the data needed to render the usage breakdown, without display fields such as `color` and `gridRows`. Claude Code computes the report with token-counting API requests that don't appear in the message stream; see [how these requests are handled](#sdkcontrolgetcontextusageresponse).

```typescript theme={null}
type SDKContextUsage = {
  model: string;
  total_tokens: number;
  raw_max_tokens: number;
  percentage: number;
  over_limit?: {
    tokens_over: number;
    kind: "hard_limit" | "compaction_window";
  };
  categories: SDKContextUsageCategory[];
  mcp_tools: {
    name: string;
    server_name: string;
    tokens: number;
  }[];
  memory_files: {
    path: string;
    type: string;
    tokens: number;
  }[];
  agents: {
    agent_type: string;
    source: string;
    tokens: number;
  }[];
  skills?: {
    name: string;
    source: string;
    plugin_name?: string;
    tokens: number;
  }[];
};
```

The table lists what Claude Code puts in each field. The fields from `model` through `over_limit` describe the session as a whole, and the collection fields attribute tokens to individual items.

| Field | Type | Description |
| - | - | - |
| `model` | `string` | The model Claude Code computed the usage for: the main loop's model, not a subagent's |
| `total_tokens` | `number` | Claude Code's estimate of the tokens in use. Not clamped to the window, so it can exceed `raw_max_tokens` when the session is over the limit |
| `raw_max_tokens` | `number` | The model's context window, or the lower [auto-compact window](/docs/en/model-config#context-window-and-auto-compaction) when one applies, such as one you set or the 200K boundary Claude Code applies to some models with a 1M-token window. Claude Code measures `total_tokens` against this window |
| `percentage` | `number` | `total_tokens` as a rounded percentage of `raw_max_tokens`, so it can exceed 100 when the session is over the limit |
| `over_limit` | `object` | Present only when `total_tokens` exceeds `raw_max_tokens`. `tokens_over` is the amount over, and `kind` says how Claude Code resolved the window |
| `categories` | [`SDKContextUsageCategory`](#sdkcontextusagecategory)`[]` | One entry per row of the usage-by-category breakdown |
| `mcp_tools` | `object[]` | Tokens attributed to each MCP tool, with its wire name, such as `mcp__linear__create_issue`, and its `server_name` |
| `memory_files` | `object[]` | Tokens attributed to each loaded memory file, with its `path` and a source label such as `Project` or `User` in `type` |
| `agents` | `object[]` | Tokens attributed to each custom subagent definition, with a source identifier such as `projectSettings`, `userSettings`, or `plugin`. Built-in subagents aren't listed |
| `skills` | `object[]` | Tokens attributed to each skill in the skill listing, with a source identifier and, for plugin skills, the plugin's name in `plugin_name`. Absent when no skills contribute tokens |

`over_limit.kind` records how Claude Code resolved the window, not whether the API accepts the next request:

* `hard_limit`: the window is what Claude Code believes to be the model's own limit, past which the API refuses requests
* `compaction_window`: the window is a compaction-policy window, which may or may not coincide with the model's limit

Claude Code evolves the type additively, adding new data as optional fields rather than reshaping existing ones. Read the fields you know and ignore any you don't recognize.
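
A sketch of a one-line usage summary that reads only the session-wide fields. `ContextUsageLike`, `summarizeContext`, and the output wording are assumptions for illustration.

```typescript theme={null}
// Hypothetical subset of SDKContextUsage; other fields are ignored.
type ContextUsageLike = {
  total_tokens: number;
  raw_max_tokens: number;
  percentage: number;
  over_limit?: { tokens_over: number; kind: "hard_limit" | "compaction_window" };
};

function summarizeContext(usage: ContextUsageLike): string {
  // percentage isn't clamped, so it can be above 100.
  const base = `${usage.total_tokens} / ${usage.raw_max_tokens} tokens (${usage.percentage}%)`;
  if (usage.over_limit === undefined) return base;
  // kind describes how the window was resolved, not whether the next request succeeds.
  const limit = usage.over_limit.kind === "hard_limit" ? "model limit" : "compaction window";
  return `${base}, ${usage.over_limit.tokens_over} over the ${limit}`;
}
```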

### `SDKContextUsageCategory`

One row of the `/context` usage-by-category breakdown.

```typescript theme={null}
type SDKContextUsageCategory = {
  name: string;
  tokens: number;
  kind: "used" | "free" | "buffer" | "deferred";
};
```

The table lists what Claude Code puts in each field of a row.

| Field | Type | Description |
| - | - | - |
| `name` | `string` | The row's display name as `/context` prints it, such as `Messages`. Classify rows by `kind`, not by name |
| `tokens` | `number` | The row's token count. Rows can carry zero tokens |
| `kind` | `string` | What the row represents: `used`, `free`, `buffer`, or `deferred` |

Each `kind` value says what the row's tokens are:

* `used`: content that occupies the context window
* `free`: the remaining window
* `buffer`: the compaction reserve
* `deferred`: tool schemas Claude Code holds out of the window and excludes from the usage calculation, listed for awareness
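
A minimal sketch of totaling the rows by `kind` rather than by display name. `CategoryRow` mirrors the type above, and `tokensByKind` is a hypothetical helper.

```typescript theme={null}
type CategoryRow = {
  name: string;
  tokens: number;
  kind: "used" | "free" | "buffer" | "deferred";
};

// Hypothetical helper: sums the token counts for each kind.
function tokensByKind(rows: CategoryRow[]): Record<CategoryRow["kind"], number> {
  const totals = { used: 0, free: 0, buffer: 0, deferred: 0 };
  for (const row of rows) {
    // Classify on kind; name is display text only.
    totals[row.kind] += row.tokens;
  }
  return totals;
}
```

Leave the `deferred` total out of a usage bar, since those tokens aren't in the window.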

### `SDKUsageReport`

Structured form of the `/usage` report, carried as `usage_report` on the [`SDKAssistantMessage`](#sdkassistantmessage) that delivers a `/usage` result. Agent SDK v0.3.273 and later export the type. The type is experimental: its shape may change.

```typescript theme={null}
type SDKUsageReport = {
  session: {
    total_cost_usd: number;
    total_api_duration_ms: number;
    total_duration_ms: number;
    total_lines_added: number;
    total_lines_removed: number;
    model_usage: { [modelName: string]: ModelUsage };
  };
  rate_limits: {
    limits:
      | {
          kind: string;
          group: string;
          percent: number;
          resets_at: string | null;
          scope?: {
            model?: { display_name: string } | null;
            surface?: { display_name: string } | null;
          } | null;
          severity: string;
          is_active: boolean;
        }[]
      | null;
    extra_usage?: {
      is_enabled: boolean;
      monthly_limit: number | null;
      used_credits: number | null;
      utilization: number | null;
      currency?: string | null;
    } | null;
  } | null;
};
```

The top-level fields are `session` and `rate_limits`:

* `session`: Claude Code's running cost and usage totals, read from the same ledger as `total_cost_usd` and `modelUsage` on [`SDKResultMessage`](#sdkresultmessage). Each `model_usage` entry is a [`ModelUsage`](#modelusage).
* `rate_limits`: the plan's usage rows in `limits` and usage-credits spend in `extra_usage`. It is `null` when Claude Code couldn't get the plan's usage, for example when the session's OAuth token lacks the `user:profile` scope.

Claude Code computes `session.total_cost_usd` locally from token counts, so it is an estimate and not what your plan bills. The usage-credits spend the server reports is the separate `extra_usage` block. See [Track cost and usage](/docs/en/agent-sdk/cost-tracking) for the accuracy caveats.

`limits` holds the usage rows exactly as the server sent them. The server decides which meters apply and sets their scope, labels, severity, and order, so render the rows verbatim.

* An empty array means the server reported no meters.
* `null` means Claude Code has no rows to report.

Each row of `limits` describes one usage meter:

| Field | Type | Description |
| - | - | - |
| `kind` | `string` | The server's meter kind, such as `session`, `weekly_all`, or `weekly_scoped`. Classify a row on this, never on a label |
| `group` | `string` | The server's row group, such as `session` or `weekly`. Rows render grouped under it, in the server's order |
| `percent` | `number` | Share of the window used, 0-100 |
| `resets_at` | `string \| null` | ISO 8601 timestamp when the window resets |
| `scope` | `object \| null` | Optional. What a scoped row is for, a model or a surface, with the server's display label |
| `severity` | `string` | The server's severity rating for the row, for choosing a meter's color, such as `normal`, `warning`, or `critical` |
| `is_active` | `boolean` | `true` on the row the server picks for display in a single-value indicator |

Before Agent SDK v0.3.277, the type declared `severity` and `is_active` as optional and nullable, and a row could arrive without them.
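
A sketch of rendering the rows grouped and in the server's order, with `null` and an empty array handled separately. `LimitRow`, `renderLimits`, the placeholder strings, and the fallback from scope label to `kind` are assumptions for illustration.

```typescript theme={null}
// Hypothetical subset of one entry in rate_limits.limits.
type LimitRow = {
  kind: string;
  group: string;
  percent: number;
  scope?: {
    model?: { display_name: string } | null;
    surface?: { display_name: string } | null;
  } | null;
};

function renderLimits(limits: LimitRow[] | null): string[] {
  if (limits === null) return ["No usage rows available"];
  if (limits.length === 0) return ["No meters reported"];

  // A Map keeps insertion order, so groups and rows stay in the server's order.
  const groups = new Map<string, string[]>();
  for (const row of limits) {
    // Assumption: fall back to kind when the row has no scope label.
    const label = row.scope?.model?.display_name ?? row.scope?.surface?.display_name ?? row.kind;
    const lines = groups.get(row.group) ?? [];
    lines.push(`  ${label}: ${row.percent}%`);
    groups.set(row.group, lines);
  }

  const output: string[] = [];
  groups.forEach((lines, group) => output.push(group, ...lines));
  return output;
}
```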

`extra_usage` is the [usage credits](https://support.claude.com/en/articles/12429409-extra-usage-for-paid-claude-plans) spend and cap for the billing period, as the server reports them. It is present when the plan has usage credits. Amounts are in minor units of `currency`, such as cents for USD.

* `monthly_limit` is `null` when this account has no spending cap of its own. On Team and Enterprise plans, don't render `null` as unlimited.
* `is_enabled` is `false` while usage credits can't pay for requests.
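
A sketch of formatting these amounts. `ExtraUsageLike` and `formatExtraUsage` are hypothetical names. The sketch assumes USD when `currency` is missing and assumes the currency's default decimal places in `Intl.NumberFormat` match its minor unit.

```typescript theme={null}
// Hypothetical subset of rate_limits.extra_usage.
type ExtraUsageLike = {
  monthly_limit: number | null;
  used_credits: number | null;
  currency?: string | null;
};

function formatExtraUsage(extra: ExtraUsageLike): string {
  if (extra.used_credits === null) return "Spend unavailable";
  // Assumption: fall back to USD when the server sends no currency.
  const formatter = new Intl.NumberFormat("en-US", {
    style: "currency",
    currency: extra.currency ?? "USD",
  });
  // Assumption: the default decimal places equal the minor unit (2 for USD).
  const digits = formatter.resolvedOptions().maximumFractionDigits ?? 2;
  const money = (minorUnits: number) => formatter.format(minorUnits / 10 ** digits);

  // A null cap is left out of the text rather than shown as unlimited.
  if (extra.monthly_limit === null) return `${money(extra.used_credits)} used`;
  return `${money(extra.used_credits)} of ${money(extra.monthly_limit)}`;
}
```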

### `SDKMessageOrigin`

Provenance of a user-role message. This appears as `origin` on [`SDKUserMessage`](#sdkusermessage). The [`SDKResultMessage`](#sdkresultmessage) for a turn carries the `origin` that Claude Code assigned, so you can tell what triggered that turn.

```typescript theme={null}
type SDKMessageOrigin =
  | { kind: "human" }
  | { kind: "channel"; server: string }
  | {
      kind: "peer";
      from: string;
      fromMode?: "bypass" | "prompting";
      name?: string;
      fromSession?: string;
      senderTaskId?: string;
      body?: string;
      verifiedPeerPid?: number;
    }
  | {
      kind: "task-notification";
      subkind?: "scheduled-trigger" | "peer-send-message" | "external-event";
      fireReason?: string;
      runId?: string;
    }
  | { kind: "coordinator" }
  | { kind: "auto-continuation" }
  | { kind: "unclassified" };
```

Your application can set these kinds of `origin` on a message it sends:

* `{ kind: "human" }`: what the user typed
* `{ kind: "task-notification", subkind: "scheduled-trigger" }`: a [scheduled run you declare](#declare-a-scheduled-run)

Leave the other kinds to Claude Code and Anthropic servers. If you set one of those kinds, Claude reads the message as the user's by default.

To send text the user didn't write, such as a fetched page or another agent's output, send it as its own message with [`isSynthetic`](#sdkusermessage) set to `true` and `origin` unset. Also set [`client_composed`](#sdkusermessage) to `true`, so that text starting with `/` doesn't run as a command.

| `kind` | Meaning |
| - | - |
| `human` | Direct input from the end user. If your application forwards what the user typed as a user message, set its `origin` to `{ kind: "human" }`. Without that `origin`, Claude still reads the message as the user's, but checks that require a human-typed prompt, such as the [`ultracode` workflow keyword](/docs/en/workflows#ask-for-a-workflow-in-your-prompt), don't accept the message. |
| `channel` | Message arriving on a [channel](/docs/en/channels). `server` is the source MCP server name. |
| `peer` | Message from another Claude Code agent: an in-process [teammate](/docs/en/agent-teams) or [subagent](/docs/en/agent-sdk/subagents), or a [cross-session peer](/docs/en/cross-session-messaging), another of your Claude Code sessions. The [desktop app](/docs/en/desktop#work-across-sessions), which relays such messages between your sessions, declares this kind. To relay another agent's output from your own application, set `isSynthetic` and `client_composed` instead. See [Peer origin fields](#peer-origin-fields) for the per-field semantics and the trust model. |
| `task-notification` | Synthetic turn injected for a delivery that arrives without a fresh user prompt, such as a finished background task; see [`SDKTaskNotificationMessage`](#sdktasknotificationmessage) for that case. A prompt your application [declares as a scheduled run](#declare-a-scheduled-run) carries this kind too. The optional `subkind` marks what raised the notification. See [Task-notification subkinds](#task-notification-subkinds). |
| `coordinator` | Message from a team coordinator in an [agent team](/docs/en/agent-teams). |
| `auto-continuation` | Synthetic turn injected when the session continues without fresh user input, such as a command result that triggers a follow-up prompt. |
| `unclassified` | Message marked as not coming from the user, such as an [`SDKUserMessage`](#sdkusermessage) you send with `isSynthetic: true`. Requires Claude Code v2.1.223 or later. |
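
The sketch below builds the two common outgoing messages: text the user typed, and text from somewhere else. `OutgoingMessage`, `fromUser`, and `fromElsewhere` are hypothetical names, and the `type`, `message`, and `parent_tool_use_id` fields are a minimal shape; check [`SDKUserMessage`](#sdkusermessage) for the full type.

```typescript theme={null}
// Minimal shape of an outgoing user message.
type OutgoingMessage = {
  type: "user";
  message: { role: "user"; content: string };
  parent_tool_use_id: null;
  origin?: { kind: "human" };
  isSynthetic?: boolean;
  client_composed?: true;
};

// Text the user typed: mark it as human input.
function fromUser(text: string): OutgoingMessage {
  return {
    type: "user",
    message: { role: "user", content: text },
    parent_tool_use_id: null,
    origin: { kind: "human" },
  };
}

// Text the user didn't write, such as a fetched page: leave origin unset.
function fromElsewhere(text: string): OutgoingMessage {
  return {
    type: "user",
    message: { role: "user", content: text },
    parent_tool_use_id: null,
    isSynthetic: true,
    client_composed: true, // keeps text starting with "/" from running as a command
  };
}
```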

### Task-notification subkinds

When Claude Code delivers a task notification into a session, it sets `subkind` on the notification's `origin` if Anthropic servers verified where that notification came from. It also sets `subkind` when your application [declares the message as a scheduled run](#declare-a-scheduled-run) itself, which requires TypeScript Agent SDK v0.3.280 or later. `subkind` requires Claude Code v2.1.213 or later. Values include:

* `scheduled-trigger`: the notification is a [cloud scheduled task](/docs/en/routines)'s stored prompt, delivered because one of the task's triggers fired: its schedule, its [API trigger](/docs/en/routines#add-an-api-trigger), its [GitHub trigger](/docs/en/routines#add-a-github-trigger), or **Run now**. A prompt your application [declares as a scheduled run](#declare-a-scheduled-run) carries this value too. Claude Code frames these to the model as the session's assigned task, with a different notice from the [notice that other task notifications carry](#sdktasknotificationmessage).
* `peer-send-message`: the notification is a message from another of your sessions, and Anthropic servers verified that both sessions belong to the same private group of sessions. The sender used the server-side `send_message` tool that [cloud sessions](/docs/en/claude-code-on-the-web) use to message each other, not the [cross-session `SendMessage` tool](/docs/en/cross-session-messaging). Requires Claude Code v2.1.224 or later. A `send_message` delivery the servers didn't verify that way gets no `subkind`.
* `external-event`: the notification reports an event outside the session and can quote a third party. [PR activity](/docs/en/claude-code-on-the-web#how-claude-responds-to-pr-activity) can arrive with this value or no `subkind`. Requires Claude Code v2.1.330 or later.

Background events such as a finished task have no `subkind`. Messages from the [cross-session `SendMessage` tool](/docs/en/cross-session-messaging) aren't task notifications and carry `kind: "peer"` with the [peer origin fields](#peer-origin-fields).

`fireReason` says why a `scheduled-trigger` notification fired, as a short lowercase token such as `scheduled`, `manual`, `retry`, `catch_up`, or `api`. Anthropic servers set it on a [cloud scheduled task](/docs/en/routines)'s deliveries, and your application sets it when it declares a scheduled run. It's absent when neither sent one. Requires TypeScript Agent SDK v0.3.280 or later.

A background task can run more than once under the same `task_id`, such as when Claude [resumes a subagent](/docs/en/agent-sdk/subagents#resume-subagents). Each run has its own [`run_id`](#sdktaskstartedmessage). When a run's notification reaches your session as a user message, `runId` on that message's `task-notification` origin holds the same value. A notification can arrive after the task's next run has started, and it still carries the earlier run's ID. To tell which run a turn belongs to, compare `runId`, not `task_id`. Requires TypeScript Agent SDK v0.3.292 or later.
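
A minimal sketch of that comparison, assuming your application records each run's `task_id` and `run_id` as it starts. `RecordedRun`, `OriginLike`, and `findRun` are hypothetical names.

```typescript theme={null}
// Assumption: your application saves one record per run when it starts.
type RecordedRun = { task_id: string; run_id: string };

// Hypothetical subset of SDKMessageOrigin.
type OriginLike = { kind: string; runId?: string };

function findRun(runs: RecordedRun[], origin: OriginLike | undefined): RecordedRun | undefined {
  if (origin === undefined || origin.kind !== "task-notification") return undefined;
  const runId = origin.runId;
  if (runId === undefined) return undefined;
  // Match on run_id: several runs can share a task_id, and notifications can arrive late.
  return runs.find((run) => run.run_id === runId);
}
```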

#### Declare a scheduled run

If your application runs prompts on its own schedule, declare each run so Claude Code frames the turn to the model as a scheduled task rather than as live input from the user. Start the session with `CLAUDE_CODE_HOST_SCHEDULED_RUN` set to `1` in [`env`](#options), then send the run's [`SDKUserMessage`](#sdkusermessage) with `origin: { kind: "task-notification", subkind: "scheduled-trigger", fireReason: "scheduled" }` and without `isSynthetic`. Claude Code ignores the declaration in a process started without that variable. It also ignores it in a process whose environment carries [`CLAUDECODE`](/docs/en/env-vars) or `CLAUDE_CODE_CHILD_SESSION`. Claude Code keeps `fireReason` only when the value is 1 to 32 lowercase letters or underscores. Requires TypeScript Agent SDK v0.3.280 or later.
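
The sketch below prepares both halves of the declaration: the environment for the `env` option and the message to send. `scheduledRunEnv` and `scheduledRunMessage` are hypothetical helpers, the `type`, `message`, and `parent_tool_use_id` fields are an assumed minimal shape of `SDKUserMessage`, and throwing on bad input is a design choice that surfaces cases Claude Code would otherwise ignore.

```typescript theme={null}
type Env = Record<string, string | undefined>;

// Hypothetical helper: builds the value to pass as the env option.
function scheduledRunEnv(base: Env): Env {
  // Claude Code ignores the declaration when either variable is present.
  for (const key of ["CLAUDECODE", "CLAUDE_CODE_CHILD_SESSION"]) {
    if (base[key] !== undefined) {
      throw new Error(`${key} is set, so the declaration would be ignored`);
    }
  }
  return { ...base, CLAUDE_CODE_HOST_SCHEDULED_RUN: "1" };
}

// Hypothetical helper: builds the run's message, with isSynthetic left unset.
function scheduledRunMessage(prompt: string, fireReason = "scheduled") {
  // fireReason is kept only when it is 1 to 32 lowercase letters or underscores.
  if (!/^[a-z_]{1,32}$/.test(fireReason)) {
    throw new Error(`Invalid fireReason: ${fireReason}`);
  }
  return {
    // Assumed minimal message shape; see SDKUserMessage for the full type.
    type: "user" as const,
    message: { role: "user" as const, content: prompt },
    parent_tool_use_id: null,
    origin: {
      kind: "task-notification" as const,
      subkind: "scheduled-trigger" as const,
      fireReason,
    },
  };
}
```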

### Peer origin fields

A `peer` origin identifies which agent sent the message. The sender is either an in-process [teammate](/docs/en/agent-teams) or [subagent](/docs/en/agent-sdk/subagents), or a [cross-session peer](/docs/en/cross-session-messaging), which is another of your Claude Code sessions.

Cross-session peers require Claude Code v2.1.224 or later on macOS and Linux; see [cross-session messaging availability](/docs/en/cross-session-messaging#availability) for the native Windows requirement. A cross-session peer can run on the same machine, or on [another of your machines](/docs/en/cross-session-messaging#message-sessions-on-other-machines) when its message arrives through [Remote Control](/docs/en/remote-control).

* `from`: the teammate's name, the subagent's name or agent ID, or the sender address for a cross-session peer. For a [one-way cross-machine message](/docs/en/cross-session-messaging#message-sessions-on-other-machines), the sender has no reply address and `from` is `"unknown"`. For a cross-session peer the value is sender-authored; `verifiedPeerPid` is the verified identity.
* `fromMode`: the sending session's permission class, `bypass` or `prompting`. Claude Code reads it in the receiving session when it applies the [inbound controls](/docs/en/cross-session-messaging#control-inbound-messages). Requires Agent SDK v0.3.234 or later.
* `senderTaskId`: the sender's agent ID, set by Claude Code. Absent for a cross-session peer.
* `name`: the sender's display name, normalized by Claude Code: it strips Unicode control, format, surrogate, and line or paragraph separator code points, then trims the result and caps it at 64 code points with an ellipsis. Requires Claude Code v2.1.205 or later.
* `fromSession`: the sender's host-openable session ID, set by the sender's host so your UI can link back to the sending session. Like `from`, it is sender-asserted: use it as a navigation target only, and don't treat it as proof of the sender's identity. Requires Claude Code v2.1.216 or later.
* `verifiedPeerPid`: the process ID of the process that connected to this session's cross-session messaging socket, verified by the kernel and read from the connection itself, not from the payload. Use it, not `from`, to identify the sender: `from` is forgeable by any same-user process. Requires Claude Code v2.1.216 or later.
  * The field is absent when Claude Code can't verify the process, such as on Windows or for a message that didn't arrive through the socket. Treat a cross-session message without the field as unverified.
  * Treat the value as provenance rather than an authentication token. When another process forwards the message, the value identifies that process rather than the message's author. Process IDs can also be reused.
* `body`: the text between the `<cross-session-message>` or `<agent-message>` tags in the message text, `message.content`. Requires Claude Code v2.1.205 or later. The field can be absent; see [Render a peer message](#render-a-peer-message) for what to show in that case.

Claude can read more than the `body` field contains, because the message text can also include notes that Claude Code or the desktop app adds.
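
One way to apply the identity rules above is to label each sender by how much Claude Code verified. This is a sketch: `describeSender` and the `trust` labels are hypothetical, `PeerOrigin` is an assumed subset of the origin type, and it assumes a present `senderTaskId` means an in-process sender.

```typescript theme={null}
// Assumed subset of a peer origin; verifiedPeerPid is assumed to be a number.
type PeerOrigin = {
  kind: "peer";
  from: string;
  name?: string;
  senderTaskId?: string;
  verifiedPeerPid?: number;
};

// Hypothetical labels for your UI or logs.
type SenderInfo = {
  display: string;
  trust: "in-process" | "verified-process" | "unverified";
  id?: string;
};

function describeSender(peer: PeerOrigin): SenderInfo {
  // name and from are used for display only, never for identity.
  const display = peer.name ?? peer.from;
  if (peer.senderTaskId !== undefined) {
    // Set by Claude Code and absent for cross-session peers.
    return { display, trust: "in-process", id: peer.senderTaskId };
  }
  if (peer.verifiedPeerPid !== undefined) {
    // Identifies the connecting process, which may have forwarded the message.
    return { display, trust: "verified-process", id: `pid:${peer.verifiedPeerPid}` };
  }
  return { display, trust: "unverified" };
}
```

Even `verified-process` records provenance only, so it shouldn't gate privileged actions on its own.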

#### Render a peer message

To show a peer message in your app, receive it on the stream, then render it:

1. Set the [`extraArgs` option](#options) to `{ "replay-user-messages": null }` to receive peer messages on the stream as [replayed user messages](#sdkusermessagereplay), with `origin` and the text in `message.content`. Without that option, you see a peer message's `origin` only on the [result](#sdkresultmessage) of a turn that the peer message started.
2. Render the `name` and `body` fields. When `body` is absent, render the full message text as plain text, including its tags and any notes. Before Claude Code v2.1.299, render the full message text for every peer message, because a merged turn's `body` field contains only the first message.
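
The two steps can be sketched as follows. `atLeast` and `renderPeerMessage` are hypothetical helpers, the message type is an assumed subset of a replayed user message, and the version string is assumed to be a plain `major.minor.patch` value that your application supplies.

```typescript theme={null}
// Step 1: pass this object as the extraArgs option.
const extraArgs = { "replay-user-messages": null };

// Assumed subset of a replayed peer message.
type ContentBlock = { type: string; text?: string };
type PeerMessage = {
  origin: { kind: "peer"; from: string; name?: string; body?: string };
  message: { content: string | ContentBlock[] };
};

// Hypothetical helper: numeric comparison of dotted version strings.
function atLeast(version: string, minimum: string): boolean {
  const actual = version.split(".").map(Number);
  const required = minimum.split(".").map(Number);
  for (let i = 0; i < required.length; i++) {
    const diff = (actual[i] ?? 0) - required[i];
    if (diff !== 0) return diff > 0;
  }
  return true;
}

// Step 2: pick the sender label and the text to display.
function renderPeerMessage(msg: PeerMessage, claudeCodeVersion: string) {
  const content = msg.message.content;
  const fullText =
    typeof content === "string"
      ? content
      : content
          .filter((block) => block.type === "text")
          .map((block) => block.text ?? "")
          .join("\n");
  // Use body only when it's present and the version is v2.1.299 or later.
  const body = atLeast(claudeCodeVersion, "2.1.299") ? msg.origin.body : undefined;
  return { sender: msg.origin.name ?? msg.origin.from, text: body ?? fullText };
}
```

Display the returned `text` as plain text rather than HTML, since the fallback still contains the message's tags.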

## Hook Types

For a guide on using hooks with examples and common patterns, see the [Hooks guide](/docs/en/agent-sdk/hooks).

### `HookEvent`

Available hook events.

```typescript theme={null}
type HookEvent =
  | "PreToolUse"
  | "PostToolUse"
  | "PostToolUseFailure"
  | "PostToolBatch"
  | "Notification"
  | "UserPromptSubmit"
  | "UserPromptExpansion"
  | "SessionStart"
  | "SessionEnd"
  | "Stop"
  | "StopFailure"
  | "Interrupt"
  | "SubagentStart"
  | "SubagentStop"
  | "PreCompact"
  | "PostCompact"
  | "PreModelSwitch"
  | "PostModelSwitch"
  | "PermissionRequest"
  | "PermissionDenied"
  | "Setup"
  | "TeammateIdle"
  | "TaskCreated"
  | "TaskCompleted"
  | "Elicitation"
  | "ElicitationResult"
  | "ConfigChange"
  | "DirectoryAdded"
  | "WorktreeCreate"
  | "WorktreeRemove"
  | "InstructionsLoaded"
  | "CwdChanged"
  | "FileChanged"
  | "MessageDisplay";
```

### `HookCallback`

Hook callback function type.

```typescript theme={null}
type HookCallback = (
  input: HookInput, // Union of all hook input types
  toolUseID: string | undefined,
  options: { signal: AbortSignal }
) => Promise<HookJSONOutput>;
```

### `HookCallbackMatcher`

A group of hook callbacks with an optional matcher, a shared timeout, and a failure policy.

```typescript theme={null}
interface HookCallbackMatcher {
  matcher?: string;
  hooks: HookCallback[];
  timeout?: number; // Timeout in seconds for all hooks in this matcher
  onFailure?: "continue" | "block"; // "block" blocks the action when a callback fails
}
```

For the failures that `onFailure` covers, see [Block the action when a callback fails](/docs/en/agent-sdk/hooks#block-the-action-when-a-callback-fails).
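
The sketch below pairs a `HookCallback` with a `HookCallbackMatcher`. The types are simplified local copies so the block stands alone, `auditLog` and `auditHook` are hypothetical, and the `"Write|Edit"` matcher assumes the matcher is tested against the tool name; see the [Hooks guide](/docs/en/agent-sdk/hooks) for matcher syntax.

```typescript theme={null}
// Simplified local stand-ins for the SDK types.
type SimpleHookInput = { hook_event_name: string; tool_name?: string };
type SimpleHookCallback = (
  input: SimpleHookInput,
  toolUseID: string | undefined,
  options: { signal: AbortSignal }
) => Promise<Record<string, unknown>>;
type SimpleMatcher = {
  matcher?: string;
  hooks: SimpleHookCallback[];
  timeout?: number;
  onFailure?: "continue" | "block";
};

// Hypothetical in-memory audit log.
const auditLog: string[] = [];

const auditHook: SimpleHookCallback = async (input, toolUseID, { signal }) => {
  // Reject instead of doing work once the hook has been aborted.
  if (signal.aborted) throw new Error("hook aborted");
  auditLog.push(`${input.hook_event_name}:${input.tool_name ?? "-"}:${toolUseID ?? "-"}`);
  // An empty object sets no decision fields.
  return {};
};

const hookConfig: { PreToolUse: SimpleMatcher[] } = {
  PreToolUse: [
    {
      matcher: "Write|Edit", // Assumed tool-name pattern
      hooks: [auditHook],
      timeout: 10, // Seconds
      onFailure: "block"
    }
  ]
};
```

Setting `onFailure` to `"block"` suits an audit hook, where an edit that wasn't logged shouldn't proceed.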

### `HookInput`

Union type of all hook input types.

```typescript theme={null}
type HookInput =
  | PreToolUseHookInput
  | PostToolUseHookInput
  | PostToolUseFailureHookInput
  | PostToolBatchHookInput
  | PermissionDeniedHookInput
  | NotificationHookInput
  | UserPromptSubmitHookInput
  | UserPromptExpansionHookInput
  | SessionStartHookInput
  | SessionEndHookInput
  | StopHookInput
  | StopFailureHookInput
  | InterruptHookInput
  | SubagentStartHookInput
  | SubagentStopHookInput
  | PreCompactHookInput
  | PostCompactHookInput
  | PreModelSwitchHookInput
  | PostModelSwitchHookInput
  | PermissionRequestHookInput
  | SetupHookInput
  | TeammateIdleHookInput
  | TaskCreatedHookInput
  | TaskCompletedHookInput
  | ElicitationHookInput
  | ElicitationResultHookInput
  | ConfigChangeHookInput
  | InstructionsLoadedHookInput
  | DirectoryAddedHookInput
  | WorktreeCreateHookInput
  | WorktreeRemoveHookInput
  | CwdChangedHookInput
  | FileChangedHookInput
  | MessageDisplayHookInput;
```

### `BaseHookInput`

Base type with the fields shared by every hook input type. Each input type below intersects it with its own event-specific fields.

```typescript theme={null}
type BaseHookInput = {
  session_id: string;
  transcript_path: string;
  cwd: string;
  prompt_id?: string;
  permission_mode?: string;
  effort?: { level: string };
  model?: string;
  context_window?: { context_window_size: number };
  agent_id?: string;
  agent_type?: string;
};
```

The `prompt_id` field is a UUID identifying the user prompt currently being processed. It matches the [`prompt.id` attribute on OpenTelemetry events](/docs/en/monitoring-usage#event-correlation-attributes) and is absent until the first user input. Requires Claude Code v2.1.196 or later.

#### `PreToolUseHookInput`

```typescript theme={null}
type PreToolUseHookInput = BaseHookInput & {
  hook_event_name: "PreToolUse";
  tool_name: string;
  tool_input: unknown;
  tool_use_id: string;
  mcp_server?: McpServerProvenance;
};
```

`mcp_server` is present when the tool comes from an MCP server; see [`McpServerProvenance`](#mcpserverprovenance). The `PostToolUse`, `PostToolUseFailure`, `PermissionRequest`, and `PermissionDenied` inputs carry the same field. The field requires Agent SDK v0.3.274 or later.
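
Because `tool_input` is typed as `unknown`, a callback has to narrow it before reading a field. A minimal sketch, using a hypothetical `bashCommand` helper and a local subset of the input type in which `mcp_server` is left as `unknown`:

```typescript theme={null}
// Local subset of PreToolUseHookInput.
type PreToolUseSubset = {
  hook_event_name: "PreToolUse";
  tool_name: string;
  tool_input: unknown;
  tool_use_id: string;
  mcp_server?: unknown;
};

// Hypothetical helper: returns the command for a built-in Bash call,
// or undefined for any other call.
function bashCommand(input: PreToolUseSubset): string | undefined {
  // Skip MCP tools and built-in tools other than Bash.
  if (input.mcp_server !== undefined || input.tool_name !== "Bash") return undefined;
  const toolInput = input.tool_input;
  if (typeof toolInput !== "object" || toolInput === null) return undefined;
  const command = (toolInput as { command?: unknown }).command;
  return typeof command === "string" ? command : undefined;
}
```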

#### `PostToolUseHookInput`

```typescript theme={null}
type PostToolUseHookInput = BaseHookInput & {
  hook_event_name: "PostToolUse";
  tool_name: string;
  tool_input: unknown;
  tool_response: unknown;
  tool_use_id: string;
  duration_ms?: number;
  mcp_server?: McpServerProvenance;
};
```

#### `PostToolUseFailureHookInput`

```typescript theme={null}
type PostToolUseFailureHookInput = BaseHookInput & {
  hook_event_name: "PostToolUseFailure";
  tool_name: string;
  tool_input: unknown;
  tool_use_id: string;
  error: string;
  is_interrupt?: boolean;
  duration_ms?: number;
  mcp_server?: McpServerProvenance;
};
```

#### `PostToolBatchHookInput`

Fires once after all tool calls in a batch have resolved, before the next model request. Each entry's `tool_response` carries the serialized `tool_result` content, so its shape differs from the structured `Output` object in `PostToolUseHookInput`.

```typescript theme={null}
type PostToolBatchHookInput = BaseHookInput & {
  hook_event_name: "PostToolBatch";
  tool_calls: PostToolBatchToolCall[];
};

type PostToolBatchToolCall = {
  tool_name: string;
  tool_input: unknown;
  tool_use_id: string;
  tool_response?: unknown;
};
```
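
Since the hook sees the whole batch, it can add one note for the next model request instead of one per call. This sketch uses a hypothetical `batchOutput` helper and returns the `PostToolBatch` variant of [`SyncHookJSONOutput`](#synchookjsonoutput).

```typescript theme={null}
// Local subset of PostToolBatchToolCall.
type BatchCall = { tool_name: string; tool_use_id: string };

// Hypothetical helper: counts calls per tool, in first-seen order.
function batchOutput(calls: BatchCall[]) {
  const counts = new Map<string, number>();
  for (const call of calls) {
    counts.set(call.tool_name, (counts.get(call.tool_name) ?? 0) + 1);
  }
  const summary = Array.from(counts.entries())
    .map(([tool, count]) => `${tool} x${count}`)
    .join(", ");
  return {
    hookSpecificOutput: {
      hookEventName: "PostToolBatch" as const,
      additionalContext: `Batch finished: ${summary}`
    }
  };
}
```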

#### `PermissionDeniedHookInput`

```typescript theme={null}
type PermissionDeniedHookInput = BaseHookInput & {
  hook_event_name: "PermissionDenied";
  tool_name: string;
  tool_input: unknown;
  tool_use_id: string;
  reason: string;
  mcp_server?: McpServerProvenance;
};
```

#### `NotificationHookInput`

```typescript theme={null}
type NotificationHookInput = BaseHookInput & {
  hook_event_name: "Notification";
  message: string;
  title?: string;
  notification_type: string;
};
```

#### `UserPromptSubmitHookInput`

```typescript theme={null}
type UserPromptSubmitHookInput = BaseHookInput & {
  hook_event_name: "UserPromptSubmit";
  prompt: string;
  session_title?: string;
  attachments?: {
    type: "image" | "document";
    media_type?: string;
    file_path?: string;
  }[]; // requires Claude Code v2.1.348 or later
};
```

#### `UserPromptExpansionHookInput`

```typescript theme={null}
type UserPromptExpansionHookInput = BaseHookInput & {
  hook_event_name: "UserPromptExpansion";
  expansion_type: "slash_command" | "mcp_prompt";
  command_name: string;
  command_args: string;
  command_source?: string;
  prompt: string;
};
```

#### `SessionStartHookInput`

```typescript theme={null}
type SessionStartHookInput = BaseHookInput & {
  hook_event_name: "SessionStart";
  source: "startup" | "resume" | "clear" | "compact" | "fork";
  agent_type?: string;
  model?: string;
  session_title?: string;
  seconds_since_last_response?: number;
  context_tokens?: number;
  prompt_cache_likely_expired?: boolean;
  estimated_cache_write_usd?: number;
};
```

#### `SessionEndHookInput`

```typescript theme={null}
type SessionEndHookInput = BaseHookInput & {
  hook_event_name: "SessionEnd";
  reason: ExitReason; // String from EXIT_REASONS array
};
```

#### `StopHookInput`

```typescript theme={null}
type StopHookInput = BaseHookInput & {
  hook_event_name: "Stop";
  stop_hook_active: boolean;
  last_assistant_message?: string;
  background_tasks?: BackgroundTaskSummary[];
  session_crons?: SessionCronSummary[];
};
```

#### `StopFailureHookInput`

```typescript theme={null}
type StopFailureHookInput = BaseHookInput & {
  hook_event_name: "StopFailure";
  error: SDKAssistantMessageError;
  error_details?: string;
  last_assistant_message?: string;
};
```

#### `InterruptHookInput`

An `Interrupt` callback receives the source of the interrupt and the reason for it. Requires Agent SDK v0.3.335 or later.

```typescript theme={null}
type InterruptHookInput = BaseHookInput & {
  hook_event_name: "Interrupt";
  source: "user" | "session" | "system";
  reason: "stop" | "permission_denied" | "rewind" | "other";
  via?: "terminal" | "client";
};
```

For what each value means, see [Interrupt input](/docs/en/hooks#interrupt-input).

#### `SubagentStartHookInput`

```typescript theme={null}
type SubagentStartHookInput = BaseHookInput & {
  hook_event_name: "SubagentStart";
  agent_id: string;
  agent_type: string;
};
```

#### `SubagentStopHookInput`

```typescript theme={null}
type SubagentStopHookInput = BaseHookInput & {
  hook_event_name: "SubagentStop";
  stop_hook_active: boolean;
  agent_id: string;
  agent_transcript_path: string;
  agent_type: string;
  last_assistant_message?: string;
  background_tasks?: BackgroundTaskSummary[];
  session_crons?: SessionCronSummary[];
};

type BackgroundTaskSummary = {
  id: string;
  type: string;
  status: string;
  description: string;
  command?: string;
  agent_type?: string;
  server?: string;
  tool?: string;
  name?: string;
};

type SessionCronSummary = {
  id: string;
  schedule: string;
  recurring: boolean;
  prompt: string;
};
```

#### `PreCompactHookInput`

```typescript theme={null}
type PreCompactHookInput = BaseHookInput & {
  hook_event_name: "PreCompact";
  trigger: "manual" | "auto";
  custom_instructions: string | null;
};
```

#### `PostCompactHookInput`

```typescript theme={null}
type PostCompactHookInput = BaseHookInput & {
  hook_event_name: "PostCompact";
  trigger: "manual" | "auto";
  compact_summary: string;
};
```

#### `PreModelSwitchHookInput`

Fires before a requested model switch takes effect. `context_tokens` and the fields after it estimate what re-sending the conversation to the new model costs. For the full field descriptions and blocking semantics, see [PreModelSwitch](/docs/en/hooks#premodelswitch).

```typescript theme={null}
type PreModelSwitchHookInput = BaseHookInput & {
  hook_event_name: "PreModelSwitch";
  from_model: string;
  to_model: string;
  requested_model: string | null;
  source: "command" | "picker" | "sdk";
  context_tokens: number;
  prompt_cache_warm: boolean;
  cache_ttl: "5m" | "1h";
  estimated_cache_write_usd: number;
  pricing: "configured" | "catalog" | "default";
};
```
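
The cost estimate makes a simple budget check possible. In this sketch, `checkSwitchCost` and the `MAX_SWITCH_USD` threshold are hypothetical, and the input type is a local subset of the one above.

```typescript theme={null}
// Local subset of PreModelSwitchHookInput.
type ModelSwitchSubset = {
  from_model: string;
  to_model: string;
  estimated_cache_write_usd: number;
};

type ModelSwitchOutput = {
  hookSpecificOutput?: {
    hookEventName: "PreModelSwitch";
    permissionDecision: "deny";
    permissionDecisionReason: string;
  };
};

// Hypothetical budget, in US dollars.
const MAX_SWITCH_USD = 0.5;

function checkSwitchCost(input: ModelSwitchSubset): ModelSwitchOutput {
  // At or under budget: return no decision.
  if (input.estimated_cache_write_usd <= MAX_SWITCH_USD) return {};
  return {
    hookSpecificOutput: {
      hookEventName: "PreModelSwitch",
      permissionDecision: "deny",
      permissionDecisionReason:
        `Switching to ${input.to_model} would cost about ` +
        `$${input.estimated_cache_write_usd.toFixed(2)}`
    }
  };
}
```

The sketch returns `"deny"` rather than `"ask"` because only `/model` in an interactive session shows the confirmation prompt; every other surface treats `"ask"` as a refusal.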

#### `PostModelSwitchHookInput`

Fires after the session's model changes. It carries the same fields as `PreModelSwitchHookInput`, with two more `source` values. See [PostModelSwitch](/docs/en/hooks#postmodelswitch).

```typescript theme={null}
type PostModelSwitchHookInput = BaseHookInput & {
  hook_event_name: "PostModelSwitch";
  from_model: string;
  to_model: string;
  requested_model: string | null;
  source: "command" | "picker" | "sdk" | "auto" | "resume";
  context_tokens: number;
  prompt_cache_warm: boolean;
  cache_ttl: "5m" | "1h";
  estimated_cache_write_usd: number;
  pricing: "configured" | "catalog" | "default";
};
```

#### `PermissionRequestHookInput`

```typescript theme={null}
type PermissionRequestHookInput = BaseHookInput & {
  hook_event_name: "PermissionRequest";
  tool_name: string;
  tool_input: unknown;
  permission_suggestions?: PermissionUpdate[];
  mcp_server?: McpServerProvenance;
};
```

#### `SetupHookInput`

```typescript theme={null}
type SetupHookInput = BaseHookInput & {
  hook_event_name: "Setup";
  trigger: "init" | "maintenance";
};
```

#### `TeammateIdleHookInput`

```typescript theme={null}
type TeammateIdleHookInput = BaseHookInput & {
  hook_event_name: "TeammateIdle";
  teammate_name: string;
  /** @deprecated since v2.1.178. Carries the session-derived team name; will be removed. */
  team_name: string;
};
```

#### `TaskCreatedHookInput`

```typescript theme={null}
type TaskCreatedHookInput = BaseHookInput & {
  hook_event_name: "TaskCreated";
  task_id: string;
  task_subject: string;
  task_description?: string;
  teammate_name?: string;
  /** @deprecated since v2.1.178. Carries the session-derived team name; will be removed. */
  team_name?: string;
};
```

#### `TaskCompletedHookInput`

```typescript theme={null}
type TaskCompletedHookInput = BaseHookInput & {
  hook_event_name: "TaskCompleted";
  task_id: string;
  task_subject: string;
  task_description?: string;
  teammate_name?: string;
  /** @deprecated since v2.1.178. Carries the session-derived team name; will be removed. */
  team_name?: string;
};
```

#### `ElicitationHookInput`

```typescript theme={null}
type ElicitationHookInput = BaseHookInput & {
  hook_event_name: "Elicitation";
  mcp_server_name: string;
  message: string;
  mode?: "form" | "url";
  url?: string;
  elicitation_id?: string;
  requested_schema?: Record<string, unknown>;
};
```

#### `ElicitationResultHookInput`

```typescript theme={null}
type ElicitationResultHookInput = BaseHookInput & {
  hook_event_name: "ElicitationResult";
  mcp_server_name: string;
  elicitation_id?: string;
  mode?: "form" | "url";
  action: "accept" | "decline" | "cancel";
  content?: Record<string, unknown>;
};
```

#### `ConfigChangeHookInput`

```typescript theme={null}
type ConfigChangeHookInput = BaseHookInput & {
  hook_event_name: "ConfigChange";
  source:
    | "user_settings"
    | "project_settings"
    | "local_settings"
    | "policy_settings"
    | "skills";
  file_path?: string;
};
```

#### `InstructionsLoadedHookInput`

```typescript theme={null}
type InstructionsLoadedHookInput = BaseHookInput & {
  hook_event_name: "InstructionsLoaded";
  file_path: string;
  memory_type: "User" | "Project" | "Local" | "Managed";
  load_reason:
    | "session_start"
    | "nested_traversal"
    | "path_glob_match"
    | "include"
    | "compact";
  globs?: string[];
  trigger_file_path?: string;
  parent_file_path?: string;
};
```

#### `DirectoryAddedHookInput`

```typescript theme={null}
type DirectoryAddedHookInput = BaseHookInput & {
  hook_event_name: "DirectoryAdded";
  directory: string;
  source: "slash_command" | "register_repo_root";
};
```

`directory` is the absolute path of the directory that was added. `source` is `"slash_command"` when `/add-dir` added it and `"register_repo_root"` when the SDK control request did.

#### `WorktreeCreateHookInput`

```typescript theme={null}
type WorktreeCreateHookInput = BaseHookInput & {
  hook_event_name: "WorktreeCreate";
  name: string;
};
```

#### `WorktreeRemoveHookInput`

```typescript theme={null}
type WorktreeRemoveHookInput = BaseHookInput & {
  hook_event_name: "WorktreeRemove";
  worktree_path: string;
};
```

#### `CwdChangedHookInput`

```typescript theme={null}
type CwdChangedHookInput = BaseHookInput & {
  hook_event_name: "CwdChanged";
  old_cwd: string;
  new_cwd: string;
};
```

#### `FileChangedHookInput`

```typescript theme={null}
type FileChangedHookInput = BaseHookInput & {
  hook_event_name: "FileChanged";
  file_path: string;
  event: "change" | "add" | "unlink";
};
```

#### `MessageDisplayHookInput`

```typescript theme={null}
type MessageDisplayHookInput = BaseHookInput & {
  hook_event_name: "MessageDisplay";
  turn_id: string;
  message_id: string;
  index: number;
  final: boolean;
  delta: string;
};
```

### `HookJSONOutput`

The value a `HookCallback` resolves to: either an asynchronous or a synchronous output.

```typescript theme={null}
type HookJSONOutput = AsyncHookJSONOutput | SyncHookJSONOutput;
```

#### `AsyncHookJSONOutput`

```typescript theme={null}
type AsyncHookJSONOutput = {
  async: true;
  asyncTimeout?: number;
};
```

#### `SyncHookJSONOutput`

```typescript theme={null}
type SyncHookJSONOutput = {
  continue?: boolean;
  suppressOutput?: boolean;
  stopReason?: string;
  decision?: "approve" | "block";
  systemMessage?: string;
  /**
   * A terminal escape sequence (e.g. OSC 9 / OSC 777 desktop-notification)
   * for Claude Code to emit on your behalf. Only notification/title OSCs
   * (0, 1, 2, 9, 99, 777) and BEL are permitted; a value containing
   * anything else is ignored as a whole. Only the interactive CLI emits
   * it; the SDK ignores the field.
   */
  terminalSequence?: string;
  reason?: string;
  hookSpecificOutput?:
    | {
        hookEventName: "PreToolUse";
        permissionDecision?: "allow" | "deny" | "ask" | "defer";
        permissionDecisionReason?: string;
        updatedInput?: Record<string, unknown>;
        additionalContext?: string;
      }
    | {
        hookEventName: "UserPromptSubmit";
        additionalContext?: string;
        sessionTitle?: string;
        /** When decision is "block", omit the original prompt from the block message. */
        suppressOriginalPrompt?: boolean;
      }
    | {
        hookEventName: "UserPromptExpansion";
        additionalContext?: string;
      }
    | {
        hookEventName: "SessionStart";
        additionalContext?: string;
        initialUserMessage?: string;
        sessionTitle?: string;
        watchPaths?: string[];
        /**
         * Re-scan skill and command directories after SessionStart hooks
         * complete, so skills installed by the hook are available in the
         * same session.
         */
        reloadSkills?: boolean;
      }
    | {
        hookEventName: "Setup";
        additionalContext?: string;
      }
    | {
        hookEventName: "PreModelSwitch";
        /**
         * Same contract as PreToolUse: "allow" proceeds, "deny" cancels
         * the switch, "ask" asks the user to confirm. Only /model in an
         * interactive session shows that prompt; every other surface,
         * set_model requests included, treats "ask" as a refusal.
         */
        permissionDecision?: "allow" | "deny" | "ask";
        permissionDecisionReason?: string;
      }
    | {
        hookEventName: "PostModelSwitch";
        /** Reaches the model with the next request the new model serves. */
        additionalContext?: string;
      }
    | {
        hookEventName: "SubagentStart";
        additionalContext?: string;
      }
    | {
        hookEventName: "PostToolUse";
        additionalContext?: string;
        /**
         * Short note about this tool call's result for the auto mode
         * permission classifier. Capped at 2000 characters, shared across
         * all hooks that respond to the same call; honored on synchronous
         * hook responses only. Don't copy untrusted tool output into it.
         */
        classifierContext?: string;
        updatedToolOutput?: unknown;
        /** @deprecated Use `updatedToolOutput`, which works for all tools. */
        updatedMCPToolOutput?: unknown;
      }
    | {
        hookEventName: "PostToolUseFailure";
        additionalContext?: string;
      }
    | {
        hookEventName: "PostToolBatch";
        additionalContext?: string;
      }
    | {
        hookEventName: "Stop";
        additionalContext?: string;
      }
    | {
        hookEventName: "SubagentStop";
        additionalContext?: string;
      }
    | {
        hookEventName: "PermissionDenied";
        retry?: boolean;
      }
    | {
        hookEventName: "Notification";
        additionalContext?: string;
      }
    | {
        hookEventName: "PermissionRequest";
        decision:
          | {
              behavior: "allow";
              updatedInput?: Record<string, unknown>;
              updatedPermissions?: PermissionUpdate[];
            }
          | {
              behavior: "deny";
              message?: string;
              interrupt?: boolean;
            };
      }
    | {
        hookEventName: "Elicitation";
        action?: "accept" | "decline" | "cancel";
        content?: Record<string, unknown>;
      }
    | {
        hookEventName: "ElicitationResult";
        action?: "accept" | "decline" | "cancel";
        content?: Record<string, unknown>;
      }
    | {
        hookEventName: "CwdChanged";
        watchPaths?: string[];
      }
    | {
        hookEventName: "FileChanged";
        watchPaths?: string[];
      }
    | {
        hookEventName: "WorktreeCreate";
        worktreePath: string;
      }
    | {
        hookEventName: "MessageDisplay";
        /** Text displayed in place of the delta. Omit (or return the delta unchanged) to display the original. */
        displayContent?: string;
      };
};
```
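
`PreToolUse` and `PermissionRequest` express a denial differently: the first uses a flat `permissionDecision`, and the second nests a `decision` object. The hypothetical `denyOutput` helper below sketches both shapes, using a local subset of the type above.

```typescript theme={null}
// Local subset of SyncHookJSONOutput covering the two deny shapes.
type DenyOutput = {
  hookSpecificOutput:
    | {
        hookEventName: "PreToolUse";
        permissionDecision: "deny";
        permissionDecisionReason: string;
      }
    | {
        hookEventName: "PermissionRequest";
        decision: { behavior: "deny"; message: string };
      };
};

// Hypothetical helper: builds the deny shape that matches the event.
function denyOutput(
  eventName: "PreToolUse" | "PermissionRequest",
  reason: string
): DenyOutput {
  if (eventName === "PreToolUse") {
    return {
      hookSpecificOutput: {
        hookEventName: eventName,
        permissionDecision: "deny",
        permissionDecisionReason: reason
      }
    };
  }
  return {
    hookSpecificOutput: {
      hookEventName: eventName,
      decision: { behavior: "deny", message: reason }
    }
  };
}
```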

## Tool Input Types

Input schemas for the built-in Claude Code tools. Import these types from `@anthropic-ai/claude-agent-sdk/sdk-tools` to type-check tool inputs.

The `StructuredOutput` tool has no type here: Claude Code builds its input schema from the schema you pass to `outputFormat`, so there is nothing fixed to export. See [Recognize the StructuredOutput tool call](/docs/en/agent-sdk/structured-outputs#recognize-the-structuredoutput-tool-call) for what that call looks like in your message stream.
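
Type names don't always match tool names: the `Edit` tool uses `FileEditInput`, for example. One way to handle this is a lookup type from tool name to input type. In this sketch, `ToolCall` and `describeCall` are hypothetical, and the input types are trimmed local copies of the ones you would import.

```typescript theme={null}
// Trimmed local copies; import the full types from the sdk-tools entry point.
type FileEditInput = { file_path: string; old_string: string; new_string: string };
type FileReadInput = { file_path: string; offset?: number; limit?: number };
type BashInput = { command: string; timeout?: number };

// Hypothetical map from tool name to input type.
type InputByTool = { Edit: FileEditInput; Read: FileReadInput; Bash: BashInput };

// Discriminated union: { tool: "Edit"; input: FileEditInput } | ...
type ToolCall = {
  [K in keyof InputByTool]: { tool: K; input: InputByTool[K] };
}[keyof InputByTool];

function describeCall(call: ToolCall): string {
  // Switching on the tool name narrows the input type in each branch.
  switch (call.tool) {
    case "Edit":
      return `edit ${call.input.file_path}`;
    case "Read":
      return `read ${call.input.file_path}`;
    case "Bash":
      return `run ${call.input.command}`;
  }
}
```

These types are checked at compile time only, so validate an `unknown` input before treating it as a `ToolCall`.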

### `ToolInputSchemas`

Union of tool input types exported from `@anthropic-ai/claude-agent-sdk/sdk-tools`; members include:

```typescript theme={null}
type ToolInputSchemas =
  | AgentInput
  | ArtifactInput
  | AskUserQuestionInput
  | BashInput
  | CronCreateInput
  | CronDeleteInput
  | CronListInput
  | EnterPlanModeInput
  | EnterWorktreeInput
  | ExitPlanModeInput
  | ExitWorktreeInput
  | FileEditInput
  | FileReadInput
  | FileWriteInput
  | GlobInput
  | GrepInput
  | ListMcpResourcesInput
  | McpInput
  | MonitorInput
  | NotebookEditInput
  | ProjectsInput
  | PushNotificationInput
  | ReadMcpResourceDirInput
  | ReadMcpResourceInput
  | RefreshMcpToolsInput
  | RemoteTriggerInput
  | ReportFindingsInput
  | ScheduleWakeupInput
  | ShowOnboardingRolePickerInput
  | TaskCreateInput
  | TaskGetInput
  | TaskListInput
  | TaskStopInput
  | TaskUpdateInput
  | TodoWriteInput
  | WebFetchInput
  | WebSearchInput
  | WorkflowInput;
```

### Agent

**Tool name:** `Agent`. The previous name `Task` is still accepted as an alias when this tool is available to the session.

The `tools` array in the [`SDKSystemMessage`](#sdksystemmessage) init message lists this tool as `Task` for backward compatibility.
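
Code that checks for this tool may see either name, so it's safer to accept both. A minimal sketch, with hypothetical helper names and the `tools` array assumed to hold tool names as strings:

```typescript theme={null}
// Hypothetical helper: true for the current name and the previous one.
function isAgentTool(toolName: string): boolean {
  return toolName === "Agent" || toolName === "Task";
}

// Hypothetical helper: checks the init message's tools array.
function hasAgentTool(tools: string[]): boolean {
  return tools.some(isAgentTool);
}
```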

> [!NOTE]
>
> The `mode` field is deprecated and ignored on Claude Code v2.1.212 or later. A subagent runs in either the parent session's permission mode or its definition's [`permissionMode`](#agentdefinition), and the [subagent inheritance rules](/docs/en/agent-sdk/permissions#available-modes) decide which.

```typescript theme={null}
type AgentInput = {
  description: string;
  prompt: string;
  subagent_type?: string;
  model?: "sonnet" | "opus" | "haiku" | "fable";
  effort?: "low" | "medium" | "high" | "xhigh" | "max";
  run_in_background?: boolean;
  name?: string;
  team_name?: string; // Deprecated; ignored
  mode?: "acceptEdits" | "auto" | "bypassPermissions" | "default" | "dontAsk" | "plan"; // Deprecated; ignored. The subagent inheritance rules decide a subagent's permission mode
  isolation?: "worktree" | "remote";
};
```

Launches a new agent to handle complex, multi-step tasks autonomously.

### AskUserQuestion

**Tool name:** `AskUserQuestion`

```typescript theme={null}
type AskUserQuestionInput = {
  questions: Array<{
    question: string;
    header: string;
    options: Array<{ label: string; description: string; preview?: string }>;
    multiSelect: boolean;
  }>;
  answers?: Record<string, string>;
  annotations?: Record<string, { preview?: string; notes?: string }>;
  metadata?: { source?: string };
};
```

Asks the user clarifying questions during execution. See [Handle approvals and user input](/docs/en/agent-sdk/user-input#handle-clarifying-questions) for usage details.

When a user skips a question, describe the skip in the `answers` field. To tell a skip from an answer in the [`tool_use_result`](#sdkusermessage) field, also set the [`unanswered`](#askuserquestion-2) field on the skipped question's entry in `updatedInput.annotations`. Set `unanswered` only when [`SDKSystemMessage.capabilities`](#sdksystemmessage) lists `ask_user_question_unanswered_v1`.

This `canUseTool` return value sets `answers` and `unanswered`:

```typescript theme={null}
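// Inside a canUseTool callback, after the user skips an AskUserQuestion question
return {
  behavior: "allow",
  updatedInput: {
    questions: input.questions,
    // Both maps are keyed by the question text
    answers: { "Which database should I use?": "The user skipped this question" },
    annotations: { "Which database should I use?": { unanswered: "skipped" } }
  }
};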
```
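
To handle several questions and respect the capability check, you could build `updatedInput` with a helper like the one below. `buildUpdatedInput` and its `responses` map (where `null` or a missing entry means skipped) are hypothetical, and `capabilities` is assumed to be an array of strings.

```typescript theme={null}
// Local subset of an AskUserQuestionInput question.
type AskedQuestion = { question: string };

type UpdatedAskInput = {
  questions: AskedQuestion[];
  answers: Record<string, string>;
  annotations?: Record<string, { unanswered: "skipped" }>;
};

// Hypothetical helper: responses maps question text to the user's answer.
function buildUpdatedInput(
  questions: AskedQuestion[],
  responses: Record<string, string | null>,
  capabilities: string[]
): UpdatedAskInput {
  const canMarkSkips = capabilities.includes("ask_user_question_unanswered_v1");
  const answers: Record<string, string> = {};
  const annotations: Record<string, { unanswered: "skipped" }> = {};
  for (const { question } of questions) {
    const response = responses[question];
    if (response !== null && response !== undefined) {
      answers[question] = response;
      continue;
    }
    // Always describe the skip; annotate it only when the capability is listed.
    answers[question] = "The user skipped this question";
    if (canMarkSkips) annotations[question] = { unanswered: "skipped" };
  }
  return Object.keys(annotations).length > 0
    ? { questions, answers, annotations }
    : { questions, answers };
}
```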

### Bash

**Tool name:** `Bash`

```typescript theme={null}
type BashInput = {
  command: string;
  // Milliseconds.
  // Foreground: capped at 600000 by default; higher values are clamped.
  // With run_in_background (Claude Code v2.1.285 or later): the background
  // time limit, 1800000 when omitted, capped at 7200000 unless raised.
  timeout?: number;
  description?: string;
  run_in_background?: boolean;
  dangerouslyDisableSandbox?: boolean;
};
```

Executes Bash commands with optional timeout and background execution. The working directory persists between commands, including commands run in later turns of a multi-turn session; shell state such as exported environment variables doesn't. For the limits on which directory changes carry over, see [What persists between commands](/docs/en/tools-reference#what-persists-between-commands). For what sets the foreground ceiling, see [Timeout and output limits](/docs/en/tools-reference#timeout-and-output-limits). For the background time limit, see [Time limit for background commands](/docs/en/tools-reference#time-limit-for-background-commands).
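
The `timeout` rules can be sketched as a small function. `effectiveBashTimeout` is hypothetical; it assumes the default caps haven't been raised and that a background value above its cap is clamped. It returns `undefined` for a foreground call with no `timeout`, since this page doesn't state that default.

```typescript theme={null}
const FOREGROUND_CAP_MS = 600_000;
const BACKGROUND_DEFAULT_MS = 1_800_000;
const BACKGROUND_CAP_MS = 7_200_000;

// Hypothetical helper; assumes default caps and clamping in both modes.
function effectiveBashTimeout(input: {
  timeout?: number;
  run_in_background?: boolean;
}): number | undefined {
  if (input.run_in_background) {
    return Math.min(input.timeout ?? BACKGROUND_DEFAULT_MS, BACKGROUND_CAP_MS);
  }
  // Foreground default isn't modeled here.
  if (input.timeout === undefined) return undefined;
  return Math.min(input.timeout, FOREGROUND_CAP_MS);
}
```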

### Monitor

**Tool name:** `Monitor`

```typescript theme={null}
type MonitorInput = {
  description: string;
  timeout_ms: number;
  command?: string;
  ws?: {
    url: string;
    protocols?: string[];
  };
};
```

Runs a background source and delivers each event to Claude so it can react without polling: `command` runs a script and emits one event per stdout line, and `ws` opens a WebSocket and emits one event per text frame. Provide exactly one of `command` or `ws`. The `ws` source requires Claude Code v2.1.195 or later.

`timeout_ms` is the watch's deadline in milliseconds:

* **Default and limits**: it defaults to 300000 and accepts values up to 3600000. The effective deadline is at most 1800000 (30 minutes), so a larger accepted value is shortened to 1800000.
* **At the deadline**: the watch ends and Claude receives one notice so it can start a new watch if it still needs one.
* **Required in the type**: the exported type marks `timeout_ms` as required because the schema fills in the default; a call that omits it still validates.
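
The source and deadline rules can be sketched together. `monitorDeadline` is a hypothetical helper, and throwing for values above 3600000 is an assumption based on the accepted range.

```typescript theme={null}
// timeout_ms is optional here to model a call that omits it.
type MonitorCall = {
  description: string;
  timeout_ms?: number;
  command?: string;
  ws?: { url: string; protocols?: string[] };
};

// Hypothetical helper: validates the call and returns the effective deadline.
function monitorDeadline(call: MonitorCall): number {
  const hasCommand = call.command !== undefined;
  const hasWs = call.ws !== undefined;
  // Equal flags mean both sources or neither.
  if (hasCommand === hasWs) {
    throw new Error("Provide exactly one of command or ws");
  }
  const requested = call.timeout_ms ?? 300_000;
  // Assumption: values outside the accepted range are rejected.
  if (requested > 3_600_000) {
    throw new Error("timeout_ms must be at most 3600000");
  }
  return Math.min(requested, 1_800_000);
}
```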

When Monitor runs a command, it follows the same permission rules as Bash. See the [Monitor tool reference](/docs/en/tools-reference#monitor-tool) for WebSocket permissions, behavior, and provider availability.

### TaskOutput

Removed in Claude Code v2.1.277, together with its `TaskOutputInput` type. The tool retrieved output from a running or completed background task; Claude now reads a background task's output file with `Read` instead.

A `disallowedTools` entry or a deny rule that still names `TaskOutput` is ignored without a warning.

### Edit

**Tool name:** `Edit`

```typescript theme={null}
type FileEditInput = {
  file_path: string;
  old_string: string;
  new_string: string;
  replace_all?: boolean;
};
```

Performs exact string replacements in files.

### Read

**Tool name:** `Read`

```typescript theme={null}
type FileReadInput = {
  file_path: string;
  offset?: number;
  limit?: number;
  pages?: string;
  allow_large?: boolean;
};
```

Reads files from the local filesystem, including text, images, PDFs, and Jupyter notebooks.

* Use `pages` for PDF page ranges (for example, `"1-5"`).
* `allow_large` lets Claude read a text file past the [usual size limits](/docs/en/tools-reference#large-files) when the session's context window has room. It requires Agent SDK v0.3.296 or later, which bundles Claude Code v2.1.296.

For a PDF, Claude receives the file's contents inside the Read call's `tool_result` content. A read that returns the `pdf` [output](#tool-output-types) carries a summary `text` block followed by a `document` block. One that returns the `parts` output carries the summary `text` block followed by one block per extracted page: an `image` block, or a `text` block naming the page when Claude Code couldn't render it as an image. Before Agent SDK v0.3.242, Claude Code delivered the file's contents as a separate `user` message after the tool result.
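
To tell the two layouts apart in a `tool_result`, you can inspect the blocks after the summary. This sketch assumes Agent SDK v0.3.242 or later; `describePdfRead` is hypothetical and the block types are reduced to the fields it reads.

```typescript theme={null}
// Reduced content block types.
type ResultBlock =
  | { type: "text"; text: string }
  | { type: "image" }
  | { type: "document" };

type PdfReadInfo =
  | { output: "pdf"; summary: string }
  | { output: "parts"; summary: string; imagePages: number; unrenderedPages: string[] };

// Hypothetical helper: classifies the tool_result content of a PDF read.
function describePdfRead(blocks: ResultBlock[]): PdfReadInfo {
  const [first, ...rest] = blocks;
  if (first === undefined || first.type !== "text") {
    throw new Error("Expected a summary text block first");
  }
  // pdf output: the summary followed by one document block.
  if (rest.length === 1 && rest[0].type === "document") {
    return { output: "pdf", summary: first.text };
  }
  // parts output: one image or text block per extracted page.
  let imagePages = 0;
  const unrenderedPages: string[] = [];
  for (const block of rest) {
    if (block.type === "image") imagePages += 1;
    else if (block.type === "text") unrenderedPages.push(block.text);
  }
  return { output: "parts", summary: first.text, imagePages, unrenderedPages };
}
```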

### Write

**Tool name:** `Write`

```typescript theme={null}
type FileWriteInput = {
  file_path: string;
  content: string;
};
```

Writes a file to the local filesystem, overwriting it if it already exists.

### Glob

**Tool name:** `Glob`

```typescript theme={null}
type GlobInput = {
  pattern: string;
  path?: string;
};
```

Finds files whose paths match a glob pattern, in a codebase of any size.

### Grep

**Tool name:** `Grep`

```typescript theme={null}
type GrepInput = {
  pattern: string;
  path?: string;
  glob?: string;
  type?: string;
  output_mode?: "content" | "files_with_matches" | "count";
  "-i"?: boolean;
  "-o"?: boolean; // print only the matched parts of each line; requires output_mode: "content"
  "-n"?: boolean;
  "-B"?: number;
  "-A"?: number;
  "-C"?: number;
  context?: number;
  head_limit?: number;
  offset?: number;
  multiline?: boolean;
};
```

Searches file contents with regular expressions. The tool is built on ripgrep.
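
The flag-style keys need quotes in an object literal, and `-o` depends on `output_mode`. The sketch below shows one plausible input and a check for that dependency. `GrepFields` copies a subset of `GrepInput`; the pattern, the path, and `onlyMatchingIsValid` are illustrative assumptions.

```typescript theme={null}
// Subset of GrepInput, copied locally so the example stands alone.
type GrepFields = {
  pattern: string;
  path?: string;
  glob?: string;
  output_mode?: "content" | "files_with_matches" | "count";
  "-o"?: boolean;
  "-n"?: boolean;
};

// Illustrative input: print only the matched TODO tags in TypeScript files.
const todoSearch: GrepFields = {
  pattern: "TODO\\([a-z]+\\)",
  path: "src", // hypothetical directory
  glob: "*.ts",
  output_mode: "content",
  "-o": true,
  "-n": true
};

// Hypothetical check: "-o" requires output_mode "content".
function onlyMatchingIsValid(input: GrepFields): boolean {
  return input["-o"] !== true || input.output_mode === "content";
}
```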

### TaskStop

**Tool name:** `TaskStop`

```typescript theme={null}
type TaskStopInput = {
  task_id?: string;
  shell_id?: string; // Deprecated: use task_id
};
```

Stops a running background task or shell by ID. As of Claude Code v2.1.198, `task_id` also accepts the agent ID or name of an agent-team teammate or a named background agent.

### NotebookEdit

**Tool name:** `NotebookEdit`

```typescript theme={null}
type NotebookEditInput = {
  notebook_path: string;
  cell_id?: string;
  new_source: string;
  cell_type?: "code" | "markdown";
  edit_mode?: "replace" | "insert" | "delete";
};
```

Edits cells in Jupyter notebook files.

### WebFetch

**Tool name:** `WebFetch`

```typescript theme={null}
type WebFetchInput = {
  url: string;
  prompt: string;
  offset?: number;
};
```

Fetches content from a URL and processes it with an AI model.

`offset` is the number of characters to skip from the start of the page. Claude sets it to keep reading a long page. The field requires Agent SDK v0.3.290 or later.

### WebSearch

**Tool name:** `WebSearch`

```typescript theme={null}
type WebSearchInput = {
  query: string;
  allowed_domains?: string[];
  blocked_domains?: string[];
};
```

Searches the web and returns formatted results.

### Workflow

**Tool name:** `Workflow`

```typescript theme={null}
type WorkflowInput = {
  script?: string;
  name?: string;
  scriptPath?: string;
  args?: unknown; // any JSON value; the published typings render this as an object map
  resumeFromRunId?: string;
  title?: string; // ignored; the script's meta block sets the title
  description?: string; // ignored; the script's meta block sets the description
};
```

Runs a [dynamic workflow](/docs/en/workflows): a script that orchestrates many subagents in the background and returns one consolidated result. The `Workflow` tool is available in Agent SDK v0.3.149 and later. At least one of `script`, `name`, or `scriptPath` is required.

| Field | Type | Description |
| - | - | - |
| `script` | `string` | Inline workflow script. Must begin with `export const meta = { name, description }` as a literal, followed by the script body using `agent()`, `parallel()`, `pipeline()`, and `phase()`. An optional `phases` array in `meta` groups agents under named stages in the progress view |
| `name` | `string` | Name of a built-in workflow or one saved in `.claude/workflows/`. Resolved to a script |
| `scriptPath` | `string` | Path to a workflow script file on disk, such as the `scriptPath` a previous run returned. Takes precedence over `script` and `name`. Claude Code rejects `scriptPath` with an error when the session's tools don't include `Read` |
| `args` | `unknown` | Input value exposed to the script as the global `args`, for parameterized named workflows such as a research question or a list of file paths. Pass arrays and objects as actual JSON values, not as a JSON-encoded string |
| `resumeFromRunId` | `string` | Run ID of a prior `Workflow` invocation to resume. Completed `agent()` calls with unchanged inputs usually return cached results; the rest run live. [Resume after a pause](/docs/en/workflows#resume-after-a-pause) covers which completed calls re-run. Same session only |
| `title` | `string` | Ignored; the script's `meta` block sets the title |
| `description` | `string` | Ignored; the script's `meta` block sets the description |
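
A minimal sketch of the source and `args` rules, for code that inspects a `Workflow` call. The workflow name, the file paths, and `workflowSource` are hypothetical. The table only states that `scriptPath` wins, so the helper doesn't rank `script` against `name`.

```typescript theme={null}
// Subset of WorkflowInput, copied locally so the example stands alone.
type WorkflowFields = {
  script?: string;
  name?: string;
  scriptPath?: string;
  args?: unknown;
};

// Hypothetical helper: reports which field supplies the script.
function workflowSource(input: WorkflowFields): "scriptPath" | "script or name" {
  if (input.scriptPath !== undefined) return "scriptPath"; // takes precedence
  if (input.script !== undefined || input.name !== undefined) return "script or name";
  throw new Error("One of script, name, or scriptPath is required");
}

// Hypothetical named workflow. args is a real array, not a JSON-encoded string.
const auditRun: WorkflowFields = {
  name: "audit-files",
  args: ["src/a.ts", "src/b.ts"]
};
```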

### TodoWrite

**Tool name:** `TodoWrite`

```typescript theme={null}
type TodoWriteInput = {
  todos: Array<{
    content: string;
    status: "pending" | "in_progress" | "completed";
    activeForm: string;
  }>;
};
```

Creates and manages a structured task list for tracking progress.

> [!NOTE]
>
> The following tools are available by default only on Claude Opus 4.7, Claude Sonnet 4.6, Claude Haiku 4.5, and earlier models. On every other model, including model IDs Claude Code doesn't recognize, they aren't available unless you opt in:
>
> * `TodoWrite`
> * `TaskCreate`
> * `TaskGet`
> * `TaskUpdate`
> * `TaskList`
>
> Wherever the tools are available, Claude Code provides the four Task tools, or `TodoWrite` instead when you set `CLAUDE_CODE_ENABLE_TASKS=0`.
>
> This default set applies in Claude Code v2.1.268 and later, which the TypeScript Agent SDK bundles from v0.3.268.
>
> See [Model availability](/docs/en/agent-sdk/todo-tracking#model-availability) to opt in.

### TaskCreate

**Tool name:** `TaskCreate`

```typescript theme={null}
type TaskCreateInput = {
  subject: string;
  description: string;
  activeForm?: string;
  metadata?: Record<string, unknown>;
};
```

Creates a single task and returns its assigned ID.

### TaskUpdate

**Tool name:** `TaskUpdate`

```typescript theme={null}
type TaskUpdateInput = {
  taskId: string;
  status?: "pending" | "in_progress" | "completed" | "deleted";
  subject?: string;
  description?: string;
  activeForm?: string;
  addBlocks?: string[];
  addBlockedBy?: string[];
  owner?: string;
  metadata?: Record<string, unknown>;
};
```

Patches one task by ID. Set `status` to `"deleted"` to remove it.
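
Because each call is a patch, an app that mirrors the task list can apply only the fields that are present. This is one possible sketch covering three fields; `LocalTask` and `applyTaskUpdate` are hypothetical, and ignoring unknown IDs is a choice made for the example.

```typescript theme={null}
// Subset of TaskUpdateInput, copied locally so the example stands alone.
type TaskPatch = {
  taskId: string;
  status?: "pending" | "in_progress" | "completed" | "deleted";
  subject?: string;
  owner?: string;
};

// Hypothetical shape for the app's own copy of a task.
type LocalTask = {
  subject: string;
  status: "pending" | "in_progress" | "completed";
  owner?: string;
};

// Hypothetical helper: applies one patch to the app's mirror of the list.
function applyTaskUpdate(tasks: Map<string, LocalTask>, patch: TaskPatch): void {
  const { taskId, status, subject, owner } = patch;
  if (status === "deleted") {
    tasks.delete(taskId);
    return;
  }
  const task = tasks.get(taskId);
  if (!task) return; // assumption: skip IDs the app hasn't seen
  // Fields the patch omits keep their current values.
  if (status !== undefined) task.status = status;
  if (subject !== undefined) task.subject = subject;
  if (owner !== undefined) task.owner = owner;
}
```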

### TaskGet

**Tool name:** `TaskGet`

```typescript theme={null}
type TaskGetInput = {
  taskId: string;
};
```

Returns full details for one task, or `null` when the ID is not found.

### TaskList

**Tool name:** `TaskList`

```typescript theme={null}
type TaskListInput = {};
```

Returns a snapshot of all tasks in the current list.

### ExitPlanMode

**Tool name:** `ExitPlanMode`

```typescript theme={null}
type ExitPlanModeInput = {
  /** Deprecated: no longer used. */
  allowedPrompts?: Array<{
    tool: "Bash";
    prompt: string;
  }>;
  [k: string]: unknown;
};
```

Exits plan mode. The `allowedPrompts` field is deprecated and ignored; Claude Code still accepts it so existing callers and transcripts validate. Before Claude Code v2.1.205, the field requested prompt-based Bash permissions for implementing the plan.

### ListMcpResources

**Tool name:** `ListMcpResourcesTool`

```typescript theme={null}
type ListMcpResourcesInput = {
  server?: string;
};
```

Lists available MCP resources from connected servers.

### ReadMcpResource

**Tool name:** `ReadMcpResourceTool`

```typescript theme={null}
type ReadMcpResourceInput = {
  server: string;
  uri: string;
};
```

Reads a specific MCP resource from a server.

### EnterWorktree

**Tool name:** `EnterWorktree`

```typescript theme={null}
type EnterWorktreeInput = {
  name?: string;
  path?: string;
};
```

Creates and enters a temporary git worktree for isolated work. Pass `path` to switch into an existing worktree instead of creating a new one; `name` and `path` are mutually exclusive. On first entry, `path` must point to a registered worktree of the current repository or, in a multi-repo workspace, of a repository nested inside it. From within a worktree session, it must be under `.claude/worktrees/` of the session's repository.

### ExitWorktree

**Tool name:** `ExitWorktree`

```typescript theme={null}
type ExitWorktreeInput = {
  action: "keep" | "remove";
  discard_changes?: boolean;
};
```

Exits the current git worktree and returns to the original working directory. The `keep` action leaves the worktree and branch on disk, while `remove` deletes both. `discard_changes` must be `true` when removing a worktree that has uncommitted files or unmerged commits.
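
If your app inspects tool calls before they run, it may want to flag the one combination that can throw away uncommitted or unmerged work. A small sketch, where `mayDiscardWork` is a hypothetical helper:

```typescript theme={null}
// Copied from the type above so the example stands alone.
type ExitWorktreeInput = {
  action: "keep" | "remove";
  discard_changes?: boolean;
};

// Hypothetical helper: true when the call can delete a worktree that still
// holds uncommitted files or unmerged commits.
function mayDiscardWork(input: ExitWorktreeInput): boolean {
  return input.action === "remove" && input.discard_changes === true;
}
```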

### EnterPlanMode

**Tool name:** `EnterPlanMode`

```typescript theme={null}
type EnterPlanModeInput = {};
```

Enters plan mode, where Claude researches and presents a plan before making changes.

### CronCreate

**Tool name:** `CronCreate`

```typescript theme={null}
type CronCreateInput = {
  cron: string;
  prompt: string;
  recurring?: boolean;
  durable?: boolean;
};
```

Schedules a prompt to run on a 5-field cron schedule in local time. Set `recurring` to `false` to fire once at the next match. Jobs are session-scoped by default. See [Session-scoped scheduled tasks](/docs/en/scheduled-tasks).

Setting `durable` to `true` requests persistence to `.claude/scheduled_tasks.json` so the job survives restarts. Durable scheduling isn't available in every session: when it isn't, Claude Code accepts `durable: true` but creates the job session-only. Read the output's `durable` field to see whether the job persisted.
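
One way to detect the silent fallback is to compare the request with the result. In this sketch the prompt text and `fellBackToSessionOnly` are hypothetical, and the output is assumed to expose `durable` as an optional Boolean.

```typescript theme={null}
// Copied from the type above so the example stands alone.
type CronCreateInput = {
  cron: string;
  prompt: string;
  recurring?: boolean;
  durable?: boolean;
};

// Illustrative job: 09:00 local time, Monday through Friday.
const weekdayReport: CronCreateInput = {
  cron: "0 9 * * 1-5",
  prompt: "Summarize yesterday's failed builds", // hypothetical prompt
  recurring: true,
  durable: true
};

// Hypothetical helper. Assumption: the output's durable field is an optional Boolean.
function fellBackToSessionOnly(
  input: CronCreateInput,
  output: { durable?: boolean }
): boolean {
  return input.durable === true && output.durable !== true;
}
```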

### CronDelete

**Tool name:** `CronDelete`

```typescript theme={null}
type CronDeleteInput = {
  id: string;
};
```

Deletes a scheduled cron job by the ID returned from `CronCreate`.

### CronList

**Tool name:** `CronList`

```typescript theme={null}
type CronListInput = {};
```

Lists the scheduled cron jobs: durable jobs from `.claude/scheduled_tasks.json` and session-only jobs from the current session.

### ScheduleWakeup

**Tool name:** `ScheduleWakeup`

```typescript theme={null}
type ScheduleWakeupInput = {
  delaySeconds?: number; // required unless stop is true
  reason?: string; // required unless stop is true
  prompt?: string; // required unless stop is true
  noop?: boolean;
  stop?: boolean;
};
```

Schedules a one-shot wake-up that fires the given prompt after a delay. This tool backs the self-paced `/loop` command. The runtime clamps `delaySeconds` to between 60 and 3600 seconds.

The Boolean fields do the following when `true`:

* `noop`: reports a wake-up where nothing changed.
* `stop`: cancels the pending wake-up and ends any self-paced `/loop`. Requires Claude Code v2.1.202 or later.

See the [ScheduleWakeup row in the tools reference](/docs/en/tools-reference).
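
To show when a wake-up will fire, an app can reproduce the clamp on its side. `effectiveDelaySeconds` is a hypothetical helper that mirrors the documented bounds, not the runtime's own code.

```typescript theme={null}
const MIN_DELAY_SECONDS = 60;
const MAX_DELAY_SECONDS = 3600;

// Hypothetical helper: returns the clamped delay, or null for a stop call.
function effectiveDelaySeconds(input: {
  delaySeconds?: number;
  stop?: boolean;
}): number | null {
  if (input.stop === true) return null; // cancels instead of scheduling
  if (input.delaySeconds === undefined) {
    throw new Error("delaySeconds is required unless stop is true");
  }
  return Math.min(MAX_DELAY_SECONDS, Math.max(MIN_DELAY_SECONDS, input.delaySeconds));
}

console.log(effectiveDelaySeconds({ delaySeconds: 10 })); // 60
console.log(effectiveDelaySeconds({ delaySeconds: 7200 })); // 3600
```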

### RemoteTrigger

**Tool name:** `RemoteTrigger`

```typescript theme={null}
type RemoteTriggerInput = {
  action:
    | "list"
    | "get"
    | "create"
    | "update"
    | "run"
    | "create_webhook_trigger"
    | "list_runs"
    | "get_run_log";
  trigger_id?: string;
  session_id?: string;
  cursor?: string;
  body?: {
    [k: string]: unknown;
  };
};
```

Manages [cloud scheduled tasks](/docs/en/routines), formerly routines: the scheduled and triggered Claude Code runs hosted in the cloud. This tool backs the `/schedule` command. `trigger_id` is required for the `get`, `update`, `run`, and `list_runs` actions. `body` is required for `create`, `update`, and `create_webhook_trigger`, and optional for `run`.
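
The type marks both fields optional, so the per-action requirements need a runtime check. A minimal sketch that covers only the `trigger_id` and `body` rules; `missingTriggerFields` is a hypothetical name.

```typescript theme={null}
// Actions that require each field.
const NEEDS_TRIGGER_ID = new Set(["get", "update", "run", "list_runs"]);
const NEEDS_BODY = new Set(["create", "update", "create_webhook_trigger"]);

// Hypothetical helper: lists the required fields a call leaves out.
function missingTriggerFields(input: {
  action: string;
  trigger_id?: string;
  body?: Record<string, unknown>;
}): string[] {
  const missing: string[] = [];
  if (NEEDS_TRIGGER_ID.has(input.action) && input.trigger_id === undefined) {
    missing.push("trigger_id");
  }
  if (NEEDS_BODY.has(input.action) && input.body === undefined) {
    missing.push("body");
  }
  return missing;
}
```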

`create_webhook_trigger`, `list_runs`, and `get_run_log` each require a minimum Claude Code version:

* **`create_webhook_trigger`**: attaches an event source to an existing scheduled task, such as a [GitHub event](/docs/en/routines#add-a-github-trigger) that fires it. The `body` names the source, the events, and the task to fire. Requires Claude Code v2.1.225 or later.
* **`list_runs` and `get_run_log`**: `list_runs` lists a scheduled task's recent runs, and `get_run_log` reads one run's log. `session_id` names the run to read, from a `list_runs` result, and `cursor` pages through either action's results. Both actions require Claude Code v2.1.227 or later.

This tool is available only when the session is authenticated with a claude.ai account on a plan with cloud scheduled tasks enabled. It is absent when your organization's `allow_remote_sessions` policy is off. On Claude Code v2.1.227 or later, the tool is also absent when an Owner has [turned off scheduled tasks for the organization](/docs/en/routines#routines-are-disabled-by-your-organizations-policy).

### PushNotification

**Tool name:** `PushNotification`

```typescript theme={null}
type PushNotificationInput = {
  message: string;
  status?: "proactive";
};
```

Sends a proactive push notification to the user. Keep `message` under 200 characters because mobile operating systems truncate longer text. See the [PushNotification row in the tools reference](/docs/en/tools-reference) for provider availability; push delivery runs through Anthropic-hosted infrastructure that isn't accessible from Amazon Bedrock, Claude Platform on AWS, Google Cloud's Agent Platform, or Microsoft Foundry.

### REPL

Runs the JavaScript that Claude writes in [Code Mode](/docs/en/code-mode). Through Claude Code v2.1.274, `CLAUDE_CODE_REPL=1` in the [`env` option](#options) turned on an earlier experimental tool with this name.

### ReportFindings

**Tool name:** `ReportFindings`

```typescript theme={null}
type ReportFindingsInput = {
  level?: "low" | "medium" | "high" | "xhigh" | "max";
  findings: Array<{
    file: string;
    line?: number;
    summary: string;
    failure_scenario: string;
    short_summary?: string;
    category?: string;
    severity?: "important" | "pre_existing" | "nit";
    verdict?: "CONFIRMED" | "PLAUSIBLE";
    outcome?: "fixed" | "skipped" | "no_change_needed";
  }>;
};
```

Reports code-review findings as a structured list so Claude Code can render them instead of printing them as text. Findings are ordered most severe first, with at most 32 per call, and the array is empty when no finding survived the review. Requires Claude Code v2.1.196 or later.

`level` is optional and holds the effort level Claude reports for the review. Claude Code doesn't compare it with the level the review ran at, so the two can differ.

Each finding carries these fields:

* `file`: repo-relative path the finding is in. The optional `line` is the 1-indexed line it anchors to.
* `summary`: statement of the defect. `failure_scenario` describes the concrete inputs and state that lead to the wrong output or crash.
* `short_summary`: optional compressed label of at most 60 characters for compact display. Requires Claude Code v2.1.212 or later.
* `category`: optional short kebab-case slug of the finding type, such as `correctness` or `test-coverage`. Requires Claude Code v2.1.199 or later.
* `severity`: optional rating of the finding. Requires Claude Code v2.1.328 or later.
* `verdict`: set when a verify pass ran; absent on inline-only reviews.
* `outcome`: set only when re-reporting after applying fixes.
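
The sketch below shows what one finding might look like, along with a check of the two numeric limits. The file path, the finding text, and `withinFindingLimits` are made up for illustration.

```typescript theme={null}
// Subset of a finding, copied locally so the example stands alone.
type Finding = {
  file: string;
  line?: number;
  summary: string;
  failure_scenario: string;
  short_summary?: string;
  category?: string;
};

// Hypothetical finding, for illustration only.
const sampleFinding: Finding = {
  file: "src/cart.ts", // repo-relative
  line: 42, // 1-indexed
  summary: "Average price divides by the item count without checking for zero",
  failure_scenario: "An empty cart computes 0 / 0 and displays NaN",
  short_summary: "Empty cart shows NaN",
  category: "correctness"
};

// Hypothetical check: at most 32 findings, short_summary at most 60 characters.
function withinFindingLimits(findings: Finding[]): boolean {
  return (
    findings.length <= 32 &&
    findings.every((finding) => (finding.short_summary ?? "").length <= 60)
  );
}
```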

### Artifact

**Tool name:** `Artifact`

```typescript theme={null}
type ArtifactInput = {
  action?: "publish" | "list";
  file_path?: string;
  favicon?: string;
  icon?: string;
  limit?: number;
  scope?: "mine" | "shared" | "all";
  title?: string;
  description?: string;
  label?: string;
  url?: string;
  force?: boolean;
  capabilities?: Record<string, unknown>;
  contract?: "latest" | string;
};
```

Publishes a local `.html` or `.md` file as a hosted artifact page, or lists the user's published artifacts. Omit `action` or pass `"publish"` to publish `file_path`, which is required for the publish action. Each field below applies to a publish:

* `icon`: one short generic word for the artifact's browser-tab icon, such as `chart` or `map`. Claude includes it on a first publish and omits it on an update, which keeps the artifact's stored icon.
* `favicon`: deprecated, and Claude omits it.
* `title`: names the published page in the browser tab and gallery when the HTML file has no `<title>` tag.
* `url`: targets an existing artifact to update in place instead of creating a new one.

`force` is a last-resort overwrite that discards a newer version another session published. On a conflict, the failed publish returns the newer content; Claude merges its changes onto that content, or re-reads the artifact, and publishes again. Pass `force` only when the user explicitly asks to discard that version.

Set `action` to `"list"` to enumerate the user's published artifacts; only `limit` and `scope` may accompany it. `scope` defaults to `"mine"`, which lists artifacts the user owns; `"shared"` lists artifacts other people shared with the user, and `"all"` lists both.

`limit` sets the most artifacts a listing returns, from 1 to 200. A `limit` above 50 requires Agent SDK v0.3.292 or later. Without `limit`, a listing returns up to 25.

Two more fields configure the published page's runtime:

* `capabilities`: the runtime capabilities the published page uses, keyed by capability name, such as the [connectors the page may call](/docs/en/artifacts#pull-live-data-with-mcp-connectors). The artifact service validates the declaration and rejects a publish that names a capability the account can't use or gives one an invalid config. Pass `{}` to clear a stored declaration, and omit the field on a redeploy to keep it. Requires Agent SDK v0.3.235 or later.
* `contract`: the runtime version the published page runs against. Omit it to keep the artifact's current version, pass `"latest"` to upgrade, or pass a specific version to pin or roll back. Requires Agent SDK v0.3.235 or later.
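
The publish and list rules can be sketched as a single check. `artifactInputProblem` is a hypothetical helper that covers only `file_path`, the fields allowed with `"list"`, and the `limit` range on Agent SDK v0.3.292 or later.

```typescript theme={null}
const LIST_FIELDS = new Set(["action", "limit", "scope"]);

// Hypothetical helper: returns a description of the problem, or null.
function artifactInputProblem(input: {
  action?: "publish" | "list";
  file_path?: string;
  limit?: number;
  [key: string]: unknown;
}): string | null {
  if (input.action !== "list") {
    // An omitted action means publish.
    return input.file_path === undefined ? "file_path is required to publish" : null;
  }
  const extra = Object.keys(input).filter((key) => !LIST_FIELDS.has(key));
  if (extra.length > 0) return `not allowed with list: ${extra.join(", ")}`;
  const limit = input.limit ?? 25; // default listing size
  return limit >= 1 && limit <= 200 ? null : "limit must be from 1 to 200";
}
```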

The types are exported, but the tool is off by default in Agent SDK sessions. Publishing also requires every condition in the [artifacts availability table](/docs/en/artifacts#availability), which sessions authenticated with an API key don't meet.

### Projects

**Tool name:** `Projects`

```typescript theme={null}
type ProjectsInput = {
  method:
    | "project_info"
    | "project_read"
    | "project_search"
    | "project_write"
    | "project_delete";
  path?: string;
  content?: string;
  local_path?: string;
  present_to_user?: boolean;
  query?: string;
  n?: number;
};
```

Reads and writes the claude.ai Project attached to the session. Dispatches on `method`:

* `project_info`: returns project metadata and the doc list.
* `project_read`: reads one doc by `path`.
* `project_search`: queries the project's knowledge base with `query`. `n` caps the hits and defaults to `5`.
* `project_write`: creates or replaces a doc at `path` from exactly one of `content`, which carries inline text, or `local_path`, which names a file inside the working directory. `present_to_user: true` marks the written doc as the deliverable the user needs to see.
* `project_delete`: deletes a doc by `path`.
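
The "exactly one of" rule for `project_write` isn't expressed in the type. A short sketch of checking it, where the doc path, the content, and `isValidProjectWrite` are hypothetical:

```typescript theme={null}
// Fields that project_write uses, copied from ProjectsInput.
type ProjectWrite = {
  method: "project_write";
  path?: string;
  content?: string;
  local_path?: string;
  present_to_user?: boolean;
};

// Hypothetical check: a path plus exactly one source for the doc.
function isValidProjectWrite(input: ProjectWrite): boolean {
  const hasContent = input.content !== undefined;
  const hasLocalPath = input.local_path !== undefined;
  return input.path !== undefined && hasContent !== hasLocalPath;
}

// Illustrative call that writes inline text and marks it as the deliverable.
const notesWrite: ProjectWrite = {
  method: "project_write",
  path: "notes.md",
  content: "# Notes",
  present_to_user: true
};
```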

### ReadMcpResourceDir

**Tool name:** `ReadMcpResourceDirTool`

```typescript theme={null}
type ReadMcpResourceDirInput = {
  server: string;
  uri: string;
};
```

Lists the direct children of a directory resource on an MCP server; the listing isn't recursive. The tool works only against a server that has declared support for directory listing. Directory listing also isn't enabled in every session: when it's off, the call returns an empty `resources` list and the `error` field reports that directory listing isn't enabled.

### RefreshMcpTools

**Tool name:** `RefreshMcpTools`

```typescript theme={null}
type RefreshMcpToolsInput = {
  server?: string; // refresh only this server; omit to refresh all connected servers
};
```

Re-queries the tool list of connected MCP servers and applies any changes. The types are exported, but Claude Code registers the tool only when you set `CLAUDE_CODE_ENABLE_REFRESH_MCP_TOOLS=1` in the [`env` option](#options), and only in sessions with at least one MCP server. Requires Claude Code v2.1.211 or later.

### ShowOnboardingRolePicker

**Tool name:** `ShowOnboardingRolePicker`

```typescript theme={null}
type ShowOnboardingRolePickerInput = {};
```

Renders a clickable role-picker chip row during Cowork onboarding so the user can pick their role and get a matching plugin installed. Takes no arguments; the role list is defined by the client. The call blocks until the user responds.

### McpInput

**Tool name:** dynamic MCP tool names of the form `mcp__<server>__<tool>`

```typescript theme={null}
type McpInput = {
  [k: string]: unknown;
};
```

MCP tool arguments are an open object: each server defines its own parameters, so the type places no constraints on field names or values. Consult the server's own tool schema for the fields a specific tool accepts.
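
Since both the name and the arguments are dynamic, code that handles these calls usually splits the name and narrows each value before using it. This sketch assumes server names don't contain a double underscore; both helpers and the sample tool name are hypothetical.

```typescript theme={null}
// Hypothetical helper. Assumption: the server name contains no "__", so the
// first "__" after the prefix separates the server from the tool.
function parseMcpToolName(toolName: string): { server: string; tool: string } | null {
  const match = /^mcp__(.+?)__(.+)$/.exec(toolName);
  return match ? { server: match[1], tool: match[2] } : null;
}

// Hypothetical helper: values are unknown, so narrow them before use.
function stringArg(input: { [k: string]: unknown }, key: string): string | undefined {
  const value = input[key];
  return typeof value === "string" ? value : undefined;
}

const parsedName = parseMcpToolName("mcp__tickets__find_issue"); // made-up name
console.log(parsedName?.server, parsedName?.tool); // tickets find_issue
```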

## Tool Output Types

Documentation of output schemas for built-in Claude Code tools. These types are exported from `@anthropic-ai/claude-agent-sdk/sdk-tools` and represent the actual response data returned by each tool.

### `ToolOutputSchemas`

Union of tool output types exported from `@anthropic-ai/claude-agent-sdk/sdk-tools`; members include:

```typescript theme={null}
type ToolOutputSchemas =
  | AgentOutput
  | ArtifactOutput
  | AskUserQuestionOutput
  | BashOutput
  | CronCreateOutput
  | CronDeleteOutput
  | CronListOutput
  | EnterPlanModeOutput
  | EnterWorktreeOutput
  | ExitPlanModeOutput
  | ExitWorktreeOutput
  | FileEditOutput
  | FileReadOutput
  | FileWriteOutput
  | GlobOutput
  | GrepOutput
  | ListMcpResourcesOutput
  | McpOutput
  | MonitorOutput
  | NotebookEditOutput
  | ProjectsOutput
  | PushNotificationOutput
  | ReadMcpResourceDirOutput
  | ReadMcpResourceOutput
  | RefreshMcpToolsOutput
  | RemoteTriggerOutput
  | ReportFindingsOutput
  | ScheduleWakeupOutput
  | ShowOnboardingRolePickerOutput
  | TaskCreateOutput
  | TaskGetOutput
  | TaskListOutput
  | TaskStopOutput
  | TaskUpdateOutput
  | TodoWriteOutput
  | WebFetchOutput
  | WebSearchOutput
  | WorkflowOutput;
```

### Agent

**Tool name:** `Agent`. The previous name `Task` is still accepted as an alias when this tool is available to the session.

```typescript theme={null}
type AgentOutput =
  | {
      status: "completed";
      agentId: string;
      agentType?: string;
      content: Array<{ type: "text"; text: string; citations?: unknown[] | null }>;
      resolvedModel?: string;
      modelsUsed?: string[];
      totalToolUseCount: number;
      totalDurationMs: number;
      totalTokens: number;
      usage: {
        input_tokens: number;
        output_tokens: number;
        cache_creation_input_tokens: number | null;
        cache_read_input_tokens: number | null;
        server_tool_use: {
          web_search_requests: number;
          web_fetch_requests: number;
        } | null;
        service_tier: string | null;
        cache_creation: {
          ephemeral_1h_input_tokens: number;
          ephemeral_5m_input_tokens: number;
        } | null;
        inference_geo?: string | null;
        speed?: string | null;
        iterations?: unknown;
        output_tokens_details?: {
          thinking_tokens?: number | null;
        } | null;
        fallback_credit?: unknown;
      };
      toolsUsed?: string[];
      toolStats?: {
        readCount: number;
        searchCount: number;
        bashCount: number;
        editFileCount: number;
        linesAdded: number;
        linesRemoved: number;
        otherToolCount: number;
        frameCount?: number;
      };
      prompt: string;
      worktreePath?: string;
      worktreeBranch?: string;
    }
  | {
      status: "async_launched";
      isAsync?: true;
      agentId: string;
      description: string;
      resolvedModel?: string;
      modelsUsed?: string[];
      prompt: string;
      outputFile: string;
      canReadOutputFile?: boolean;
    }
  | {
      status: "remote_launched";
      taskId: string;
      sessionUrl: string;
      description: string;
      prompt: string;
      outputFile: string;
    };
```

Returns the result from the subagent. Discriminated on the `status` field: `"completed"` for finished tasks, `"async_launched"` for background tasks, and `"remote_launched"` for tasks Claude Code dispatched to a cloud session, where `sessionUrl` links to that session and `taskId` identifies it.

On the `completed` variant, `resolvedModel` names the model the subagent started on, which can differ from the requested `model` input when [`availableModels`](/docs/en/model-config#restrict-model-selection) or another override applies. This field requires Claude Code v2.1.174 or later. On `async_launched`, it names the model in use when the task moved to the background.

`modelsUsed` lists the models the subagent used, in order. The field is present only when a mid-run swap happened, and a model appears again when the run swapped back to it. On `async_launched`, the list covers the models used before backgrounding. Both `modelsUsed` and the backgrounding behavior of `resolvedModel` require Claude Code v2.1.212 or later.

If Claude Code [kept the subagent's isolated worktree](/docs/en/worktrees#isolate-subagents-with-worktrees), `worktreePath` on the `completed` result is where to find it. `worktreeBranch` is its branch, present when Claude Code created the worktree with git.

Claude Code fills `usage` and `totalTokens` from the subagent's final API request, not from the whole run, so `usage.service_tier` is the service tier string the API reported on that request. When present, `usage.output_tokens_details.thinking_tokens` is the number of that request's output tokens that were thinking tokens. The `output_tokens_details` field requires TypeScript SDK v0.3.228 or later, which bundles Claude Code v2.1.228. The `fallback_credit` field requires TypeScript SDK v0.3.285 or later, which bundles Claude Code v2.1.285.

`usage.output_tokens_details` matches [`Usage.output_tokens_details`](#usage) in meaning, scoped to that final request, but every level of it is optional here. Guard both the object and the field, for example `usage.output_tokens_details?.thinking_tokens ?? 0`, rather than reading it directly.
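
A minimal sketch of narrowing on `status` and guarding the optional usage fields. `AgentResult` keeps only the fields the example reads from `AgentOutput`, and `describeAgentResult` is a hypothetical name.

```typescript theme={null}
// Trimmed copy of AgentOutput with only the fields used below.
type AgentResult =
  | {
      status: "completed";
      usage: {
        output_tokens: number;
        output_tokens_details?: { thinking_tokens?: number | null } | null;
      };
    }
  | { status: "async_launched"; agentId: string; outputFile: string }
  | { status: "remote_launched"; taskId: string; sessionUrl: string };

// Hypothetical helper: builds a one-line description for each variant.
function describeAgentResult(result: AgentResult): string {
  switch (result.status) {
    case "completed": {
      // usage covers the final API request only, not the whole run.
      const thinking = result.usage.output_tokens_details?.thinking_tokens ?? 0;
      return `final request: ${result.usage.output_tokens} output, ${thinking} thinking`;
    }
    case "async_launched":
      return `background agent ${result.agentId}, output file ${result.outputFile}`;
    case "remote_launched":
      return `cloud task ${result.taskId} at ${result.sessionUrl}`;
  }
}
```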

Before v2.1.207, the published type was narrower. It omitted `worktreePath`, `worktreeBranch`, `citations`, `toolStats.frameCount`, and the `inference_geo`, `speed`, and `iterations` usage fields, and it typed `service_tier` as `"standard" | "priority" | "batch"`. Fields the type marks optional can be absent on results recorded by earlier versions.

### AskUserQuestion

**Tool name:** `AskUserQuestion`

```typescript theme={null}
type AskUserQuestionOutput = {
  questions: Array<{
    question: string;
    header: string;
    options: Array<{ label: string; description: string; preview?: string }>;
    multiSelect: boolean;
  }>;
  answers: Record<string, string>;
  response?: string;
  annotations?: Record<string, { preview?: string; notes?: string; unanswered?: "skipped" | "replied_in_chat" | "dismissed" }>;
  afkTimeoutMs?: number;
};
```

Returns the questions asked and the user's answers. `response` is set when the user typed a freeform reply instead of answering the structured questions; when present, Claude receives "The user responded: …" instead of the per-question answer list.

When your app sets `unanswered` in an `annotations` entry, use `"skipped"` if the user skipped the question, `"replied_in_chat"` if they sent a chat message instead, or `"dismissed"` if they closed the question.
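
One way to render this output is to check `response` first and then walk the questions. The sketch assumes `answers` and `annotations` are keyed by the question text, and `formatAnswers` is a hypothetical helper.

```typescript theme={null}
// Trimmed copy of AskUserQuestionOutput with only the fields used below.
type QuestionResult = {
  questions: Array<{ question: string }>;
  answers: Record<string, string>;
  response?: string;
  annotations?: Record<string, { unanswered?: "skipped" | "replied_in_chat" | "dismissed" }>;
};

// Hypothetical helper. Assumption: both records are keyed by question text.
function formatAnswers(output: QuestionResult): string[] {
  // A freeform reply takes the place of the per-question answers.
  if (output.response !== undefined) return [`Freeform reply: ${output.response}`];
  return output.questions.map(({ question }) => {
    const unanswered = output.annotations?.[question]?.unanswered;
    if (unanswered) return `${question} (${unanswered})`;
    return `${question} ${output.answers[question] ?? "(no answer)"}`;
  });
}
```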

### Bash

**Tool name:** `Bash`

```typescript theme={null}
type BashOutput = {
  stdout: string;
  stderr: string;
  rawOutputPath?: string;
  interrupted: boolean;
  isImage?: boolean;
  backgroundTaskId?: string;
  backgroundedByUser?: boolean;
  timedOutAfterMs?: number;
  backgroundCwdHint?: string;
  backgroundEndsWithFinalResponse?: true;
  dangerouslyDisableSandbox?: boolean;
  returnCodeInterpretation?: string;
  noOutputExpected?: boolean;
  structuredContent?: unknown[];
  persistedOutputPath?: string;
  persistedOutputSize?: number;
  staleReadFileStateHint?: string;
  ghRateLimitHint?: string;
  gitOperation?: {
    commit?: { sha: string; kind: "committed" | "amended" | "cherry-picked"; branch?: string };
    push?: { branch: string };
    branch?: { ref: string; action: "merged" | "rebased" };
    pr?: {
      number: number;
      url?: string;
      action: "created" | "edited" | "merged" | "commented" | "closed" | "reopened" | "ready" | "draft" | "auto-merge-enabled" | "auto-merge-disabled";
    };
  };
};
```

The `stdout`, `stderr`, and `backgroundTaskId` fields carry:

| Field | What it carries |
| - | - |
| `stdout` | The command's stdout and stderr, merged into one interleaved stream |
| `stderr` | Notices the tool itself adds, such as a shell working-directory reset, not the command's stderr |
| `backgroundTaskId` | The ID of the background task, present only for background commands |

`timedOutAfterMs` is the timeout in milliseconds, set when the command reached its timeout and moved to the background rather than starting there explicitly. `backgroundCwdHint` is set when the backgrounded command contained a directory-change builtin such as `cd`, `pushd`, `popd`, or `chdir`, and notes that the session working directory didn't change. Both fields require Claude Code v2.1.210 or later.

When a subagent running in the foreground owns a backgrounded command, the command [ends when that subagent's run ends](/docs/en/tools-reference#when-a-background-command-stops). Claude Code sets `backgroundEndsWithFinalResponse` to `true` on such commands, and omits the field when the command survives the turn, as commands started by the main conversation or by background subagents do. The field requires Claude Code v2.1.227 or later.
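
Taken together, these fields let an app tell how a command ran. A rough sketch, where `BashFields` copies a subset of `BashOutput` and `describeBashRun` and its labels are hypothetical:

```typescript theme={null}
// Subset of BashOutput, copied locally so the example stands alone.
type BashFields = {
  stdout: string;
  stderr: string;
  backgroundTaskId?: string;
  timedOutAfterMs?: number;
  backgroundEndsWithFinalResponse?: true;
};

// Hypothetical helper with made-up mode labels.
function describeBashRun(result: BashFields) {
  let mode: "foreground" | "background" | "timed-out";
  if (result.backgroundTaskId === undefined) mode = "foreground";
  else if (result.timedOutAfterMs !== undefined) mode = "timed-out"; // moved on timeout
  else mode = "background";
  return {
    mode,
    commandOutput: result.stdout, // the command's stdout and stderr, interleaved
    toolNotices: result.stderr, // notices from the tool, not the command's stderr
    survivesTurn: mode !== "foreground" && result.backgroundEndsWithFinalResponse !== true
  };
}
```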

Claude Code sets `gitOperation.commit.branch` to the branch named in git's commit summary line, and omits it for a commit made on a detached HEAD. The field requires Agent SDK v0.3.227 or later. Claude Code reports a `gh pr reopen` command as the `reopened` PR action, which requires Agent SDK v0.3.234 or later.

### Monitor

**Tool name:** `Monitor`

```typescript theme={null}
type MonitorOutput = {
  taskId: string;
  timeoutMs: number;
  persistent?: boolean;
  keptInSandboxByCheck?: boolean;
  /** True when the monitor stops at the calling subagent's final response. */
  endsWithFinalResponse?: true;
};
```

Returns the background task ID for the running monitor. Use this ID with `TaskStop` to cancel the watch early.

### Edit

**Tool name:** `Edit`

```typescript theme={null}
type FileEditOutput = {
  filePath: string;
  oldString: string;
  newString: string;
  originalFile: string | null;
  structuredPatch: Array<{
    oldStart: number;
    oldLines: number;
    newStart: number;
    newLines: number;
    lines: string[];
  }>;
  userModified: boolean;
  replaceAll: boolean;
  gitDiff?: {
    filename: string;
    status: "modified" | "added";
    additions: number;
    deletions: number;
    changes: number;
    patch: string;
    repository?: string | null;
  };
};
```

Returns the structured diff of the edit operation.
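
To summarize an edit, an app can count changed lines across the hunks. This sketch assumes each entry in `lines` carries a unified-diff prefix (`+`, `-`, or a space), which the type doesn't guarantee; `countPatchLines` is a hypothetical helper.

```typescript theme={null}
// Only the hunk field this example reads.
type PatchHunk = { lines: string[] };

// Hypothetical helper. Assumption: lines use unified-diff prefixes.
function countPatchLines(patch: PatchHunk[]): { added: number; removed: number } {
  let added = 0;
  let removed = 0;
  for (const hunk of patch) {
    for (const line of hunk.lines) {
      if (line.startsWith("+")) added++;
      else if (line.startsWith("-")) removed++;
    }
  }
  return { added, removed };
}
```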

### Read

**Tool name:** `Read`

```typescript theme={null}
type FileReadOutput =
  | {
      type: "text";
      file: {
        filePath: string;
        content: string;
        numLines: number;
        startLine: number;
        totalLines: number;
        /** True when a whole-file read was auto-paginated because it exceeded the token cap (the content is a partial first page). */
        truncatedByTokenCap?: boolean;
        /** Why the Edit tool would refuse the file. */
        notText?: "utf16be" | "utf32le" | "not_utf8" | "nul" | "utf16le_odd_length";
      };
    }
  | {
      type: "image";
      file: {
        base64: string;
        type: "image/jpeg" | "image/png" | "image/gif" | "image/webp";
        originalSize: number;
        dimensions?: {
          originalWidth?: number;
          originalHeight?: number;
          displayWidth?: number;
          displayHeight?: number;
        };
      };
    }
  | {
      type: "notebook";
      file: {
        filePath: string;
        cells: unknown[];
        /** Set when cells holds only some of a notebook too large to read whole. */
        part?: { firstCell: number; totalCells: number };
      };
    }
  | {
      type: "pdf";
      file: {
        filePath: string;
        base64: string;
        originalSize: number;
      };
    }
  | {
      type: "parts";
      file: {
        filePath: string;
        originalSize: number;
        count: number;
        outputDir: string;
      };
      /** Document page number of the first extracted page; labels the page images in the tool_result content. */
      firstPage?: number;
      /** In-process only: the page-image bytes are delivered as image blocks in the tool_result content and aren't retained on the emitted tool_use_result, so this key is absent there. */
      pages?: {
        base64: string;
        mediaType: "image/jpeg" | "image/png" | "image/gif" | "image/webp";
        error?: string;
      }[];
    };
```

Returns file contents in a format appropriate to the file type. Discriminated on the `type` field.
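
A `switch` on `type` narrows `file` to the matching shape. In this sketch, `ReadResult` keeps only the fields the example reads from `FileReadOutput`, and `describeRead` is a hypothetical name.

```typescript theme={null}
// Trimmed copy of FileReadOutput with only the fields used below.
type ReadResult =
  | { type: "text"; file: { numLines: number; totalLines: number } }
  | { type: "image"; file: { type: string } }
  | { type: "notebook"; file: { cells: unknown[]; part?: { totalCells: number } } }
  | { type: "pdf"; file: { originalSize: number } }
  | { type: "parts"; file: { count: number } };

// Hypothetical helper: builds a one-line description for each variant.
function describeRead(result: ReadResult): string {
  switch (result.type) {
    case "text":
      return `${result.file.numLines} of ${result.file.totalLines} lines`;
    case "image":
      return `image (${result.file.type})`;
    case "notebook": {
      // part is set only when cells holds some of a larger notebook.
      const total = result.file.part?.totalCells ?? result.file.cells.length;
      return `${result.file.cells.length} of ${total} cells`;
    }
    case "pdf":
      return `PDF, original size ${result.file.originalSize}`;
    case "parts":
      return `PDF parts: ${result.file.count}`;
  }
}
```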

Agent SDK v0.3.317 removes `"file_unchanged"` from `FileReadOutput`, so code that checks for it stops compiling. Match your fix to the [Claude Code version](#installation) that produced your Read results:

* **Only v2.1.317 or later**: delete the check.
* **An earlier version, saved results included**: declare the removed type and cast the Read call's [`tool_use_result`](#sdkusermessage).

For an earlier version, pass the user message that carries the Read result to this function, then check the `type` of the value it returns:

```typescript theme={null}
import type { SDKUserMessage } from "@anthropic-ai/claude-agent-sdk";
import type { FileReadOutput } from "@anthropic-ai/claude-agent-sdk/sdk-tools";

type FileUnchanged = {
  type: "file_unchanged";
  file: { filePath: string };
  source?: "seeded";
};

function readResult(message: SDKUserMessage) {
  return message.tool_use_result as FileReadOutput | FileUnchanged;
}
```
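
A `switch` on `type` narrows each branch to its own `file` shape. The following is a minimal sketch: `ReadResult` is a trimmed local copy of the types above, including the removed `file_unchanged` branch, and `describeRead` is a hypothetical helper, not an SDK export.

```typescript theme={null}
// Trimmed local copy of FileReadOutput | FileUnchanged; only the fields used here.
type ReadResult =
  | {
      type: "text";
      file: { filePath: string; numLines: number; totalLines: number; truncatedByTokenCap?: boolean };
    }
  | { type: "image"; file: { type: string } }
  | {
      type: "notebook";
      file: { filePath: string; cells: unknown[]; part?: { firstCell: number; totalCells: number } };
    }
  | { type: "pdf"; file: { filePath: string } }
  | { type: "parts"; file: { filePath: string; count: number; outputDir: string } }
  | { type: "file_unchanged"; file: { filePath: string } };

// Hypothetical helper: builds a one-line label for a Read result.
function describeRead(result: ReadResult): string {
  switch (result.type) {
    case "text": {
      const { filePath, numLines, totalLines, truncatedByTokenCap } = result.file;
      const note = truncatedByTokenCap ? " (first page only)" : "";
      return `${filePath}: ${numLines} of ${totalLines} lines${note}`;
    }
    case "image":
      return `image (${result.file.type})`;
    case "notebook": {
      const { filePath, cells, part } = result.file;
      // `part` is set only when `cells` holds some of the notebook.
      return `${filePath}: ${cells.length} of ${part?.totalCells ?? cells.length} cells`;
    }
    case "pdf":
      return `${result.file.filePath}: PDF`;
    case "parts":
      return `${result.file.filePath}: ${result.file.count} parts in ${result.file.outputDir}`;
    case "file_unchanged":
      return `${result.file.filePath}: unchanged`;
  }
}
```

The `switch` has no `default` branch and the function declares a `string` return type, so under `strict` a branch added to the union later surfaces as a compile error.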

### Write

**Tool name:** `Write`

```typescript theme={null}
type FileWriteOutput = {
  type: "create" | "update";
  filePath: string;
  content: string;
  structuredPatch: Array<{
    oldStart: number;
    oldLines: number;
    newStart: number;
    newLines: number;
    lines: string[];
  }>;
  originalFile: string | null;
  gitDiff?: {
    filename: string;
    status: "modified" | "added";
    additions: number;
    deletions: number;
    changes: number;
    patch: string;
    repository?: string | null;
  };
  userModified?: boolean;
};
```

Returns the write result with structured diff information. What `originalFile` and `structuredPatch` hold depends on the write:

* For a newly created file, `originalFile` is `null` and `structuredPatch` is empty
* On an overwrite, `originalFile` carries the previous content, except when that content is larger than about 10 MB: Claude Code then skips the diff, sets `originalFile` to `null`, and leaves `structuredPatch` empty
* `structuredPatch` is also empty when the write changed nothing or the diff timed out
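
An empty `structuredPatch` has several causes, so check `type` and `originalFile` before reporting "no changes". This sketch assumes `type` is `"create"` for a new file and `"update"` for an overwrite; `WriteResult`, `WriteKind`, and `classifyWrite` are hypothetical names.

```typescript theme={null}
// Trimmed local copy of FileWriteOutput.
type WriteResult = {
  type: "create" | "update";
  originalFile: string | null;
  structuredPatch: Array<{ lines: string[] }>;
};

// Hypothetical labels for the cases listed above.
type WriteKind = "created" | "too_large_to_diff" | "unchanged_or_timed_out" | "diffed";

function classifyWrite(result: WriteResult): WriteKind {
  // Assumption: "create" marks a new file, "update" marks an overwrite.
  if (result.type === "create") return "created";
  // An overwrite with no previous content means the diff was skipped for size.
  if (result.originalFile === null) return "too_large_to_diff";
  // These two fields can't separate a no-op write from a diff timeout.
  if (result.structuredPatch.length === 0) return "unchanged_or_timed_out";
  return "diffed";
}
```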

### Glob

**Tool name:** `Glob`

```typescript theme={null}
type GlobOutput = {
  durationMs: number;
  numFiles: number;
  filenames: string[];
  truncated: boolean;
  stoppedByMessage?: boolean; // true when a message sent to Claude stopped the search, so results may be incomplete; requires Claude Code v2.1.354 or later
  totalMatches?: number;
  countIsComplete?: boolean;
};
```

Returns file paths matching the glob pattern, sorted by modification time.

`totalMatches` and `countIsComplete` require Claude Code v2.1.191 or later. `totalMatches` reports the number of matching files before truncation. When `countIsComplete` is `false`, `totalMatches` is a lower bound because the underlying search truncated its own output.
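
One way to display the count without overstating it is sketched here. `formatMatchCount` is a hypothetical helper, and treating `stoppedByMessage` as another lower-bound signal is this example's own conservative choice.

```typescript theme={null}
// Trimmed local copy of GlobOutput.
type GlobResult = {
  filenames: string[];
  truncated: boolean;
  stoppedByMessage?: boolean;
  totalMatches?: number;
  countIsComplete?: boolean;
};

// Hypothetical helper: labels the count as exact or as a lower bound.
function formatMatchCount(out: GlobResult): string {
  // Versions without totalMatches only give the returned list to count.
  const count = out.totalMatches ?? out.filenames.length;
  const lowerBound =
    out.countIsComplete === false ||
    out.stoppedByMessage === true || // assumption: an interrupted search may undercount
    (out.totalMatches === undefined && out.truncated);
  return lowerBound ? `at least ${count} files` : `${count} files`;
}
```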

### Grep

**Tool name:** `Grep`

```typescript theme={null}
type GrepOutput = {
  mode?: "content" | "files_with_matches" | "count";
  numFiles: number;
  filenames: string[];
  content?: string;
  numLines?: number;
  numMatches?: number;
  totalFiles?: number;
  totalLines?: number;
  appliedLimit?: number;
  appliedOffset?: number;
  timedOut?: boolean;
  stoppedByMessage?: boolean;
};
```

Returns search results. The shape varies by `mode`: a file list, the matching content, or the number of matching lines per file. When the `multiline` input is `true` and the pattern can match a line break, `count` mode counts matches instead of lines. In `count` mode, `numFiles` and `numMatches` are totals over the full result set. Before Claude Code v2.1.208, a `head_limit` or `offset` that truncated the listed entries also truncated those totals.

The output can also include these fields:

* `totalFiles`: the total number of results before pagination, in `files_with_matches` mode. Requires Claude Code v2.1.208 or later.
* `totalLines`: the total number of lines before pagination, in `content` mode. Requires Claude Code v2.1.210 or later.
* `timedOut`: when `true`, the search stopped early, so results may be incomplete. Requires Claude Code v2.1.317 or later.
* `stoppedByMessage`: `true` when a message sent to Claude stopped the search. Requires Claude Code v2.1.354 or later.
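
The field that holds the full total depends on `mode`. A minimal sketch; `grepSummary` is a hypothetical helper.

```typescript theme={null}
// Trimmed local copy of GrepOutput.
type GrepResult = {
  mode?: "content" | "files_with_matches" | "count";
  numMatches?: number;
  totalFiles?: number;
  totalLines?: number;
  timedOut?: boolean;
  stoppedByMessage?: boolean;
};

// Hypothetical helper: picks the unpaginated total and flags interrupted searches.
function grepSummary(out: GrepResult): { total: number | undefined; partial: boolean } {
  const total =
    out.mode === "content"
      ? out.totalLines
      : out.mode === "count"
        ? out.numMatches
        : out.mode === "files_with_matches"
          ? out.totalFiles
          : undefined;
  const partial = out.timedOut === true || out.stoppedByMessage === true;
  return { total, partial };
}
```

`total` is `undefined` when the result has no `mode`, or when the Claude Code version that ran the search predates `totalFiles` (v2.1.208) or `totalLines` (v2.1.210) for that mode.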

### TaskStop

**Tool name:** `TaskStop`

```typescript theme={null}
type TaskStopOutput = {
  message: string;
  task_id: string;
  task_type: string;
  command?: string;
};
```

Returns confirmation after stopping the background task.

### NotebookEdit

**Tool name:** `NotebookEdit`

```typescript theme={null}
type NotebookEditOutput = {
  new_source: string;
  old_source?: string;
  old_cell_type?: "code" | "markdown" | "raw";
  cell_id?: string;
  cell_type: "code" | "markdown";
  language: string;
  edit_mode: string;
  error?: string;
  notebook_path: string;
  original_file: string;
  updated_file: string;
};
```

Returns the result of the notebook edit with original and updated file contents.

### WebFetch

**Tool name:** `WebFetch`

```typescript theme={null}
type WebFetchOutput = {
  bytes: number;
  code: number;
  codeText: string;
  result: string;
  durationMs: number;
  url: string;
  artifactRead?: {
    slug: string;
    ver?: string;
    seeded?: false;
  };
};
```

Returns the fetched content with HTTP status and metadata.

`artifactRead` is Claude Code's own record of an artifact read, present only when Claude fetched an artifact the session can publish to. Claude Code reads it back when a session resumes so that a later publish builds on the right version; your code doesn't need to act on it.

`slug` names the artifact. `ver` is the version the read recorded, and is absent when the read recorded none. `seeded: false` marks a read whose full source didn't reach Claude. The `seeded` field requires Agent SDK v0.3.239 or later.

### WebSearch

**Tool name:** `WebSearch`

```typescript theme={null}
type WebSearchOutput = {
  query: string;
  results: Array<
    | {
        tool_use_id: string;
        content: Array<{ title: string; url: string }>;
      }
    | string
  >;
  durationSeconds: number;
  searchCount?: number;
};
```

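Returns search results from the web. Each entry in `results` is either a plain string or an object whose `content` array lists result titles and URLs.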
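
Because `results` mixes strings and objects, check each entry's type before reading `content`. In this sketch, `collectLinks` is a hypothetical helper that ignores the string entries.

```typescript theme={null}
type SearchLink = { title: string; url: string };

// Trimmed local copy of WebSearchOutput.
type WebSearchResult = {
  results: Array<{ tool_use_id: string; content: SearchLink[] } | string>;
};

// Hypothetical helper: gathers every title and URL pair, skipping string entries.
function collectLinks(out: WebSearchResult): SearchLink[] {
  const links: SearchLink[] = [];
  for (const entry of out.results) {
    if (typeof entry !== "string") links.push(...entry.content);
  }
  return links;
}
```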

### Workflow

**Tool name:** `Workflow`

```typescript theme={null}
type WorkflowOutput = {
  status: "async_launched" | "remote_launched";
  taskId: string;
  taskType?: "local_workflow" | "remote_agent";
  workflowName?: string;
  runId?: string;
  summary?: string;
  transcriptDir?: string;
  scriptPath?: string;
  sessionUrl?: string; // set when the workflow launched as a cloud session
  warning?: string;
  error?: string;
};
```

Returns immediately after the tool accepts the invocation. The final result arrives later as a task completion. Check `error` before treating the run as started: a script that fails its syntax check returns `status: "async_launched"` with `error` set, and never runs.

| Field | Type | Description |
| - | - | - |
| `status` | `"async_launched" \| "remote_launched"` | The tool accepted the invocation. `"async_launched"` for in-process runs, `"remote_launched"` for runs dispatched to a cloud session |
| `taskId` | `string` | Background task identifier for the run |
| `taskType` | `"local_workflow" \| "remote_agent"` | Task type of the registered background task, matching the `status` arm |
| `workflowName` | `string` | The `meta.name` from the workflow script |
| `runId` | `string` | Workflow run identifier to pass as `resumeFromRunId` on a later invocation. Absent for `remote_launched` runs, where the cloud session URL is the resume handle |
| `summary` | `string` | One-line description of what the workflow does |
| `transcriptDir` | `string` | Directory where subagent transcripts are written during execution |
| `scriptPath` | `string` | Path to the persisted workflow script for this run. Edit the file and pass the path back as `scriptPath` to rerun without resending the script |
| `sessionUrl` | `string` | Cloud session URL, set when `status` is `"remote_launched"` |
| `warning` | `string` | Non-blocking heads-up, such as local git state diverging from the pushed branch a cloud session will clone |
| `error` | `string` | Set when the script fails its syntax check. When present, the run did not start despite the launched status |
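
Checking `error` first and then choosing the resume handle by `status` might look like the following sketch. `resumeHandle` is a hypothetical helper, and throwing on `error` is this example's choice.

```typescript theme={null}
// Trimmed local copy of WorkflowOutput.
type WorkflowResult = {
  status: "async_launched" | "remote_launched";
  taskId: string;
  runId?: string;
  sessionUrl?: string;
  error?: string;
};

// Hypothetical helper: returns the value to keep for resuming the run.
function resumeHandle(out: WorkflowResult): string | undefined {
  // A launched status doesn't mean the run started.
  if (out.error !== undefined) {
    throw new Error(`Workflow task ${out.taskId} did not start: ${out.error}`);
  }
  // Remote runs have no runId; the cloud session URL takes its place.
  return out.status === "remote_launched" ? out.sessionUrl : out.runId;
}
```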

### TodoWrite

**Tool name:** `TodoWrite`

```typescript theme={null}
type TodoWriteOutput = {
  oldTodos: Array<{
    content: string;
    status: "pending" | "in_progress" | "completed";
    activeForm: string;
  }>;
  newTodos: Array<{
    content: string;
    status: "pending" | "in_progress" | "completed";
    activeForm: string;
  }>;
};
```

Returns the previous and updated task lists.

> [!NOTE]
>
> The following tools are available by default only on Claude Opus 4.7, Claude Sonnet 4.6, Claude Haiku 4.5, and earlier models. On every other model, including model IDs Claude Code doesn't recognize, they aren't available unless you opt in:
>
> * `TodoWrite`
> * `TaskCreate`
> * `TaskGet`
> * `TaskUpdate`
> * `TaskList`
>
> Wherever the tools are available, Claude Code provides the four Task tools, or `TodoWrite` instead when you set `CLAUDE_CODE_ENABLE_TASKS=0`.
>
> This default set applies in Claude Code v2.1.268 and later, which the TypeScript Agent SDK bundles from v0.3.268.
>
> See [Model availability](/docs/en/agent-sdk/todo-tracking#model-availability) to opt in.

### TaskCreate

**Tool name:** `TaskCreate`

```typescript theme={null}
type TaskCreateOutput = {
  task: {
    id: string;
    subject: string;
    description?: string;
  };
};
```

Returns the created task with its assigned ID and, on Claude Code v2.1.317 or later, the description Claude Code saved. To display a new task's description, read the `task.description` field, and fall back to the streamed [`tool_use` input](/docs/en/agent-sdk/todo-tracking#monitor-todo-changes) when the field is absent.
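
The fallback can be a single `??` expression. This sketch assumes you kept the `tool_use` input for the same call and that it has a `description` field; `taskDescription` is a hypothetical helper.

```typescript theme={null}
// Local copy of TaskCreateOutput.
type TaskCreateResult = {
  task: { id: string; subject: string; description?: string };
};

// Hypothetical helper. Assumption: toolInput is the streamed tool_use input
// for the same TaskCreate call and carries a `description` string.
function taskDescription(
  out: TaskCreateResult,
  toolInput?: { description?: string }
): string | undefined {
  // Prefer what Claude Code saved; fall back to what Claude sent.
  return out.task.description ?? toolInput?.description;
}
```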

### TaskUpdate

**Tool name:** `TaskUpdate`

```typescript theme={null}
type TaskUpdateOutput = {
  success: boolean;
  taskId: string;
  updatedFields: string[];
  error?: string;
  statusChange?: {
    from: string;
    to: string;
  };
};
```

Returns the update result, including which fields changed.

### TaskGet

**Tool name:** `TaskGet`

```typescript theme={null}
type TaskGetOutput = {
  task: {
    id: string;
    subject: string;
    description: string;
    status: "pending" | "in_progress" | "completed";
    blocks: string[];
    blockedBy: string[];
  } | null;
};
```

Returns the full task record in `task`, which is `null` when no task has the requested ID.

### TaskList

**Tool name:** `TaskList`

```typescript theme={null}
type TaskListOutput = {
  tasks: Array<{
    id: string;
    subject: string;
    status: "pending" | "in_progress" | "completed";
    owner?: string;
    blockedBy: string[];
  }>;
};
```

Returns a snapshot of all tasks in the current list.

### ExitPlanMode

**Tool name:** `ExitPlanMode`

```typescript theme={null}
type ExitPlanModeOutput = {
  plan: string | null;
  isAgent: boolean;
  filePath?: string;
  hasTaskTool?: boolean;
  planWasEdited?: boolean;
  awaitingLeaderApproval?: boolean;
  requestId?: string;
};
```

Returns the plan state after exiting plan mode.

### ListMcpResources

**Tool name:** `ListMcpResourcesTool`

```typescript theme={null}
type ListMcpResourcesOutput = Array<{
  uri: string;
  name: string;
  mimeType?: string;
  description?: string;
  server: string;
}>;
```

Returns an array of available MCP resources.

### ReadMcpResource

**Tool name:** `ReadMcpResourceTool`

```typescript theme={null}
type ReadMcpResourceOutput = {
  contents: Array<{
    uri: string;
    mimeType?: string;
    text?: string;
    blobSavedTo?: string;
  }>;
  error?: string;
};
```

Returns the contents of the requested MCP resource.

### EnterWorktree

**Tool name:** `EnterWorktree`

```typescript theme={null}
type EnterWorktreeOutput = {
  worktreePath: string;
  worktreeBranch?: string;
  message: string;
};
```

Returns information about the git worktree.

### ExitWorktree

**Tool name:** `ExitWorktree`

```typescript theme={null}
type ExitWorktreeOutput = {
  action: "keep" | "remove";
  originalCwd: string;
  worktreePath: string;
  worktreeBranch?: string;
  tmuxSessionName?: string;
  discardedFiles?: number;
  discardedCommits?: number;
  message: string;
};
```

Returns the action taken and details about the worktree that was exited.

### EnterPlanMode

**Tool name:** `EnterPlanMode`

```typescript theme={null}
type EnterPlanModeOutput = {
  message: string;
};
```

Returns a confirmation that plan mode was entered.

### CronCreate

**Tool name:** `CronCreate`

```typescript theme={null}
type CronCreateOutput = {
  id: string;
  humanSchedule: string;
  recurring: boolean;
  durable?: boolean; // true when persisted to .claude/scheduled_tasks.json; false when session-only
  nextFireAt?: number;
  maxAgeMs?: number; // age at which a recurring job ends; requires Claude Code v2.1.330 or later
  otherOneShots?: Array<{ id: string; humanSchedule: string; prompt: string }>; // when the new job is one-shot: up to 10 other session-only one-shot jobs that haven't fired
};
```

Returns the job ID, a human-readable schedule, and the next run time. `nextFireAt` is that run time in epoch milliseconds with [jitter](/docs/en/scheduled-tasks#jitter) already applied, so it's the time the job is actually set to run. `nextFireAt` requires TypeScript Agent SDK v0.3.299 or later and Claude Code v2.1.299 or later.

### CronDelete

**Tool name:** `CronDelete`

```typescript theme={null}
type CronDeleteOutput = {
  id: string;
  endedLoopWakeup?: true; // present when the deleted job was a wakeup, such as one that ScheduleWakeup set; requires Claude Code v2.1.321 or later
};
```

Returns the ID of the deleted job.

### CronList

**Tool name:** `CronList`

```typescript theme={null}
type CronListOutput = {
  jobs: {
    id: string;
    cron: string;
    humanSchedule: string;
    prompt: string;
    recurring?: boolean;
    durable?: boolean;
    nextFireAt?: number;
  }[];
};
```

Returns the scheduled cron jobs: durable jobs from `.claude/scheduled_tasks.json` and session-only jobs from the current session. A session-only job carries `durable: false`; jobs read from disk omit the field.

`nextFireAt` is the job's next run time in epoch milliseconds, [jitter](/docs/en/scheduled-tasks#jitter) included. No value is earlier than the `CronList` call: a job whose time [passed without a run](/docs/en/scheduled-tasks#how-scheduled-tasks-run) carries the call's time. The field requires TypeScript Agent SDK v0.3.299 or later and Claude Code v2.1.299 or later.
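
Because jobs read from disk omit `durable`, a truthiness check such as `if (job.durable)` misses them; compare against `false` instead. `isDurable` and `nextJob` in this sketch are hypothetical helpers.

```typescript theme={null}
// Trimmed local copy of one CronListOutput job.
type CronJob = { id: string; durable?: boolean; nextFireAt?: number };

// Hypothetical helper: only an explicit `false` marks a session-only job.
function isDurable(job: CronJob): boolean {
  return job.durable !== false;
}

// Hypothetical helper: finds the job with the earliest nextFireAt,
// skipping jobs that lack the field.
function nextJob(jobs: CronJob[]): CronJob | undefined {
  let next: CronJob | undefined;
  let earliest = Infinity;
  for (const job of jobs) {
    if (job.nextFireAt !== undefined && job.nextFireAt < earliest) {
      earliest = job.nextFireAt;
      next = job;
    }
  }
  return next;
}
```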

### ScheduleWakeup

**Tool name:** `ScheduleWakeup`

```typescript theme={null}
type ScheduleWakeupOutput = {
  scheduledFor: number;
  clampedDelaySeconds: number;
  wasClamped: boolean;
  stopped?: boolean;
  outsideLoop?: boolean;
  cancelledWakeups?: number;
};
```

Returns the wakeup's scheduled time as an epoch millisecond timestamp, the delay used, and whether the requested delay was clamped.

The output can also include these fields:

* `stopped`: `true` when the call used `stop: true` to cancel pending wakeups instead of scheduling one. Requires Claude Code v2.1.202 or later.
* `outsideLoop`: `true` when the call set or cancelled a wakeup that isn't part of a [`/loop`](/docs/en/scheduled-tasks#let-claude-choose-the-interval). Requires Claude Code v2.1.354 or later.
* `cancelledWakeups`: how many pending wakeups a `stop: true` call cancelled. A value of 0 means nothing was pending. `stop: true` doesn't cancel a recurring `/loop` cron. Requires Claude Code v2.1.206 or later.
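
A call that stops wakeups doesn't schedule one, so check `stopped` before reading `scheduledFor`. A minimal sketch, with `describeWakeup` as a hypothetical helper:

```typescript theme={null}
// Trimmed local copy of ScheduleWakeupOutput.
type WakeupResult = {
  scheduledFor: number;
  clampedDelaySeconds: number;
  wasClamped: boolean;
  stopped?: boolean;
  cancelledWakeups?: number;
};

// Hypothetical helper: builds a status line for either kind of call.
function describeWakeup(out: WakeupResult): string {
  if (out.stopped) {
    // cancelledWakeups is absent on versions that predate the field.
    return out.cancelledWakeups === undefined
      ? "wakeups stopped"
      : `cancelled ${out.cancelledWakeups} pending wakeups`;
  }
  const when = new Date(out.scheduledFor).toISOString(); // epoch milliseconds
  const note = out.wasClamped ? ` (delay clamped to ${out.clampedDelaySeconds}s)` : "";
  return `wakeup at ${when}${note}`;
}
```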

### RemoteTrigger

**Tool name:** `RemoteTrigger`

```typescript theme={null}
type RemoteTriggerOutput = {
  status: number;
  json: string;
  summary?: string;
};
```

Returns the API response status and body for the trigger operation.

### PushNotification

**Tool name:** `PushNotification`

```typescript theme={null}
type PushNotificationOutput = {
  message: string;
  pushSent?: boolean;
  localSent?: boolean;
  disabledReason?: "config_off" | "user_present" | "no_transport";
  sentAt?: string;
};
```

Returns delivery details: whether a push or local notification was sent and, when delivery was skipped, the reason in `disabledReason`.

### ReportFindings

**Tool name:** `ReportFindings`

```typescript theme={null}
type ReportFindingsOutput = {
  count: number;
  level?: "low" | "medium" | "high" | "xhigh" | "max";
  findings: Array<{
    file: string;
    line?: number;
    summary: string;
    failure_scenario: string;
    short_summary?: string;
    category?: string;
    severity?: "important" | "pre_existing" | "nit";
    verdict?: "CONFIRMED" | "PLAUSIBLE";
    outcome?: "fixed" | "skipped" | "no_change_needed";
  }>;
};
```

Returns the number of findings reported, the `level` value Claude passed, and the findings echoed back for the result body. Requires Claude Code v2.1.196 or later.

### Artifact

**Tool name:** `Artifact`

```typescript theme={null}
type ArtifactOutput =
  | {
      url: string;
      path: string;
      title?: string;
      version?: string;
      capabilities?: unknown;
      stored?: {
        contract: string;
        capabilities?: Record<string, unknown>;
      };
      warnings?: string[];
      contract?: string;
      updated?: boolean;
      liveSubscription?: string;
    }
  | {
      artifacts: Array<{
        title: string;
        url: string;
        updatedAt?: string;
        lastViewedAt?: string;
        rel?: "mine" | "shared";
      }>;
      truncated?: boolean;
      total?: number;
      total_at_least?: true;
      scope?: "shared" | "all";
    };
```

The publish action returns the published page's `url` and the local `path` that was published. `updated` is `true` when the publish redeployed an existing artifact, and `warnings` carries any publish-time advisories.

The list action returns the `artifacts` rows instead, with `truncated` set when more artifacts exist than the requested limit. On listings whose scope isn't `"mine"`, each row's `rel` marks whether the user owns the artifact or it was shared with them, and the output's `scope` records which non-default scope produced the listing. Both fields are absent on default listings.

A list result also reports `total`, the number of artifacts that match the listed scope, including ones beyond `limit`. When `total_at_least` is set, that number is a lower bound and more artifacts may exist. Both fields require Agent SDK v0.3.292 or later.
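
The union has no shared discriminant field, so an `in` check on `artifacts` is one way to tell the two branches apart. `describeArtifact` in this sketch is a hypothetical helper.

```typescript theme={null}
// Trimmed local copy of ArtifactOutput.
type ArtifactResult =
  | { url: string; path: string; updated?: boolean }
  | {
      artifacts: Array<{ title: string; url: string }>;
      total?: number;
      total_at_least?: true;
    };

// Hypothetical helper: summarizes a publish result or a list result.
function describeArtifact(out: ArtifactResult): string {
  if ("artifacts" in out) {
    const shown = out.artifacts.length;
    // Older SDK versions don't report a total.
    if (out.total === undefined) return `${shown} artifacts`;
    const bound = out.total_at_least ? "at least " : "";
    return `${shown} of ${bound}${out.total} artifacts`;
  }
  return `${out.updated ? "updated" : "published"} ${out.url}`;
}
```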

### Projects

**Tool name:** `Projects`

```typescript theme={null}
type ProjectsOutput =
  | {
      method: "project_info";
      notice?: string;
      name: string;
      description: string;
      instructions: string;
      docs: Array<{ path: string; created_at: string | null }>;
      files?: Array<{
        path: string;
        file_kind: string;
        created_at: string | null;
      }>;
      sync_sources?: Array<{
        type: string | null;
        config: Record<string, unknown>;
      }>;
      knowledge: {
        knowledge_size: number;
        max_knowledge_size: number;
      };
    }
  | {
      method: "project_read";
      notice?: string;
      path: string;
      file_kind?: string;
      content?: string;
      local_file?: string;
      created_at: string | null;
    }
  | {
      method: "project_search";
      notice?: string;
      rag: boolean;
      hits?: Array<{ name?: string; doc_uuid?: string; text?: string }>;
      docs?: string[];
    }
  | {
      method: "project_write";
      notice?: string;
      path: string;
      doc_uuid: string;
      replaced: boolean;
      present_to_user?: boolean;
      local_path?: string;
    }
  | {
      method: "project_delete";
      notice?: string;
      path: string;
      deleted: boolean;
    };
```

The union is discriminated on the `method` field, mirroring the input. `project_read` returns small text docs inline in `content` and writes larger docs to a `local_file` path instead. `project_search` returns retrieval-augmented generation (RAG) `hits` with `rag: true` when the project's index is available, and otherwise falls back to a list of paths in `docs`.
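
A `project_read` consumer has to handle both the inline and the on-disk case. This sketch takes a caller-supplied `readLocal` function, for example a wrapper around your file system API; `readLocal` and `projectDocText` are hypothetical names.

```typescript theme={null}
// Trimmed local copy of the project_read branch of ProjectsOutput.
type ProjectReadResult = {
  method: "project_read";
  path: string;
  content?: string;
  local_file?: string;
};

// Hypothetical helper: returns the doc text wherever it was delivered.
function projectDocText(
  out: ProjectReadResult,
  readLocal: (path: string) => string // hypothetical file reader
): string | undefined {
  // Compare with undefined so an empty inline doc still counts as content.
  if (out.content !== undefined) return out.content;
  if (out.local_file !== undefined) return readLocal(out.local_file);
  return undefined;
}
```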

### ReadMcpResourceDir

**Tool name:** `ReadMcpResourceDirTool`

```typescript theme={null}
type ReadMcpResourceDirOutput = {
  resources: Array<{
    uri: string;
    name: string;
    mimeType?: string;
  }>;
  leftOut?: number; // how many children a large listing omits; requires Claude Code v2.1.339 or later
  error?: string;
};
```

Returns the direct children of the directory resource. Subdirectories appear with `mimeType` set to `"inode/directory"`. `error` carries a human-readable message when the server couldn't list the directory.
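
To render a tree, split the children on that MIME type and carry `leftOut` through so a partial listing is visible. `splitListing` in this sketch is a hypothetical helper, and throwing on `error` is this example's choice.

```typescript theme={null}
type DirChild = { uri: string; name: string; mimeType?: string };

// Local copy of ReadMcpResourceDirOutput.
type DirResult = { resources: DirChild[]; leftOut?: number; error?: string };

// Hypothetical helper: separates subdirectories from other resources.
function splitListing(out: DirResult) {
  if (out.error !== undefined) throw new Error(out.error);
  const isDir = (child: DirChild) => child.mimeType === "inode/directory";
  return {
    directories: out.resources.filter(isDir),
    files: out.resources.filter((child) => !isDir(child)),
    omitted: out.leftOut ?? 0,
  };
}
```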

### RefreshMcpTools

**Tool name:** `RefreshMcpTools`

```typescript theme={null}
type RefreshMcpToolsOutput = Array<{
  server: string;
  status: "refreshed" | "error" | "not_connected";
  toolCount?: number; // tools now available from this server
  added?: string[]; // tool names this refresh added
  removed?: string[]; // tool names this refresh removed
  error?: string; // why the refresh failed or the server was unavailable
}>;
```

Returns one entry per server: `refreshed` means the re-queried tool list was applied, `error` means the re-query failed and the previous tool set was kept, and `not_connected` means the server has no live connection to query.
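
If your application caches tool names per server, only a `refreshed` entry should change the cache. A minimal sketch, assuming you keep such a cache yourself; `applyRefresh` is a hypothetical helper.

```typescript theme={null}
// Trimmed local copy of one RefreshMcpToolsOutput entry.
type RefreshEntry = {
  server: string;
  status: "refreshed" | "error" | "not_connected";
  added?: string[];
  removed?: string[];
};

// Hypothetical helper: returns the server's tool names after the refresh.
function applyRefresh(cached: string[], entry: RefreshEntry): string[] {
  // No new tool list was applied, so the cached names stay as they are.
  if (entry.status !== "refreshed") return cached;
  const removed = new Set(entry.removed ?? []);
  return cached.filter((tool) => !removed.has(tool)).concat(entry.added ?? []);
}
```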

### ShowOnboardingRolePicker

**Tool name:** `ShowOnboardingRolePicker`

```typescript theme={null}
type ShowOnboardingRolePickerOutput = {
  role?: string;
  dismissed?: boolean;
};
```

Returns the user's selection: `role` when they picked a role chip or typed one, and `dismissed: true` when they closed the picker. An empty object means the user approved the call without picking a role.
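
The three outcomes map onto a small discriminated union. In this sketch, `PickerOutcome` and `pickerOutcome` are hypothetical names.

```typescript theme={null}
// Local copy of ShowOnboardingRolePickerOutput.
type RolePickerResult = { role?: string; dismissed?: boolean };

// Hypothetical union covering the three outcomes.
type PickerOutcome =
  | { kind: "picked"; role: string }
  | { kind: "dismissed" }
  | { kind: "approved_without_role" };

function pickerOutcome(out: RolePickerResult): PickerOutcome {
  if (out.role !== undefined) return { kind: "picked", role: out.role };
  if (out.dismissed) return { kind: "dismissed" };
  // An empty object: the call was approved with no role chosen.
  return { kind: "approved_without_role" };
}
```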

### McpOutput

**Tool name:** dynamic MCP tool names of the form `mcp__<server>__<tool>`

```typescript theme={null}
type McpOutput =
  | string
  | {
      type: string;
      [k: string]: unknown;
    }[]
  | {
      [k: string]: unknown;
    };
```

An MCP tool result is a string or an array of content blocks, depending on the server. The trailing plain-object branch in the exported type is a schema-generation artifact. At runtime the value may also be `undefined`, although the exported type doesn't model this. For a result that also carries `structuredContent` or resource links, see [`tool_use_result`](#sdkusermessage), which holds this value in its `content` member.
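
Widening the parameter to include `undefined` makes the compiler enforce that runtime case. This sketch assumes text blocks use the MCP shape `{ type: "text", text: string }`; `mcpText` is a hypothetical helper that ignores other block types.

```typescript theme={null}
// Local copy of McpOutput.
type McpResult =
  | string
  | { type: string; [k: string]: unknown }[]
  | { [k: string]: unknown };

// Hypothetical helper: joins the text in an MCP tool result.
function mcpText(output: McpResult | undefined): string {
  if (typeof output === "string") return output;
  // Covers undefined and the plain-object branch.
  if (!Array.isArray(output)) return "";
  const parts: string[] = [];
  for (const block of output) {
    // Assumption: text blocks carry their text in a `text` string.
    if (block.type === "text" && typeof block.text === "string") {
      parts.push(block.text);
    }
  }
  return parts.join("\n");
}
```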

## Permission Types

### `PermissionUpdate`

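An operation that updates permission rules, the permission mode, or the set of directories. The union is discriminated on the `type` field, and `destination` says where the change applies.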

```typescript theme={null}
type PermissionUpdate =
  | {
      type: "addRules";
      rules: PermissionRuleValue[];
      behavior: PermissionBehavior;
      destination: PermissionUpdateDestination;
    }
  | {
      type: "replaceRules";
      rules: PermissionRuleValue[];
      behavior: PermissionBehavior;
      destination: PermissionUpdateDestination;
    }
  | {
      type: "removeRules";
      rules: PermissionRuleValue[];
      behavior: PermissionBehavior;
      destination: PermissionUpdateDestination;
    }
  | {
      type: "setMode";
      mode: PermissionMode;
      destination: PermissionUpdateDestination;
    }
  | {
      type: "addDirectories";
      directories: string[];
      destination: PermissionUpdateDestination;
    }
  | {
      type: "removeDirectories";
      directories: string[];
      destination: PermissionUpdateDestination;
    };
```

### `PermissionBehavior`

```typescript theme={null}
type PermissionBehavior = "allow" | "deny" | "ask";
```

### `PermissionUpdateDestination`

```typescript theme={null}
type PermissionUpdateDestination =
  | "userSettings" // Global user settings
  | "projectSettings" // Per-directory project settings
  | "localSettings" // Local project settings
  | "session" // Current session only
  | "cliArg"; // CLI argument
```

### `PermissionRuleValue`

```typescript theme={null}
type PermissionRuleValue = {
  toolName: string;
  ruleContent?: string;
};
```
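
These four types combine into a single update object. The following sketch builds an `addRules` update scoped to the current session. `allowForSession` is a hypothetical helper, and the `ruleContent` value `"npm test"` is an illustrative assumption about what a `Bash` rule matches.

```typescript theme={null}
// Local copy of the addRules branch of PermissionUpdate.
type AddRulesUpdate = {
  type: "addRules";
  rules: Array<{ toolName: string; ruleContent?: string }>;
  behavior: "allow" | "deny" | "ask";
  destination: "userSettings" | "projectSettings" | "localSettings" | "session" | "cliArg";
};

// Hypothetical helper: builds an allow rule for the current session only.
function allowForSession(toolName: string, ruleContent?: string): AddRulesUpdate {
  return {
    type: "addRules",
    // Leave ruleContent off entirely when the caller doesn't pass one.
    rules: [ruleContent === undefined ? { toolName } : { toolName, ruleContent }],
    behavior: "allow",
    destination: "session",
  };
}

// Assumption: "npm test" is an illustrative rule value.
const allowTests = allowForSession("Bash", "npm test");
```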

## Other Types

### `ApiKeySource`

Where the API key for the session's requests came from, reported as `apiKeySource` on the [`SDKSystemMessage`](#sdksystemmessage) init message.

```typescript theme={null}
type ApiKeySource =
  | "ANTHROPIC_API_KEY"
  | "apiKeyHelper"
  | "/login managed key"
  | "none"
  | "user"
  | "project"
  | "org"
  | "temporary"
  | "oauth";
```

Claude Code reports one of four values:

| Value | Key in use |
| - | - |
| `ANTHROPIC_API_KEY` | The key in the `ANTHROPIC_API_KEY` environment variable |
| `apiKeyHelper` | The key returned by your [`apiKeyHelper`](/docs/en/settings-reference#apikeyhelper) command |
| `/login managed key` | The key Claude Code stored when you logged in with a [Claude Console account](/docs/en/authentication#claude-console-authentication) |
| `none` | No API key. The session authenticates another way, such as a claude.ai login, a bearer token, or a cloud provider |

Agent SDK v0.3.234 and later list these four values in the type. The type also keeps `user`, `project`, `org`, `temporary`, and `oauth` so older code still compiles, but Claude Code doesn't report them.

### `SdkBeta`

Beta features you can enable with the `betas` option. See [Beta headers](https://platform.claude.com/docs/en/api/beta-headers) for more information.

```typescript theme={null}
type SdkBeta = "context-1m-2025-08-07";
```

To run a session with a [1M-token context window](/docs/en/model-config#extended-context), set the `model` option to one of the following:

* A model that has that window by default, such as `claude-opus-5-5`. Its sessions [compact near 400K tokens](/docs/en/model-config#compaction-near-400k-on-a-1m-model) by default
* The `[1m]` variant of a model that has one, such as `claude-opus-4-6[1m]`

### `SlashCommand`

Information about an available command.

```typescript theme={null}
type SlashCommand = {
  name: string;
  description: string;
  argumentHint: string;
  aliases?: string[];
  builtin?: boolean;
};
```

`builtin` is `true` on a row when the command is Claude Code's own and typing `/name` runs it. It's absent for a command defined by a user, project, plugin, or MCP server, and for a bundled command that one of those [replaces by name](/docs/en/skills#resolve-skills-that-share-a-name). Requires Agent SDK v0.3.277 or later.

### `ModelInfo`

Information about an available model.

```typescript theme={null}
type ModelInfo = {
  value: string;
  resolvedModel?: string;
  displayName: string;
  description: string;
  supportsEffort?: boolean;
  supportedEffortLevels?: ("low" | "medium" | "high" | "xhigh" | "max")[];
  supportsAdaptiveThinking?: boolean;
  supportsFastMode?: boolean;
  supportsAutoMode?: boolean;
};
```

| Field | Type | Description |
| :- | :- | :- |
| `value` | `string` | Model identifier to pass in API calls |
| `resolvedModel` | `string \| undefined` | The model ID that this entry's `value` resolves to, such as `claude-haiku-5-5` for the `haiku` alias entry. Requires Claude Code v2.1.197 or later |
| `displayName` | `string` | Human-readable display name |
| `description` | `string` | Description of the model's capabilities |
| `supportsEffort` | `boolean \| undefined` | Whether this model supports effort levels |
| `supportedEffortLevels` | `("low" \| "medium" \| "high" \| "xhigh" \| "max")[] \| undefined` | Effort levels this model accepts |
| `supportsAdaptiveThinking` | `boolean \| undefined` | Whether this model supports adaptive thinking, where Claude decides when and how much to think |
| `supportsFastMode` | `boolean \| undefined` | Whether this model supports fast mode |
| `supportsAutoMode` | `boolean \| undefined` | Whether this model supports auto mode |
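
The capability fields are optional, so check them before offering a setting. This sketch picks the highest supported effort level that doesn't exceed a preferred one. It assumes the levels rank in the order the type lists them; `pickEffort` is a hypothetical helper.

```typescript theme={null}
type Effort = "low" | "medium" | "high" | "xhigh" | "max";

// Trimmed local copy of ModelInfo.
type ModelEffortInfo = { supportsEffort?: boolean; supportedEffortLevels?: Effort[] };

// Assumption: levels rank from lowest to highest in this order.
const EFFORT_ORDER: Effort[] = ["low", "medium", "high", "xhigh", "max"];

// Hypothetical helper: steps down from `preferred` to a level the model accepts.
function pickEffort(model: ModelEffortInfo, preferred: Effort): Effort | undefined {
  if (!model.supportsEffort) return undefined;
  const supported = new Set(model.supportedEffortLevels ?? []);
  for (let i = EFFORT_ORDER.indexOf(preferred); i >= 0; i--) {
    if (supported.has(EFFORT_ORDER[i])) return EFFORT_ORDER[i];
  }
  return undefined;
}
```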

### `AgentInfo`

Information about an available subagent that can be invoked via the Agent tool.

```typescript theme={null}
type AgentInfo = {
  name: string;
  description: string;
  model?: string;
};
```

| Field | Type | Description |
| :- | :- | :- |
| `name` | `string` | Agent type identifier (for example, `"Explore"`, `"general-purpose"`) |
| `description` | `string` | Description of when to use this agent |
| `model` | `string \| undefined` | Model this agent uses: an alias or model ID, or `'inherit'` for the parent's model. When it's `undefined`, Claude Code picks the model in the [subagent model order](/docs/en/sub-agents#choose-a-model) |

### `McpServerProvenance`

The MCP server that serves an `mcp__*` tool, and where that server's definition came from. The [`PreToolUse`](#pretoolusehookinput), `PostToolUse`, `PostToolUseFailure`, `PermissionRequest`, and `PermissionDenied` hook inputs carry it as `mcp_server`, and the [`CanUseTool`](#canusetool) options carry it as `mcpServer`. Both omit it for tools that don't come from an MCP server.

```typescript theme={null}
type McpServerProvenance = {
  name: string;
  source: string;
  built_in?: true;
};
```

| Field | Type | Description |
| :- | :- | :- |
| `name` | `string` | The name the server is registered under, the same value [`mcpServerStatus()`](#query-object) reports for it |
| `source` | `string` | Where the server's definition came from: `sdk`, `plugin`, or a configuration scope |
| `built_in` | `true \| undefined` | On hook inputs, `true` means the Desktop app or the VS Code extension started the session and identifies the server as its own. Requires Agent SDK v0.3.337 or later |

`source` takes one of the following values. The set is open, so treat a value you don't recognize as a configured source, never as `sdk`:

* **`sdk`**: an in-process server your application registered. Only the SDK host application can register one, so a configured server never reports `sdk`, whatever its name.
* **`plugin`**: a server a [plugin](/docs/en/agent-sdk/plugins) provides. Its `name` is the scoped `plugin:<plugin-name>:<server-name>` form described under [plugin-provided MCP servers](/docs/en/mcp#plugin-provided-mcp-servers).
* **A configuration scope**: `user`, `project`, `local`, `dynamic`, `managed`, `enterprise`, `claudeai`, or `agent`. A `.mcp.json` server reports `project`, and [MCP installation scopes](/docs/en/mcp#mcp-installation-scopes) defines `local`, `project`, and `user`. Servers your application passes in the [`mcpServers` option](#options), other than in-process SDK servers, report `dynamic`.

Base trust decisions on `source`, not on `name` or the `mcp__<server>__` tool-name prefix. For any source other than `sdk`, `name` is untrusted text: escape it before display.

`McpServerProvenance` and the fields that carry it require Agent SDK v0.3.274 or later.
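
Both rules fit in two small functions. This sketch assumes the name is displayed in HTML, so it escapes HTML special characters; use the escaping your own output format needs. `isOwnServer` and `displayServerName` are hypothetical helpers.

```typescript theme={null}
// Trimmed local copy of McpServerProvenance.
type Provenance = { name: string; source: string };

// Hypothetical helper: only an exact "sdk" source counts as your own server.
// Unknown sources and non-MCP tools (undefined) return false.
function isOwnServer(server: Provenance | undefined): boolean {
  return server?.source === "sdk";
}

// Assumption: the name is rendered as HTML.
const HTML_ESCAPES: Record<string, string> = {
  "&": "&amp;",
  "<": "&lt;",
  ">": "&gt;",
  '"': "&quot;",
  "'": "&#39;",
};

// Hypothetical helper: escapes every name; escaping a trusted name is harmless.
function displayServerName(server: Provenance): string {
  return server.name.replace(/[&<>"']/g, (ch) => HTML_ESCAPES[ch]);
}
```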

### `McpServerStatus`

Status of an MCP server, whether or not it's currently connected.

```typescript theme={null}
type McpServerStatus = {
  name: string;
  status: "connected" | "failed" | "needs-auth" | "pending" | "disabled";
  serverInfo?: {
    name: string;
    version: string;
  };
  error?: string;
  config?: McpServerStatusConfig;
  scope?: string;
  source?: string;
  tools?: {
    name: string;
    description?: string;
    annotations?: {
      readOnly?: boolean;
      destructive?: boolean;
      openWorld?: boolean;
    };
    _meta?: Record<string, unknown>;
  }[];
};
```

Use `source` to decide how far to trust a server, and the `_meta` on each `tools` entry to find a UI resource the server attached to that tool:

* **`source`**: where the server's definition came from, with the same values as `source` on [`McpServerProvenance`](#mcpserverprovenance). Base trust decisions on `source` rather than on `name`: only your own in-process server reports `sdk`, whatever name another server is registered under. Treat a `source` value you don't recognize like any other non-`sdk` source. Requires Agent SDK v0.3.274 or later
* **`_meta`**: the `ui` object and the `ui/resourceUri` string from the `_meta` the server declared for the tool. Claude Code withholds every other `_meta` key. `ui/resourceUri` is an older top-level spelling of `ui.resourceUri`. When the server attaches an [MCP Apps UI resource](/docs/en/mcp#reference-mcp-resources) to the tool, `ui.resourceUri` or `ui/resourceUri` holds the resource's `ui://` URI. Fetch that URI with [`readMcpResource()`](#query-object) and render the resource in your application. Requires Agent SDK v0.3.280 or later

Claude Code sends `_meta` only when the [`capabilities`](#sdksystemmessage) array of the `system` message with subtype `init` lists `mcp_tool_ui_meta_v1`. You don't turn `mcp_tool_ui_meta_v1` on yourself.
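
A minimal sketch of reading both fields might look like this. The helper names `isOwnServer` and `uiResourceUri` are hypothetical.

```typescript theme={null}
// Only in-process SDK servers report "sdk". Missing or unrecognized values
// are treated like any other non-SDK source.
function isOwnServer(server: { name: string; source?: string }): boolean {
  return server.source === "sdk";
}

// Hypothetical helper: returns a tool's ui:// URI from its _meta, if any.
function uiResourceUri(meta?: Record<string, unknown>): string | undefined {
  const ui = meta?.["ui"];
  const nested =
    typeof ui === "object" && ui !== null
      ? (ui as Record<string, unknown>)["resourceUri"]
      : undefined;
  // This helper falls back to the older top-level spelling.
  const uri = nested ?? meta?.["ui/resourceUri"];
  return typeof uri === "string" && uri.startsWith("ui://") ? uri : undefined;
}
```

A URI returned by `uiResourceUri` is the value you would then fetch with `readMcpResource()`.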

#### When a tool's `_meta.ui` holds only `visibility`

If your server declares `ui.resourceUri` for a tool but the `_meta.ui` your application receives holds only `visibility`, the `ui` object the server sent failed one of Claude Code's checks. Compare the `_meta` in your server's `tools/list` response against the checks for each key:

* **`ui`**: reaches your application unchanged, including any members other than `resourceUri` and `visibility`, if all three checks pass:

  * `resourceUri` is absent, or is a string that starts with `ui://`
  * `visibility` is absent, or lists only `"model"` and `"app"`
  * The whole object is at most 4,096 characters when serialized as JSON

  If any of the checks fails, your application receives at most a `ui` whose only member is a `visibility` array with the `"model"` and `"app"` entries the server listed.
* **`ui/resourceUri`**: reaches your application if it is a string that starts with `ui://` and is at most 4,096 characters. Otherwise, Claude Code drops it.

When Claude Code is left with no `ui` member and no `ui/resourceUri` string to send, the `tools` entry has no `_meta` at all.
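
To find the failing check before you ship, you can run the same three conditions against your server's `ui` object. This is a sketch of the conditions as described, not Claude Code's own code. `findUiProblems` is a hypothetical name.

```typescript theme={null}
// Hypothetical pre-flight check for a tool's _meta.ui object.
// Returns one message per failed check, or an empty array if all pass.
function findUiProblems(ui: Record<string, unknown>): string[] {
  const problems: string[] = [];
  const { resourceUri, visibility } = ui;

  const uriOk =
    resourceUri === undefined ||
    (typeof resourceUri === "string" && resourceUri.startsWith("ui://"));
  if (!uriOk) problems.push("resourceUri must be a string starting with ui://");

  const visibilityOk =
    visibility === undefined ||
    (Array.isArray(visibility) &&
      visibility.every((entry) => entry === "model" || entry === "app"));
  if (!visibilityOk) problems.push('visibility may list only "model" and "app"');

  // The whole object must be at most 4,096 characters when serialized as JSON.
  if (JSON.stringify(ui).length > 4096) {
    problems.push("ui exceeds 4,096 characters as JSON");
  }
  return problems;
}
```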

### `McpServerStatusConfig`

The configuration of an MCP server as reported by `mcpServerStatus()`. This is the union of all MCP server transport types.

```typescript theme={null}
type McpServerStatusConfig =
  | McpStdioServerConfig
  | McpSSEServerConfig
  | McpHttpServerConfig
  | McpSdkServerConfig
  | McpClaudeAIProxyServerConfig;
```

See [`McpServerConfig`](#mcpserverconfig) for details on each transport type.

### `AccountInfo`

Account information for the authenticated user.

```typescript theme={null}
type AccountInfo = {
  email?: string;
  organization?: string;
  subscriptionType?: string;
  tokenSource?: string;
  apiKeySource?: string;
  apiProvider?: string; // API backend, such as "firstParty" or "bedrock"
};
```

### `ModelUsage`

Per-model usage statistics returned in result messages. The `costUSD` value is a client-side estimate. See [Track cost and usage](/docs/en/agent-sdk/cost-tracking) for billing caveats.

```typescript theme={null}
type ModelUsage = {
  inputTokens: number;
  outputTokens: number;
  thinkingTokens?: number;
  cacheReadInputTokens: number;
  cacheCreationInputTokens: number;
  cacheCreationEphemeral5mInputTokens?: number;
  cacheCreationEphemeral1hInputTokens?: number;
  webSearchRequests: number;
  costUSD: number;
  contextWindow: number;
  maxOutputTokens: number;
  canonicalModel?: string;
  provider?: string;
  costBasis?: 'list' | 'managed' | 'unknown';
};
```

`thinkingTokens` counts the thinking tokens this model generated. `outputTokens` already includes them, so don't add the two together. The field is absent until a turn runs on a Claude Code version that records it, so a resumed session that began on an earlier version reports a partial count. `thinkingTokens` requires Agent SDK v0.3.257 or later.

The `canonicalModel` and `provider` fields require Claude Code v2.1.218 or later. `canonicalModel` is the canonical model ID that the pricing lookup uses; it can differ from the raw model string that keys the entry, for example when that string is a provider-specific ID or an alias.

`provider` names the API backend that served the model, such as `firstParty`, `bedrock`, `vertex`, `foundry`, `anthropicAws`, `mantle`, or `gateway`.

`costBasis` names the price table that priced the model's latest request: `list` for list price, `managed` for a [`modelPricing`](/docs/en/settings-reference#modelpricing) table, or `unknown` when neither matched the model ID. The field requires Claude Code v2.1.246 or later.

#### Cache-write token fields

`cacheCreationEphemeral5mInputTokens` and `cacheCreationEphemeral1hInputTokens` count cache-write tokens with 5-minute and 1-hour lifetimes. For the cache-write total, use `cacheCreationInputTokens`, which already includes the 5-minute and 1-hour counts and can exceed their sum. The 5-minute and 1-hour fields require Agent SDK v0.3.311 or later.
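
Because the thinking and per-lifetime cache counts are already part of larger totals, a breakdown subtracts them rather than adding them. The following is a minimal sketch; `splitTokens` and its output field names are hypothetical.

```typescript theme={null}
// Subset of ModelUsage, redeclared so the sketch runs on its own.
type ModelTokens = {
  outputTokens: number;
  thinkingTokens?: number;
  cacheCreationInputTokens: number;
  cacheCreationEphemeral5mInputTokens?: number;
  cacheCreationEphemeral1hInputTokens?: number;
};

// Hypothetical helper that breaks the totals down without double counting.
function splitTokens(usage: ModelTokens) {
  const fiveMinute = usage.cacheCreationEphemeral5mInputTokens ?? 0;
  const oneHour = usage.cacheCreationEphemeral1hInputTokens ?? 0;
  return {
    // outputTokens already includes thinkingTokens, so subtract.
    nonThinkingOutput:
      usage.thinkingTokens === undefined
        ? undefined
        : usage.outputTokens - usage.thinkingTokens,
    cacheWriteTotal: usage.cacheCreationInputTokens,
    // The part of the total that neither lifetime field accounts for.
    cacheWriteOther: usage.cacheCreationInputTokens - fiveMinute - oneHour,
  };
}
```

On a resumed session with a partial `thinkingTokens` count, `nonThinkingOutput` overstates the non-thinking share.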

### `ConfigScope`

```typescript theme={null}
type ConfigScope = "local" | "user" | "project";
```

### `NonNullableUsage`

A version of [`Usage`](#usage) with every nullable field made non-nullable except `fallback_credit`, which can still be `null`.

```typescript theme={null}
type NonNullableUsage = {
  [K in keyof Usage]: K extends "fallback_credit"
    ? Usage[K]
    : NonNullable<Usage[K]>;
};
```

### `Usage`

Token usage statistics. This is the `BetaUsage` type from `@anthropic-ai/sdk`.

```typescript theme={null}
type Usage = {
  input_tokens: number;
  output_tokens: number;
  cache_creation_input_tokens: number | null;
  cache_read_input_tokens: number | null;
  cache_creation: {
    ephemeral_5m_input_tokens: number;
    ephemeral_1h_input_tokens: number;
  } | null;
  server_tool_use: BetaServerToolUsage | null;
  service_tier: "standard" | "priority" | "batch" | null;
  speed: "standard" | "fast" | null;
  inference_geo: string | null;
  iterations: BetaIterationsUsage | null;
  output_tokens_details: BetaOutputTokensDetails | null;
  fallback_credit: BetaFallbackCreditUsage | null;
};
```

`BetaServerToolUsage`, `BetaIterationsUsage`, `BetaOutputTokensDetails`, and `BetaFallbackCreditUsage` are defined in `@anthropic-ai/sdk`.

`output_tokens_details` breaks the billed output down by category. It currently carries one field, `thinking_tokens: number`, counting the output tokens the model generated as internal reasoning, including the thinking-block delimiters. The `output_tokens_details` field requires TypeScript SDK v0.3.228 or later, which bundles Claude Code v2.1.228.

* **Billing**: read the breakdown for observability, not for billing. `output_tokens` stays the authoritative total, and `output_tokens - thinking_tokens` approximates the non-reasoning output.
* **What the count covers**: the raw reasoning the model produced, which can be longer than the thinking text returned in the response body. The API computes it by re-tokenizing that raw text, so it can differ from the model's exact generation count by a few tokens.
* **Streaming**: on streamed assistant messages this breakdown, like `output_tokens`, is a `message_start` placeholder and carries no real count, so read it from the result message's `usage` as [Read output tokens from the result message](/docs/en/agent-sdk/cost-tracking#read-output-tokens-from-the-result-message) describes. On the result message, `thinking_tokens` reads `0` when the model or provider reports no breakdown.
* **`null` cases**: `output_tokens_details` itself is `null` on assistant messages Claude Code synthesizes, such as API-error messages.
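
The points above can be combined into a small helper that you call with the result message's `usage`. This is a sketch; `approxNonReasoningTokens` is a hypothetical name.

```typescript theme={null}
// Subset of Usage, redeclared so the sketch runs on its own.
type OutputUsage = {
  output_tokens: number;
  output_tokens_details: { thinking_tokens: number } | null;
};

// Hypothetical helper for observability, not billing.
// Pass the result message's usage: streamed values are placeholders.
function approxNonReasoningTokens(usage: OutputUsage): number {
  // A null breakdown counts as zero thinking tokens.
  const thinking = usage.output_tokens_details?.thinking_tokens ?? 0;
  return usage.output_tokens - thinking;
}
```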

Whether `Usage` carries `fallback_credit` depends on your installed `@anthropic-ai/sdk`, which added it in 0.115.0.

### `CallToolResult`

MCP tool result type (from `@modelcontextprotocol/sdk/types.js`). `structuredContent` is a JSON object that a tool can return alongside `content`, including when `content` holds image blocks. See [Return structured data](/docs/en/agent-sdk/custom-tools#return-structured-data).

```typescript theme={null}
type CallToolResult = {
  content: Array<{
    type: "text" | "image" | "audio" | "resource" | "resource_link";
    // Additional fields vary by type
  }>;
  structuredContent?: Record<string, unknown>;
  isError?: boolean;
};
```

### `SDKMcpResourceLink`

One file an MCP tool returned by reference. Claude Code builds each entry from a `resource_link` block in the tool's result and delivers the list as `resourceLinks` on [`SDKUserMessage.tool_use_result`](#sdkusermessage), or as `resource_links` on [`SDKTaskNotificationMessage`](#sdktasknotificationmessage) when the call finished in the background. Requires Agent SDK v0.3.257 or later.

```typescript theme={null}
type SDKMcpResourceLink = {
  uri: string;
  name: string;
  title?: string;
  description?: string;
  mimeType?: string;
  size?: number;
  annotations?: Record<string, unknown>;
};
```

Claude Code drops a block whose `uri` or `name` isn't a string, and leaves out an optional field whose value isn't of the listed type.

| Field | Type | Description |
| :- | :- | :- |
| `uri` | `string` | URI of the resource, as the server returned it |
| `name` | `string` | Name the server gave the resource |
| `title` | `string \| undefined` | Display title, when the server set one |
| `description` | `string \| undefined` | Description, when the server set one |
| `mimeType` | `string \| undefined` | MIME type, when the server set one |
| `size` | `number \| undefined` | Size in bytes, when the server set one |
| `annotations` | `Record<string, unknown> \| undefined` | The block's MCP annotations object, when the server set one |

### `ThinkingConfig`

Controls Claude's thinking behavior. Takes precedence over the deprecated `maxThinkingTokens`.

```typescript theme={null}
type ThinkingDisplay = "summarized" | "omitted";

type ThinkingConfig =
  | { type: "adaptive"; display?: ThinkingDisplay } // The model determines when and how much to reason (Opus 4.6+)
  | { type: "enabled"; budgetTokens?: number; display?: ThinkingDisplay } // Fixed thinking token budget
  | { type: "disabled" }; // Turn thinking off where the model and provider allow it
```

For `disabled`, see [where you can't turn thinking off](/docs/en/model-config#where-you-cant-turn-thinking-off).

The optional `display` field controls whether thinking text is returned `"summarized"` or `"omitted"`. On Claude Opus 4.7 and later, the API default is `"omitted"`, so set `"summarized"` to receive thinking content in `thinking` blocks. On providers such as Amazon Bedrock and Google Cloud's Agent Platform, Claude Code doesn't pass `display` for the older models it recognizes (Opus 4.6, Sonnet 4.6, Haiku 4.5, and earlier), so those models use their default.
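
As an illustration, an application could build the config from two of its own settings. The helper `buildThinking` and its parameters are hypothetical, and choosing `adaptive` whenever no budget is given assumes a model that supports it.

```typescript theme={null}
// Redeclared from the types above so the sketch runs on its own.
type ThinkingDisplay = "summarized" | "omitted";
type ThinkingConfig =
  | { type: "adaptive"; display?: ThinkingDisplay }
  | { type: "enabled"; budgetTokens?: number; display?: ThinkingDisplay }
  | { type: "disabled" };

// Hypothetical helper: showReasoning and budgetTokens are app-level settings.
function buildThinking(
  showReasoning: boolean,
  budgetTokens?: number
): ThinkingConfig {
  // Set display explicitly, since the default differs between models.
  const display: ThinkingDisplay = showReasoning ? "summarized" : "omitted";
  // Assumption: without a budget, the model supports adaptive thinking.
  return budgetTokens === undefined
    ? { type: "adaptive", display }
    : { type: "enabled", budgetTokens, display };
}
```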

### `SpawnedProcess`

Interface for custom process spawning (used with the `spawnClaudeCodeProcess` option). Node's `ChildProcess` already satisfies this interface.

```typescript theme={null}
interface SpawnedProcess {
  stdin: Writable;
  stdout: Readable;
  readonly killed: boolean;
  readonly exitCode: number | null;
  kill(signal: NodeJS.Signals): boolean;
  on(
    event: "exit",
    listener: (code: number | null, signal: NodeJS.Signals | null) => void
  ): void;
  on(event: "error", listener: (error: Error) => void): void;
  once(
    event: "exit",
    listener: (code: number | null, signal: NodeJS.Signals | null) => void
  ): void;
  once(event: "error", listener: (error: Error) => void): void;
  off(
    event: "exit",
    listener: (code: number | null, signal: NodeJS.Signals | null) => void
  ): void;
  off(event: "error", listener: (error: Error) => void): void;
}
```

### `SpawnOptions`

Options passed to the custom spawn function.

```typescript theme={null}
interface SpawnOptions {
  command: string;
  args: string[];
  cwd?: string;
  env: Record<string, string | undefined>;
  signal: AbortSignal;
}
```
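
A custom spawn function takes these options and returns a [`SpawnedProcess`](#spawnedprocess). The following minimal sketch runs the process locally with Node's `spawn()` and also reacts as soon as your own controller aborts. `makeSpawner` and `onAbort` are hypothetical names, and inheriting stderr is an assumption.

```typescript theme={null}
import { spawn } from "node:child_process";

// Redeclared from the interface above so the sketch runs on its own.
interface SpawnOptions {
  command: string;
  args: string[];
  cwd?: string;
  env: Record<string, string | undefined>;
  signal: AbortSignal;
}

// Hypothetical factory: controller is the one you pass as Options.abortController.
function makeSpawner(controller: AbortController, onAbort: () => void) {
  return (options: SpawnOptions) => {
    // Runs when the caller aborts, without waiting for options.signal.
    controller.signal.addEventListener("abort", onAbort, { once: true });
    return spawn(options.command, options.args, {
      cwd: options.cwd,
      env: options.env,
      // Node kills the child when this signal aborts.
      signal: options.signal,
      // stdin and stdout are pipes; inheriting stderr is an assumption.
      stdio: ["pipe", "pipe", "inherit"],
    });
  };
}
```

You would pass the function that `makeSpawner` returns as the `spawnClaudeCodeProcess` option.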

> [!NOTE]
>
> To stop the process after you abort the query, pass the `signal` field as the `signal` option to Node's `spawn()`. If the process runs in a VM or container, tear down the VM or container when the signal fires or the process exits.
>
> After [`Options.abortController`](#options) aborts, the SDK closes the process's stdin so the CLI can shut down cleanly. The SDK aborts the `signal` field up to about two seconds later, or up to seven seconds later on Windows. To react the moment the caller aborts instead, listen on your own `Options.abortController.signal`, which your spawn function can reference from its enclosing scope.

### `McpSetServersResult`

Result of a `setMcpServers()` operation.

```typescript theme={null}
type McpSetServersResult = {
  added: string[];
  removed: string[];
  errors: Record<string, string>;
};
```

The `setMcpServers()` promise resolves after newly added stdio, HTTP, and SSE servers connect or fail, so tools from servers that connected are available on the next turn.

When you call `setMcpServers()`, Claude Code applies these rules:

* **Servers the call doesn't name**: outside a [cloud session](/docs/en/claude-code-on-the-web), Claude Code disconnects the servers an earlier `setMcpServers()` call added and the in-process SDK servers, and lists them in `removed`. Other servers keep running and aren't listed in `removed`, among them the stdio, HTTP, and SSE servers from the [`mcpServers`](#options) option, servers from settings files, and plugin-provided servers.
* **Stdio, HTTP, and SSE servers that an earlier `setMcpServers()` call added**: outside a cloud session, a server you name again with an identical config keeps its connection and tools. It appears in neither `added` nor `removed`. If you pass a changed config, Claude Code reconnects the server using that config and lists it in `added`, not in `removed`.
* **Stdio, HTTP, and SSE servers the call names that no earlier call added**: outside a cloud session, Claude Code adds the server and lists it in `added`, or in `errors` if it refuses the server.
* **In-process SDK servers the call names**: a server already registered through `mcpServers` or an earlier call keeps its running instance and timeout. If you pass a [`tools` policy list](#mcpsdkserverconfigwithinstance) for it, even an empty one, you replace its policies; otherwise they stay. To run a new instance outside a cloud session, omit the server from one call and name it in the next.
* **Built-in servers the CLI started at startup**: if the call names one, Claude Code drops that entry and reports it in `errors`.
* **Stdio, HTTP, or SSE servers that share a name with one from an MCP installation scope such as `.mcp.json`**: under that name the session uses your server's tools rather than the [installation-scope server's](/docs/en/mcp#mcp-installation-scopes). Before Claude Code v2.1.305, Claude Code could disconnect your server and connect the installation-scope server when your app [reloaded plugins](#query-object).

`added` lists the servers Claude Code added or replaced, whether or not they connected. A server that failed to connect appears in both `added` and `errors`, with the failure text under `errors` and a `failed` row in [`mcpServerStatus()`](#methods). Before Claude Code v2.1.257, a server whose connection attempt threw was reported only under `errors`.

An `errors` value that starts with `Blocked by enterprise` means a policy refused the server, not that the connection failed:

* `Blocked by enterprise policy (allowedMcpServers/deniedMcpServers)`: the server isn't in `added`. A [`deniedMcpServers`](/docs/en/managed-mcp#policy-based-control-with-allowlists-and-denylists) entry matches it, or an `allowedMcpServers` list is set and omits it. If that list is in a settings file you load through [`settingSources`](#options), edit the file. If it's in managed settings, ask your administrators to change it.
* `Blocked by enterprise managed policy`: the server is in `added`, with a `failed` row in `mcpServerStatus()`. Ask an administrator which policy blocks it.
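
Because a server can appear in both `added` and `errors`, reading `added` alone doesn't tell you which servers work. One way to sort the result is sketched here; `classifyServers` and the outcome labels are hypothetical.

```typescript theme={null}
// Redeclared from the type above so the sketch runs on its own.
type McpSetServersResult = {
  added: string[];
  removed: string[];
  errors: Record<string, string>;
};

// Hypothetical labels for display in your application.
type Outcome = "added" | "blocked_by_policy" | "connection_failed" | "refused";

function classifyServers(result: McpSetServersResult): Map<string, Outcome> {
  const outcomes = new Map<string, Outcome>();
  for (const name of result.added) outcomes.set(name, "added");

  // An errors entry overrides the "added" label set above.
  for (const [name, error] of Object.entries(result.errors)) {
    if (error.startsWith("Blocked by enterprise")) {
      outcomes.set(name, "blocked_by_policy");
    } else if (result.added.includes(name)) {
      outcomes.set(name, "connection_failed");
    } else {
      // In errors only, such as an entry that names a built-in server.
      outcomes.set(name, "refused");
    }
  }
  return outcomes;
}
```

Outside a cloud session, stdio, HTTP, and SSE servers that an earlier `setMcpServers()` call added and that you named again with an identical config appear in neither `added` nor `removed`, so they have no entry in the returned map.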

### `RewindFilesResult`

Result of a `rewindFiles()` operation.

```typescript theme={null}
type RewindFilesResult = {
  canRewind: boolean;
  error?: string;
  filesChanged?: string[];
  insertions?: number;
  deletions?: number;
  skippedLinks?: number;
};
```

`skippedLinks` counts the tracked paths the rewind [skipped for link safety](/docs/en/errors#restored-the-code-but-skipped-files), such as symlinks. The field requires Claude Code v2.1.216 or later.

### `SDKStatusMessage`

Status update message (for example, compacting).

```typescript theme={null}
type SDKStatusMessage = {
  type: "system";
  subtype: "status";
  status: "compacting" | null;
  permissionMode?: PermissionMode;
  compact_result?: "success" | "failed";
  compact_error?: string;
  uuid: UUID;
  session_id: string;
};
```

### `SDKTaskNotificationMessage`

Notification when a background task completes, fails, or is stopped. Background tasks include `run_in_background` Bash commands, [Monitor](#monitor) watches, and background subagents. For the `run_id` and `ambient` fields, see [`SDKTaskStartedMessage`](#sdktaskstartedmessage), which defines them and their version requirements.

```typescript theme={null}
type SDKTaskNotificationMessage = {
  type: "system";
  subtype: "task_notification";
  task_id: string;
  run_id?: string;
  tool_use_id?: string;
  status: "completed" | "failed" | "stopped";
  reason?: "worker_restart" | "unfinished_at_resume";
  task_type?: string;
  output_file: string;
  summary: string;
  ambient?: boolean;
  usage?: {
    total_tokens: number;
    tool_uses: number;
    duration_ms: number;
  };
  duration_ms?: number;
  resource_links?: SDKMcpResourceLink[];
  uuid: UUID;
  session_id: string;
};
```

To show how long a shell command ran, read the `duration_ms` field outside the `usage` object. Claude Code omits it for a command it couldn't time, such as one that failed to start. Requires Agent SDK v0.3.334 or later.

The `reason` field requires Agent SDK v0.3.273 or later. It says why a resumed Claude Code process closed a task from an earlier process:

* **`worker_restart`**: the process running the task restarted in a Remote Control session or a cloud session, including one on a self-hosted runner. The status is `"stopped"`.
* **`unfinished_at_resume`**: the resumed transcript has no record of the task's end. The status is `"stopped"` or `"failed"`. With this reason, the `task_type` field is `"local_agent"` for a subagent, `"local_workflow"` for a workflow, and absent for a Bash command or Monitor watch. Requires Agent SDK v0.3.337 or later.

When Claude Code [moves a long MCP tool call to the background](/docs/en/mcp#automatic-backgrounding-of-long-tool-calls), the `tool_result` block for that call holds only a placeholder and the call's real result arrives in this notification. Match the notification to the call with `tool_use_id`. On a `completed` notification, `resource_links` lists the files the tool returned by reference as [`SDKMcpResourceLink`](#sdkmcpresourcelink) entries, with the same 50-link and 64 KiB limits as [`tool_use_result.resourceLinks`](#sdkusermessage). Claude Code omits `resource_links` when the result had no links and on notifications for tasks that aren't MCP tool calls. `resource_links` requires Agent SDK v0.3.257 or later.
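
A minimal sketch of that matching keeps the backgrounded calls in a map keyed by `tool_use_id`. The class `BackgroundCalls` and its methods are hypothetical, and the sketch assumes your application calls `track()` when it learns that a call moved to the background.

```typescript theme={null}
// Subsets of the SDK types, redeclared so the sketch runs on its own.
type ResourceLink = { uri: string; name: string };
type TaskNotification = {
  tool_use_id?: string;
  status: "completed" | "failed" | "stopped";
  resource_links?: ResourceLink[];
};

// Hypothetical tracker for MCP tool calls that moved to the background.
class BackgroundCalls {
  private pending = new Map<string, string>(); // tool_use_id -> tool name

  track(toolUseId: string, toolName: string): void {
    this.pending.set(toolUseId, toolName);
  }

  // Returns the finished call, or undefined if the notification isn't tracked.
  settle(message: TaskNotification) {
    const id = message.tool_use_id;
    if (id === undefined) return undefined;
    const toolName = this.pending.get(id);
    if (toolName === undefined) return undefined;
    this.pending.delete(id);
    // resource_links is omitted when the result had no links.
    return { toolName, status: message.status, links: message.resource_links ?? [] };
  }
}
```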

#### Task notification notices

Claude Code prepends a notice to task notifications that it sends to the model, saying that they're automated events. For the [`scheduled-trigger` subkind](#task-notification-subkinds), Claude Code prepends a different notice that also frames the delivery as an assigned task.

To detect a task-notification turn, check `origin.kind === "task-notification"` on the [`SDKResultMessage`](#sdkresultmessage). To see what raised the notification, read the `origin.subkind` field.
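
That check can be sketched as a small helper. `notificationSource` and the `"unspecified"` fallback are hypothetical, and treating `origin` and `subkind` as optional is an assumption.

```typescript theme={null}
// Assumed shape: only the origin fields this check reads.
type ResultWithOrigin = { origin?: { kind: string; subkind?: string } };

// Hypothetical helper: returns what raised the notification, or undefined
// when the turn wasn't a task-notification turn.
function notificationSource(result: ResultWithOrigin): string | undefined {
  const origin = result.origin;
  if (origin === undefined || origin.kind !== "task-notification") {
    return undefined;
  }
  return origin.subkind ?? "unspecified";
}
```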

### `SDKToolUseSummaryMessage`

Summary of tool usage in a conversation.

```typescript theme={null}
type SDKToolUseSummaryMessage = {
  type: "tool_use_summary";
  summary: string;
  preceding_tool_use_ids: string[];
  uuid: UUID;
  session_id: string;
};
```

### `SDKHookStartedMessage`

Emitted when a hook begins executing.

Claude Code delivers this message, [`SDKHookProgressMessage`](#sdkhookprogressmessage), and [`SDKHookResponseMessage`](#sdkhookresponsemessage) to the message stream immediately, including while a `SessionStart` or `Setup` hook is still running during session startup. Claude Code v2.1.169 through v2.1.203 delivered these messages in one batch after a `SessionStart` or `Setup` hook completed; v2.1.204 restored live delivery.

If you start the session with [`startup()`](#startup), these messages reach you once you call `.query()` and iterate the result.

```typescript theme={null}
type SDKHookStartedMessage = {
  type: "system";
  subtype: "hook_started";
  hook_id: string;
  hook_name: string;
  hook_event: string;
  uuid: UUID;
  session_id: string;
};
```

### `SDKHookProgressMessage`

Emitted while a hook is running, with its stdout and stderr output.

```typescript theme={null}
type SDKHookProgressMessage = {
  type: "system";
  subtype: "hook_progress";
  hook_id: string;
  hook_name: string;
  hook_event: string;
  stdout: string;
  stderr: string;
  output: string;
  uuid: UUID;
  session_id: string;
};
```

### `SDKHookResponseMessage`

Emitted when a hook finishes executing.

```typescript theme={null}
type SDKHookResponseMessage = {
  type: "system";
  subtype: "hook_response";
  hook_id: string;
  hook_name: string;
  hook_event: string;
  output: string;
  stdout: string;
  stderr: string;
  exit_code?: number;
  outcome: "success" | "error" | "cancelled";
  uuid: UUID;
  session_id: string;
};
```

### `SDKToolProgressMessage`

Emitted periodically to report progress while a tool runs.

```typescript theme={null}
type SDKToolProgressMessage = {
  type: "tool_progress";
  tool_use_id: string;
  tool_name: string;
  parent_tool_use_id: string | null;
  elapsed_time_seconds: number;
  task_id?: string;
  heartbeat?: boolean;
  subagent_type?: string;
  subagent_retry?: {
    agent_id: string;
    attempt: number;
    max_retries: number;
    retry_delay_ms: number;
    error_status: number | null;
    error_category: string;
  };
  uuid: UUID;
  session_id: string;
};
```

While a tool call runs in the main conversation, Claude Code emits a `tool_progress` message every 30 seconds with `heartbeat: true`. Each heartbeat carries the tool name and elapsed seconds, so you can distinguish a long-running call from a stalled session. Claude Code doesn't emit heartbeats for tool calls inside a subagent. The `heartbeat` field requires Agent SDK v0.3.214 or later. Before v2.1.257, Claude Code didn't emit heartbeats for a foreground Agent tool call either.

On Agent SDK v0.3.323 or later, a heartbeat whose `tool_use_id` starts with `hook-` comes from a long-running hook, not a tool call. Its `tool_name` is the hook event name, such as `PreToolUse`.
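
For example, a status line could label heartbeats by checking that prefix. This is a sketch; `heartbeatLabel` and its wording are hypothetical.

```typescript theme={null}
// Subset of SDKToolProgressMessage, redeclared so the sketch runs on its own.
type ProgressFrame = {
  tool_use_id: string;
  tool_name: string;
  elapsed_time_seconds: number;
  heartbeat?: boolean;
};

// Hypothetical helper: returns status text for heartbeats, undefined otherwise.
function heartbeatLabel(frame: ProgressFrame): string | undefined {
  if (!frame.heartbeat) return undefined;
  // For a hook heartbeat, tool_name holds the hook event name.
  const kind = frame.tool_use_id.startsWith("hook-") ? "hook" : "tool";
  const seconds = Math.round(frame.elapsed_time_seconds);
  return `${frame.tool_name} ${kind} running for ${seconds}s`;
}
```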

On `tool_progress` messages for the Agent tool other than heartbeats, `subagent_type` names the running subagent type, such as `general-purpose`. `subagent_retry` is present while that subagent waits out an API error backoff, such as a rate limit or overload, with one message per retry attempt. Both fields require Agent SDK v0.3.214 or later.

To render a retry indicator from `subagent_retry`:

* Track the indicator by `parent_tool_use_id`, which is unique per subagent. `tool_use_id` is shared by parallel subagents from one assistant turn, so tracking by it would let one subagent's update clear another's indicator.
* Clear the indicator when a later `tool_progress` for the same `parent_tool_use_id` arrives with neither `subagent_retry` nor `heartbeat: true`, or when the tool's result message arrives. Frames with `heartbeat: true` report liveness only, so keep the indicator when one arrives. `attempt` can exceed `max_retries` under persistent retry, so don't derive clearing from the counters.
* Treat `error_category` as a token for choosing your own message text, not as display text. The values are `rate_limit`, `overloaded`, `authentication_failed`, `server_error`, `cloud_credential_error`, and `unknown`. Handle a value you don't recognize the way you handle `unknown`, because later releases can add values.
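
The rules above can be sketched as follows. `RetryIndicators` and the message text are hypothetical, and the sketch assumes your application passes the subagent's `parent_tool_use_id` to `clear()` when the tool's result message arrives.

```typescript theme={null}
// Subset of SDKToolProgressMessage, redeclared so the sketch runs on its own.
type ToolProgress = {
  parent_tool_use_id: string | null;
  heartbeat?: boolean;
  subagent_retry?: { attempt: number; error_category: string };
};

// Hypothetical display text. "unknown" and unrecognized values use the fallback.
const RETRY_TEXT = new Map<string, string>([
  ["rate_limit", "Rate limited"],
  ["overloaded", "API overloaded"],
  ["authentication_failed", "Authentication failed"],
  ["server_error", "Server error"],
  ["cloud_credential_error", "Cloud credential error"],
]);
const FALLBACK_TEXT = "API error";

class RetryIndicators {
  readonly active = new Map<string, string>(); // parent_tool_use_id -> text

  onProgress(message: ToolProgress): void {
    const key = message.parent_tool_use_id;
    if (key === null) return;
    const retry = message.subagent_retry;
    if (retry) {
      const text = RETRY_TEXT.get(retry.error_category) ?? FALLBACK_TEXT;
      this.active.set(key, `${text}, retry ${retry.attempt}`);
    } else if (!message.heartbeat) {
      // Neither a retry nor a heartbeat: the backoff is over.
      this.active.delete(key);
    }
  }

  // Assumption: called with the subagent's key when the tool result arrives.
  clear(parentToolUseId: string): void {
    this.active.delete(parentToolUseId);
  }
}
```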

### `SDKAuthStatusMessage`

Emitted during authentication flows.

```typescript theme={null}
type SDKAuthStatusMessage = {
  type: "auth_status";
  isAuthenticating: boolean;
  output: string[];
  error?: string;
  uuid: UUID;
  session_id: string;
};
```

### `SDKTaskStartedMessage`

Emitted when a task begins. `task_type` names the kind of task, such as `"local_bash"` for Bash commands and [Monitor](#monitor) watches, `"local_agent"` for subagents, `"mcp_task"` for [background MCP tool calls](/docs/en/mcp#automatic-backgrounding-of-long-tool-calls), or `"remote_agent"`.

```typescript theme={null}
type SDKTaskStartedMessage = {
  type: "system";
  subtype: "task_started";
  task_id: string;
  run_id?: string;
  tool_use_id?: string;
  description: string;
  subagent_type?: string;
  task_type?: string;
  is_backgrounded?: boolean;
  spawn_depth?: number;
  parent_task_id?: string;
  workflow_name?: string;
  prompt?: string;
  ambient?: boolean;
  uuid: UUID;
  session_id: string;
};
```

`run_id` identifies one run of the task. When a task runs again under the same `task_id`, such as a [subagent that Claude resumes](/docs/en/agent-sdk/subagents#resume-subagents), the new run gets a new `run_id`. The field requires Agent SDK v0.3.292 or later. Use it to keep the runs of one task apart:

* **Match messages to a run**: the `task_started`, [`task_progress`](#sdktaskprogressmessage), [`task_updated`](#sdktaskupdatedmessage), and [`task_notification`](#sdktasknotificationmessage) messages of one run carry the same `run_id`. The run's entry in each [`SDKBackgroundTasksChangedMessage`](#sdkbackgroundtaskschangedmessage) carries it too, and so does the [`runId`](#task-notification-subkinds) on the origin of the user message that delivers the run's notification.
* **Detect a late message**: compared as plain strings, the run IDs of one task sort in the order the runs started, so a message whose `run_id` sorts before the run you're showing comes from an earlier run. Treat the value as opaque apart from that comparison.
* **Fall back to `task_id`**: when a message carries no `run_id`, such as the `task_notification` that a resumed session emits to close a task the earlier process started, attribute it by `task_id`.

For example, these three messages, trimmed to their identifying fields, come from a background subagent that Claude resumed once. The two `task_started` messages share a `task_id`, and the notification that ended the first run carries the first run's ID:

```json theme={null}
{"subtype": "task_started", "task_id": "a5c2e8f41b09d7a36", "run_id": "0mubbs7i8-6f0c2d41"}
{"subtype": "task_notification", "task_id": "a5c2e8f41b09d7a36", "run_id": "0mubbs7i8-6f0c2d41", "status": "completed"}
{"subtype": "task_started", "task_id": "a5c2e8f41b09d7a36", "run_id": "0mubc18m1-b7719e05"}
```
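
A minimal sketch of filtering late messages tracks the newest run seen for each task. `RunFilter` is a hypothetical name, and showing the newest run of each task is an assumption about your interface.

```typescript theme={null}
type TaskMessage = { task_id: string; run_id?: string };

// Hypothetical filter that drops messages from an earlier run of a task.
class RunFilter {
  private shown = new Map<string, string>(); // task_id -> newest run_id seen

  accept(message: TaskMessage): boolean {
    // No run_id: attribute the message by task_id alone.
    if (message.run_id === undefined) return true;
    const current = this.shown.get(message.task_id);
    // Plain string comparison: earlier runs sort first.
    if (current !== undefined && message.run_id < current) return false;
    this.shown.set(message.task_id, message.run_id);
    return true;
  }
}
```

With the messages above, a notification carrying `0mubbs7i8-6f0c2d41` that arrived after the second `task_started` would be rejected as late.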

`ambient` is `true` for tasks that aren't part of the session's work, such as tasks Claude Code runs for its own operation. Live-update watchers are also ambient, including watchers the user asked for. Exclude ambient tasks from activity indicators. The field requires Agent SDK v0.3.247 or later.

`is_backgrounded` and `spawn_depth` describe how Claude Code started the task. Both fields require Agent SDK v0.3.238 or later.

* `is_backgrounded`: Claude Code sets it on `"local_agent"` and `"local_bash"` tasks. `true` means the task runs in the background. `false` means the task runs in the foreground, and the tool call that started it stays blocked until the task finishes or moves to the background.
* `spawn_depth`: Claude Code sets it on `"local_agent"` tasks only. A subagent that the main thread spawned has depth `1`. A subagent that a depth `1` subagent spawned has depth `2`, and so on.

A [resumed subagent](/docs/en/agent-sdk/subagents#resume-subagents) always reports `is_backgrounded: true`, because Claude Code runs every resumed subagent in the background. When a foreground task moves to the background later, Claude Code reports the new `is_backgrounded` value in a [`task_updated`](#sdktaskupdatedmessage) message rather than sending a second `task_started`.

`parent_task_id` holds the `task_id` of the subagent that launched this task. Use it to group each task under the subagent that started it. Claude Code sets it on subagent, Bash, and [Monitor](#monitor) tasks. The field requires Agent SDK v0.3.292 or later. It is absent when:

* The main thread launched the task
* Claude Code no longer tracks the parent task
* A [teammate](/docs/en/agent-teams) or an agent inside a workflow launched the task

The parent can be a foreground task or one that already ended, so treat an ID you don't recognize as no parent.
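
Grouping tasks for an activity view might look like the following sketch. `groupByParent` is a hypothetical helper, and using `null` as the key for top-level tasks is an arbitrary choice.

```typescript theme={null}
// Subset of SDKTaskStartedMessage, redeclared so the sketch runs on its own.
type StartedTask = {
  task_id: string;
  parent_task_id?: string;
  ambient?: boolean;
};

// Hypothetical helper: maps each parent task_id to its children's IDs.
// The null key holds tasks with no recognized parent.
function groupByParent(tasks: StartedTask[]): Map<string | null, string[]> {
  // Ambient tasks stay out of activity indicators.
  const visible = tasks.filter((task) => !task.ambient);
  const known = new Set(visible.map((task) => task.task_id));
  const groups = new Map<string | null, string[]>();

  for (const task of visible) {
    const parent = task.parent_task_id;
    const key = parent !== undefined && known.has(parent) ? parent : null;
    const children = groups.get(key) ?? [];
    children.push(task.task_id);
    groups.set(key, children);
  }
  return groups;
}
```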

### `SDKTaskProgressMessage`

Emitted periodically while a subagent or background task is running. For the `run_id` field, see [`SDKTaskStartedMessage`](#sdktaskstartedmessage), which defines it and its version requirement.

For a subagent task, the `summary` field carries a model-generated progress summary and is populated only when [`agentProgressSummaries`](#options) is enabled. For a [backgrounded MCP tool call](/docs/en/mcp#automatic-backgrounding-of-long-tool-calls), `summary` carries the MCP server's latest reported progress and doesn't depend on that option.

```typescript theme={null}
type SDKTaskProgressMessage = {
  type: "system";
  subtype: "task_progress";
  task_id: string;
  run_id?: string;
  tool_use_id?: string;
  description: string;
  subagent_type?: string;
  usage: {
    total_tokens: number;
    tool_uses: number;
    duration_ms: number;
  };
  last_tool_name?: string;
  summary?: string;
  uuid: UUID;
  session_id: string;
};
```

### `SDKTaskUpdatedMessage`

Emitted when a background task's state changes, such as when it transitions from `running` to `completed`. Merge `patch` into your local task map keyed by `task_id`. The `end_time` field is a Unix epoch timestamp in milliseconds, comparable with `Date.now()`. For the `run_id` field, see [`SDKTaskStartedMessage`](#sdktaskstartedmessage), which defines it and its version requirement.

```typescript theme={null}
type SDKTaskUpdatedMessage = {
  type: "system";
  subtype: "task_updated";
  task_id: string;
  run_id?: string;
  patch: {
    status?: "pending" | "running" | "completed" | "failed" | "killed";
    description?: string;
    end_time?: number;
    total_paused_ms?: number;
    error?: string;
    is_backgrounded?: boolean;
  };
  uuid: UUID;
  session_id: string;
};
```
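
Merging `patch` keeps the fields a message doesn't mention. This is a minimal sketch; `applyTaskUpdate` and `msSinceEnd` are hypothetical helpers.

```typescript theme={null}
// Local task state, using a subset of the patch fields.
type TaskState = {
  status?: "pending" | "running" | "completed" | "failed" | "killed";
  description?: string;
  end_time?: number;
  is_backgrounded?: boolean;
};

// Hypothetical helper: fields in patch overwrite the stored ones, others stay.
function applyTaskUpdate(
  tasks: Map<string, TaskState>,
  message: { task_id: string; patch: TaskState }
): void {
  const previous = tasks.get(message.task_id) ?? {};
  tasks.set(message.task_id, { ...previous, ...message.patch });
}

// end_time is epoch milliseconds, so it subtracts directly from Date.now().
function msSinceEnd(task: TaskState, now = Date.now()): number | undefined {
  return task.end_time === undefined ? undefined : now - task.end_time;
}
```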

### `SDKBackgroundTasksChangedMessage`

Emitted whenever the set of live background tasks changes: a task starts, completes, or is killed; a foreground agent is backgrounded; or a task's `description`, `ambient`, or `parent_task_id` field changes. For the `run_id`, `ambient`, and `parent_task_id` fields on each entry, see [`SDKTaskStartedMessage`](#sdktaskstartedmessage), which defines them and their version requirements.

The `tasks` array is the full live set. Replace any cached set with each payload instead of pairing `task_started` and `task_notification` events, so the next membership change corrects any event you missed.

When a task ends, its [`task_updated`](#sdktaskupdatedmessage) and [`task_notification`](#sdktasknotificationmessage) arrive before the `background_tasks_changed` that drops it from the list. Ordering relative to the per-task events is otherwise unspecified.

Nothing is emitted at startup. Reset to an empty set whenever the session's CLI process starts or restarts and let the next membership change repopulate it.

When you send a repeated `initialize` control request to a running session, such as with [`reinitialize()`](#query-object) after a transport gap, Claude Code follows the response with a snapshot of the current live set, even when it is empty. A reconnecting host therefore learns what is running without waiting for the next membership change. Before Agent SDK v0.3.239, Claude Code sent no snapshot after a repeated `initialize`.

Requires Claude Code v2.1.203 or later.

```typescript theme={null}
type SDKBackgroundTasksChangedMessage = {
  type: "system";
  subtype: "background_tasks_changed";
  tasks: {
    task_id: string;
    run_id?: string;
    task_type: string;
    subagent_type?: string;
    description: string;
    parent_task_id?: string;
    ambient?: boolean;
  }[];
  uuid: UUID;
  session_id: string;
};
```

`subagent_type` names the subagent type on entries whose [`task_type`](#sdktaskstartedmessage) is `"local_agent"`, such as `general-purpose` or a custom subagent's name. The field requires Agent SDK v0.3.293 or later.
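
A cache that follows the replace-and-reset rules could look like this sketch. `LiveTasks` and its methods are hypothetical, and the sketch assumes your application detects CLI process starts and restarts itself.

```typescript theme={null}
// Subset of a tasks entry, redeclared so the sketch runs on its own.
type LiveTask = { task_id: string; description: string; ambient?: boolean };

// Hypothetical cache of the live background task set.
class LiveTasks {
  private tasks = new Map<string, LiveTask>();

  // Each payload is the full set, so replace rather than merge.
  onChanged(payload: LiveTask[]): void {
    this.tasks = new Map(
      payload.map((task): [string, LiveTask] => [task.task_id, task])
    );
  }

  // Assumption: called whenever the CLI process starts or restarts.
  reset(): void {
    this.tasks.clear();
  }

  // Count for an activity indicator, leaving out ambient tasks.
  activeCount(): number {
    return Array.from(this.tasks.values()).filter((task) => !task.ambient).length;
  }
}
```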

### `SDKThinkingTokensMessage`

Emitted while Claude is producing a thinking block, including a redacted one. `estimated_tokens` is a running estimate of the thinking tokens generated so far in the current block, and `estimated_tokens_delta` is the increment carried by this frame. Use these estimates for progress display.

When the model or provider reports a breakdown, the final count for the top-level agent loop is the result message's [`usage.output_tokens_details.thinking_tokens`](#usage), which [doesn't include subagent tokens](/docs/en/agent-sdk/cost-tracking#get-the-total-cost-of-a-query).

Requires Claude Code v2.1.153 or later.

```typescript theme={null}
type SDKThinkingTokensMessage = {
  type: "system";
  subtype: "thinking_tokens";
  estimated_tokens: number;
  estimated_tokens_delta: number;
  user_message_uuid?: string;
  uuid: UUID;
  session_id: string;
};
```
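
One way to use both fields for progress display is to show `estimated_tokens` for the current block and sum the deltas across blocks. This is a minimal sketch; `createThinkingProgress` and the label text are hypothetical, and the summed figure is an estimate rather than a billing count.

```typescript theme={null}
// Trimmed local copy of the fields this sketch reads.
type ThinkingFrame = { estimated_tokens: number; estimated_tokens_delta: number };

// Hypothetical helper: returns a function that turns each frame into a label.
function createThinkingProgress(): (frame: ThinkingFrame) => string {
  let total = 0; // Sum of deltas across every frame seen so far
  return (frame) => {
    total += frame.estimated_tokens_delta;
    return `Thinking: ~${frame.estimated_tokens} tokens in this block, ~${total} overall`;
  };
}
```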

### `SDKSessionStateChangedMessage`

Emitted when Claude Code reports the session's state. To receive these messages, set [`CLAUDE_CODE_EMIT_SESSION_STATE_EVENTS=1`](/docs/en/env-vars#variables). Claude Code can report the same state more than once, so treat each message as the session's current state rather than as a transition.

The `state` field carries one of these values:

* `running`: the session is working.
* `idle`: Claude Code is waiting for your next prompt.
* `requires_action`: the session is blocked on an answer to a request it sent your host, such as a permission prompt.

A turn's `idle` message and its `result` message can arrive in either order. To change whether `idle` waits for background work such as a background subagent or a [workflow](/docs/en/workflows) run, see [`CLAUDE_CODE_BG_TASKS_REPORT_RUNNING`](/docs/en/env-vars#variables).

```typescript theme={null}
type SDKSessionStateChangedMessage = {
  type: "system";
  subtype: "session_state_changed";
  state: "idle" | "running" | "requires_action";
  uuid: UUID;
  session_id: string;
};
```
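
A host that wants to act once a turn has both produced its `result` and gone `idle` has to tolerate either arrival order and repeated states. This is a minimal sketch under that goal; the `TurnTracker` class and its method names are hypothetical.

```typescript theme={null}
type SessionState = "idle" | "running" | "requires_action";

// Hypothetical helper, not an SDK export.
class TurnTracker {
  private state: SessionState | undefined;
  private sawResult = false;

  // Call when you send a prompt, so the previous turn's idle isn't reused.
  startTurn(): void {
    this.state = undefined;
    this.sawResult = false;
  }

  // Store the latest state; receiving the same state twice changes nothing.
  onState(state: SessionState): void {
    this.state = state;
  }

  onResult(): void {
    this.sawResult = true;
  }

  // True once both signals are present, whichever arrived first.
  isSettled(): boolean {
    return this.sawResult && this.state === "idle";
  }
}
```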

### `SDKFilesPersistedEvent`

Emitted when file checkpoints are persisted to disk.

```typescript theme={null}
type SDKFilesPersistedEvent = {
  type: "system";
  subtype: "files_persisted";
  files: { filename: string; file_id: string }[];
  failed: { filename: string; error: string }[];
  processed_at: string;
  uuid: UUID;
  session_id: string;
};
```

### `SDKRateLimitEvent`

Emitted when the session encounters a rate limit. The `status` field distinguishes a rejection (`"rejected"`) from a warning (`"allowed_warning"`).

```typescript theme={null}
type SDKRateLimitEvent = {
  type: "rate_limit_event";
  rate_limit_info: {
    status: "allowed" | "allowed_warning" | "rejected";
    resetsAt?: number;
    utilization?: number;
    errorCode?: "credits_required";
    canUserPurchaseCredits?: boolean;
    hasChargeableSavedPaymentMethod?: boolean;
    overageEnabled?: boolean;
  };
  uuid: UUID;
  session_id: string;
};
```

When `errorCode` is `"credits_required"`, the rejection is from a claude.ai subscription whose included usage is exhausted, and the session cannot continue until the user buys usage credits. `canUserPurchaseCredits` indicates whether the authenticated user can buy credits for the account, and `hasChargeableSavedPaymentMethod` indicates whether a saved payment method is on file. All three fields are absent on rate-limit events that are not credits-required rejections, and they require Claude Code v2.1.181 or later.

On a warning about a plan usage limit, where `status` is `"allowed_warning"`, `overageEnabled` reports whether the account has [usage credits](/docs/en/costs#add-usage-credits-to-your-subscription) turned on. The field requires Claude Code v2.1.295 or later.
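
These fields can be combined into a single user-facing notice. This is a minimal sketch, assuming a host that shows one line of text per event; `describeRateLimit` and its wording are hypothetical.

```typescript theme={null}
// Trimmed local copy of the rate_limit_info fields this sketch reads.
type RateLimitInfo = {
  status: "allowed" | "allowed_warning" | "rejected";
  errorCode?: "credits_required";
  canUserPurchaseCredits?: boolean;
  hasChargeableSavedPaymentMethod?: boolean;
  overageEnabled?: boolean;
};

// Hypothetical helper: returns a notice, or undefined when there is nothing to show.
function describeRateLimit(info: RateLimitInfo): string | undefined {
  // Check credits_required first, since it is the more specific rejection.
  if (info.errorCode === "credits_required") {
    if (!info.canUserPurchaseCredits) {
      return "Usage exhausted. You can't buy credits for this account.";
    }
    return info.hasChargeableSavedPaymentMethod
      ? "Usage exhausted. Buy usage credits to continue."
      : "Usage exhausted. Add a payment method and buy usage credits.";
  }
  if (info.status === "rejected") return "Rate limited.";
  if (info.status === "allowed_warning") {
    return info.overageEnabled
      ? "Usage limit warning. Usage credits are on."
      : "Usage limit warning.";
  }
  return undefined;
}
```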

### `SDKLocalCommandOutputMessage`

Claude Code doesn't emit this message type. When you send a command such as `/context` or `/usage` as a prompt, its output arrives as an [`SDKAssistantMessage`](#sdkassistantmessage).

```typescript theme={null}
type SDKLocalCommandOutputMessage = {
  type: "system";
  subtype: "local_command_output";
  content: string;
  uuid: UUID;
  session_id: string;
};
```

### `SDKCommandsChangedMessage`

Emitted when the set of available commands changes mid-session, such as when Claude Code discovers skills as the agent enters a subdirectory. The `commands` array is the full updated list, so replace any cached command list with this payload. Calling [`supportedCommands()`](#query-object) after this message returns the same updated list, because the method tracks the latest push; this requires Agent SDK v0.3.216 or later. In earlier SDK versions, `supportedCommands()` returns the snapshot captured at initialization and never reflects mid-session changes.

Claude Code also emits this message when an MCP server's [prompts](/docs/en/mcp#use-mcp-prompts-as-commands) join or leave the list, for example when a server finishes connecting after the session starts. This requires Claude Code v2.1.281 or later.

```typescript theme={null}
type SDKCommandsChangedMessage = {
  type: "system";
  subtype: "commands_changed";
  commands: SlashCommand[];
  uuid: UUID;
  session_id: string;
};
```
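
The message carries the full list rather than a delta, so a host that wants to highlight what changed has to compare the lists itself. This is a minimal sketch, assuming each command is identified by a `name` string; `applyCommandsChanged` is hypothetical.

```typescript theme={null}
// Assumption: commands are identified by a unique name.
type Command = { name: string };

// Hypothetical helper: returns the new list plus the names that joined or left.
function applyCommandsChanged(cached: Command[], incoming: Command[]) {
  const before = new Set(cached.map((command) => command.name));
  const after = new Set(incoming.map((command) => command.name));
  return {
    commands: incoming, // Replaces the cache outright
    added: incoming.map((command) => command.name).filter((name) => !before.has(name)),
    removed: cached.map((command) => command.name).filter((name) => !after.has(name))
  };
}
```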

### `SDKPromptSuggestionMessage`

Emitted after a turn when [`promptSuggestions`](#options) is enabled and Claude Code generated a suggestion for that turn. Contains the predicted next user prompt. For the turns that get none, see [When Claude Code skips suggestions](/docs/en/interactive-mode#when-claude-code-skips-suggestions).

```typescript theme={null}
type SDKPromptSuggestionMessage = {
  type: "prompt_suggestion";
  suggestion: string;
  uuid: UUID;
  session_id: string;
};
```

### `SDKConversationResetMessage`

Emitted when the session's conversation is replaced without ending the session. In a `query()` call, only `/clear` and its aliases produce this message. Mount an empty transcript under `new_conversation_id` and discard any cached session title.

```typescript theme={null}
type SDKConversationResetMessage = {
  type: "conversation_reset";
  new_conversation_id: UUID;
  uuid: UUID;
  session_id: string;
  trigger?: "clear" | "plan_mode_exit" | "fresh_session" | "onboarding";
  user_message_uuid?: string;
  timestamp?: string;
};
```

The optional fields describe the reset:

* `trigger`: what discarded the conversation. Reset your transcript on every `conversation_reset` message, including one where this field is absent or carries a value you don't recognize.
* `user_message_uuid`: the `uuid` of the user message that carried the `/clear`. Use it to match the reset to that message.
* `timestamp`: when the reset happened, as an ISO 8601 string in UTC. Use it for display, not for ordering messages.

The `trigger`, `user_message_uuid`, and `timestamp` fields require Claude Code v2.1.281 or later.
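
A reset handler can ignore `trigger` when deciding whether to clear state. This is a minimal sketch, assuming a simple host view model; the `ChatView` type and `applyReset` function are hypothetical.

```typescript theme={null}
// Trimmed local copy; trigger is widened to string to cover unrecognized values.
type ConversationReset = {
  new_conversation_id: string;
  trigger?: string;
  user_message_uuid?: string;
};

// Hypothetical host state.
type ChatView = {
  conversationId: string;
  transcript: string[];
  title: string | undefined;
  clearedBy: string | undefined;
};

// Resets unconditionally, whatever trigger holds.
function applyReset(message: ConversationReset): ChatView {
  return {
    conversationId: message.new_conversation_id,
    transcript: [],
    title: undefined, // Discard the cached session title
    clearedBy: message.user_message_uuid // Undefined when the field is absent
  };
}
```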

The SDK's published typings declare `SDKConversationResetMessage` in Claude Code v2.1.203 and later. Before v2.1.203, `SDKMessage` referenced the type without declaring it, so narrowing on `type === "conversation_reset"` failed to typecheck when `skipLibCheck` was disabled.

### `BUILTIN_TOOL_NAMES` and `LEGACY_TOOL_NAME_ALIASES`

Use these two constants to check tool names that your application's users enter. Both spell each name the way you write it in permission rules, hook matchers, and the `tools` and `disallowedTools` options. Import them from `@anthropic-ai/claude-agent-sdk` or from `@anthropic-ai/claude-agent-sdk/core`. They require Agent SDK v0.3.301 or later and are alpha.

The SDK's type declarations give `BUILTIN_TOOL_NAMES` a readonly tuple type and `LEGACY_TOOL_NAME_ALIASES` a string-to-string record type:

```typescript theme={null}
const BUILTIN_TOOL_NAMES: readonly ["Agent", /* ...more names... */ "Write"];
const LEGACY_TOOL_NAME_ALIASES: Readonly<Record<string, string>>;
```

* **`BUILTIN_TOOL_NAMES`**: names of Claude Code's built-in tools in alphabetical order, such as `Agent`, `Bash`, and `Read`. MCP tool names aren't included. Because the type is a tuple of string literals, `(typeof BUILTIN_TOOL_NAMES)[number]` gives you a union type of the names.
* **`LEGACY_TOOL_NAME_ALIASES`**: earlier tool names that permission rules, hook matchers, and the `tools` and `disallowedTools` options still accept. Each key is an earlier name and its value is the current one: for example, `Task` maps to `Agent`, and `KillShell` and `KillBash` map to `TaskStop`.

You can confirm a name with either of two tests: `BUILTIN_TOOL_NAMES` includes it, or `Object.hasOwn(LEGACY_TOOL_NAME_ALIASES, name)` returns `true`. A name that fails both can still be valid, because `BUILTIN_TOOL_NAMES` leaves out MCP tools and some built-in tools. If you build a deny list from `BUILTIN_TOOL_NAMES`, Claude can still use the tools the constant leaves out. To deny every tool, set [`disallowedTools: ["*"]`](/docs/en/agent-sdk/permissions#allow-and-deny-rules) instead.
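
The two tests lead to three outcomes, since failing both doesn't make a name invalid. This is a minimal sketch that uses abbreviated local stand-ins for the two constants so it runs without the SDK; in an application, import the real ones. `classifyToolName` is hypothetical.

```typescript theme={null}
// Abbreviated stand-ins; import the real constants from the SDK instead.
const BUILTIN_TOOL_NAMES = ["Agent", "Bash", "Read", "TodoWrite", "Write"] as const;
const LEGACY_TOOL_NAME_ALIASES: Readonly<Record<string, string>> = {
  Task: "Agent",
  KillShell: "TaskStop",
  KillBash: "TaskStop"
};

// Hypothetical helper: "unverified" means not confirmed, not invalid.
function classifyToolName(name: string): "builtin" | "legacy" | "unverified" {
  // Widen the tuple so includes() accepts an arbitrary string.
  if ((BUILTIN_TOOL_NAMES as readonly string[]).includes(name)) return "builtin";
  // Own-property check, equivalent to Object.hasOwn; rejects names like "constructor".
  if (Object.prototype.hasOwnProperty.call(LEGACY_TOOL_NAME_ALIASES, name)) return "legacy";
  return "unverified";
}
```

Showing a warning for `"unverified"` rather than rejecting the input keeps MCP tool names usable.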

Finding a name in `BUILTIN_TOOL_NAMES` doesn't tell you the session has that tool: `TodoWrite` is listed even though it's [disabled by default](/docs/en/tools-reference). To see which tools a session has, read the `tools` array of its [`SDKSystemMessage`](#sdksystemmessage). That array includes MCP tools and lists the Agent tool as `Task`, so map each name through `LEGACY_TOOL_NAME_ALIASES` before comparing it with `BUILTIN_TOOL_NAMES`.
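
To check a name against the session's own list, map both sides to current names first. This is a minimal sketch with an abbreviated local stand-in for the alias table; `currentName` and `sessionHasTool` are hypothetical.

```typescript theme={null}
// Abbreviated stand-in for LEGACY_TOOL_NAME_ALIASES; import the real one instead.
const ALIASES: Readonly<Record<string, string>> = {
  Task: "Agent",
  KillShell: "TaskStop",
  KillBash: "TaskStop"
};

// Hypothetical helper: maps an earlier name to its current one, else returns it unchanged.
function currentName(name: string): string {
  return Object.prototype.hasOwnProperty.call(ALIASES, name) ? ALIASES[name] : name;
}

// Hypothetical helper: sessionTools is the tools array from SDKSystemMessage.
function sessionHasTool(sessionTools: string[], name: string): boolean {
  const wanted = currentName(name);
  return sessionTools.some((tool) => currentName(tool) === wanted);
}
```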

### `AbortError`

Custom error class for abort operations.

```typescript theme={null}
class AbortError extends Error {}
```

`AbortError` is the only error class in the SDK's typed API. Other failures, such as the Claude Code process exiting or failing to launch, reject the message iteration with errors that carry no SDK class to match on. [Troubleshooting](/docs/en/agent-sdk/troubleshooting) keys those errors by message, with the cause and fix for each.
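
In practice, a `catch` block can match aborts by class and everything else by message. This is a minimal sketch that declares a local stand-in for `AbortError` so it runs without the SDK; `classifyFailure` is hypothetical.

```typescript theme={null}
// Local stand-in; use the SDK's own class so instanceof matches its errors.
class AbortError extends Error {}

type Failure = { kind: "aborted" } | { kind: "failed"; message: string };

// Hypothetical helper for the catch block around your message loop.
function classifyFailure(error: unknown): Failure {
  if (error instanceof AbortError) return { kind: "aborted" };
  // No SDK class to match on, so keep the message for lookup or logging.
  const message = error instanceof Error ? error.message : String(error);
  return { kind: "failed", message };
}
```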

## Sandbox Configuration

### `SandboxSettings`

Configuration for sandbox behavior. Use it to enable command sandboxing and set network and filesystem restrictions programmatically.

```typescript theme={null}
type SandboxSettings = {
  enabled?: boolean;
  failIfUnavailable?: boolean;
  autoAllowBashIfSandboxed?: boolean;
  excludedCommands?: string[];
  allowUnsandboxedCommands?: boolean;
  network?: SandboxNetworkConfig;
  filesystem?: SandboxFilesystemConfig;
  ignoreViolations?: Record<string, string[]>;
  enableWeakerNestedSandbox?: boolean;
  allowNestedUserNamespaces?: boolean;
  ripgrep?: { command: string; args?: string[] };
};
```

| Property | Type | Default | Description |
| :- | :- | :- | :- |
| `enabled` | `boolean` | `false` | Enable sandbox mode for command execution |
| `failIfUnavailable` | `boolean` | `true` | Stop at startup if `enabled` is `true` but the sandbox fails its [startup check](/docs/en/settings-reference#sandbox-failifunavailable). Set `false` to fall back to unsandboxed execution with a warning on stderr |
| [`autoAllowBashIfSandboxed`](/docs/en/settings-reference#sandbox-autoallowbashifsandboxed) | `boolean` | `false` | Auto-approve Bash commands when sandbox is enabled. The `false` default requires Agent SDK v0.3.324 or later |
| `excludedCommands` | `string[]` | `[]` | Commands that bypass sandbox restrictions, such as `['docker *']`. These run unsandboxed automatically without model involvement; [`sandbox.excludedCommands`](/docs/en/settings-reference#sandbox-excludedcommands) covers when an entry applies |
| `allowUnsandboxedCommands` | `boolean` | `true` | Allow the model to request running commands outside the sandbox. When `true`, the model can set `dangerouslyDisableSandbox` in tool input, which falls back to the [permissions system](#permissions-fallback-for-unsandboxed-commands) |
| `network` | [`SandboxNetworkConfig`](#sandboxnetworkconfig) | `undefined` | Network-specific sandbox configuration |
| `filesystem` | [`SandboxFilesystemConfig`](#sandboxfilesystemconfig) | `undefined` | Filesystem-specific sandbox configuration for read/write restrictions |
| `ignoreViolations` | `Record<string, string[]>` | `undefined` | Violations to leave out of the sandbox's violation report. Each key matches part of a command, or `*` for every command, and each value lists text to match in a violation line: `{ "*": ["/etc/hosts"] }` hides violations that mention `/etc/hosts`. See [`sandbox.ignoreViolations`](/docs/en/settings-reference#sandbox-ignoreviolations) |
| `enableWeakerNestedSandbox` | `boolean` | `false` | Enable a weaker nested sandbox for compatibility |
| `allowNestedUserNamespaces` | `boolean` | `false` | Let sandboxed commands on Linux and WSL2 create user namespaces. Before you set it to `true`, read [`sandbox.allowNestedUserNamespaces`](/docs/en/settings-reference#sandbox-allownestedusernamespaces), which covers the tools that need it and how it loosens Bash sandboxing. Requires Claude Code v2.1.305 or later |
| `ripgrep` | `{ command: string; args?: string[] }` | `undefined` | Custom ripgrep binary configuration for sandbox environments |
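
The `ignoreViolations` rule can be modeled as two checks: one on the command and one on the violation line. This is a minimal sketch, assuming plain substring matching for both; it illustrates the description in the table and may differ from Claude Code's own matcher. `isViolationIgnored` is hypothetical.

```typescript theme={null}
// Hypothetical model of ignoreViolations; assumes substring matching.
function isViolationIgnored(
  rules: Record<string, string[]>,
  command: string,
  violationLine: string
): boolean {
  return Object.entries(rules).some(([key, texts]) => {
    // "*" applies to every command; any other key must appear in the command.
    const keyApplies = key === "*" || command.includes(key);
    return keyApplies && texts.some((text) => violationLine.includes(text));
  });
}
```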

> [!NOTE]
>
> The sandbox depends on platform support. On Linux, it also needs tools like `bubblewrap` and `socat`.
>
> When an enabled sandbox fails its [startup check](/docs/en/settings-reference#sandbox-failifunavailable), `query()` reports a `result` message with these fields:
>
> * **`subtype`**: `"error_during_execution"`
> * **`errors`**: the reason
>
> A single-message `query()` call [throws after yielding the error result](/docs/en/agent-sdk/agent-loop#handle-the-result), so wrap the loop in a `try` block to continue past the failure.
>
> To run unsandboxed instead, set `failIfUnavailable: false`.

#### Example usage

```typescript theme={null}
import { query } from "@anthropic-ai/claude-agent-sdk";

try {
  for await (const message of query({
    prompt: "Build and test my project",
    options: {
      sandbox: {
        enabled: true,
        autoAllowBashIfSandboxed: true,
        network: {
          allowLocalBinding: true
        }
      }
    }
  })) {
    if ("result" in message) console.log(message.result);
  }
} catch (error) {
  // A single-shot query() throws after yielding an error result,
  // such as when the sandbox can't start (failIfUnavailable defaults to true).
  console.log(`Session ended with an error: ${error}`);
}
```

> [!WARNING]
>
> **Unix socket security:** The `allowUnixSockets` option can grant access to system services that reach outside the sandbox. For example, allowing `/var/run/docker.sock` effectively grants full host system access through the Docker API, bypassing sandbox isolation. Allow only the Unix sockets you strictly need, and understand the security implications of each.

### `SandboxNetworkConfig`

Network-specific configuration for sandbox mode. These settings apply to sandboxed Bash commands when `enabled` is `true` in the parent [`SandboxSettings`](#sandboxsettings). They do not restrict the WebFetch tool, which uses [permission rules](/docs/en/permissions#webfetch) instead.

```typescript theme={null}
type SandboxNetworkConfig = {
  allowedDomains?: string[];
  deniedDomains?: string[];
  strictAllowlist?: boolean;
  allowManagedDomainsOnly?: boolean;
  allowLocalBinding?: boolean;
  allowUnixSockets?: string[];
  allowAllUnixSockets?: boolean;
  httpProxyPort?: number;
  socksProxyPort?: number;
};
```

| Property | Type | Default | Description |
| :- | :- | :- | :- |
| `allowedDomains` | `string[]` | `[]` | Domain names that sandboxed processes can access [without approval](/docs/en/sandbox-reference#hosts-outside-your-allowed-domains) |
| `deniedDomains` | `string[]` | `[]` | Domain names that sandboxed processes cannot access. Takes precedence over `allowedDomains` |
| `strictAllowlist` | `boolean` | `false` | Deny sandboxed commands access to hosts outside the [network allowlist](/docs/en/sandbox-setup#network-isolation) instead of prompting. In-process tools such as WebFetch aren't gated by it. Only honored from user, managed, or CLI `--settings` settings; project settings are ignored. Requires Claude Code v2.1.219 or later |
| `allowManagedDomainsOnly` | `boolean` | `false` | Managed-settings only. When set in [managed settings](/docs/en/managed-settings), only `allowedDomains` entries and `WebFetch(domain:...)` allow rules from managed settings are honored, and allow entries from user, project, or local settings are ignored. From the SDK, pass it through the [`managedSettings`](#options) option |
| `allowLocalBinding` | `boolean` | `false` | On macOS, allow processes such as dev servers to listen on ports and connect to localhost |
| `allowUnixSockets` | `string[]` | `[]` | macOS only: Unix socket paths that processes can access, such as the Docker socket |
| `allowAllUnixSockets` | `boolean` | `false` | Allow access to all Unix sockets, and on Linux to VM sockets (`AF_VSOCK`) |
| `httpProxyPort` | `number` | `undefined` | HTTP proxy port for network requests |
| `socksProxyPort` | `number` | `undefined` | SOCKS proxy port for network requests |
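
The precedence among `deniedDomains`, `allowedDomains`, and `strictAllowlist` can be sketched as an ordered check. This is a simplified model that reads only these three fields; it is not the proxy's implementation, and `decideHost` and `matches` are hypothetical.

```typescript theme={null}
// Trimmed local copy of the fields this sketch reads.
type DomainRules = {
  allowedDomains?: string[];
  deniedDomains?: string[];
  strictAllowlist?: boolean;
};

// Hypothetical model; entries can be patterns such as "*.npmjs.org", so matching is passed in.
function decideHost(
  rules: DomainRules,
  host: string,
  matches: (entry: string, host: string) => boolean
): "deny" | "allow" | "permission-mode" {
  // deniedDomains takes precedence, so check it first.
  if (rules.deniedDomains?.some((entry) => matches(entry, host))) return "deny";
  if (rules.allowedDomains?.some((entry) => matches(entry, host))) return "allow";
  // Unlisted hosts are denied in strict mode; otherwise the permission mode allows, asks, or refuses.
  return rules.strictAllowlist ? "deny" : "permission-mode";
}
```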

> [!NOTE]
>
> The built-in sandbox proxy enforces `allowedDomains` based on the requested hostname. By default, the proxy doesn't terminate or inspect TLS traffic, so techniques such as [domain fronting](https://en.wikipedia.org/wiki/Domain_fronting) can potentially bypass `allowedDomains`. See [Sandboxing security limitations](/docs/en/sandbox-reference#sandbox-network-proxy) for details and [Secure deployment](/docs/en/agent-sdk/secure-deployment#traffic-forwarding) for configuring a TLS-terminating proxy.

### `SandboxFilesystemConfig`

Filesystem-specific configuration for sandbox mode.

```typescript theme={null}
type SandboxFilesystemConfig = {
  allowWrite?: string[];
  denyWrite?: string[];
  denyRead?: string[];
  allowRead?: string[];
};
```

| Property | Type | Default | Description |
| :- | :- | :- | :- |
| `allowWrite` | `string[]` | `[]` | File path patterns to allow write access to |
| `denyWrite` | `string[]` | `[]` | File path patterns to deny write access to. To block sandboxed writes to a file in the session's working directory, list its absolute path |
| `denyRead` | `string[]` | `[]` | File path patterns to deny read access to |
| [`allowRead`](/docs/en/settings-reference#sandbox-filesystem-allowread) | `string[]` | `[]` | File path patterns to re-open for reading inside a `denyRead` path. If you set `denyRead` in the `sandbox` option, set `allowRead` in the same option |
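
The two placement rules in the table, absolute paths for `denyWrite` in the working directory and `allowRead` alongside its `denyRead`, can be combined in one object. This is a minimal sketch, assuming POSIX paths; `buildFilesystemConfig` and the file and directory names are hypothetical.

```typescript theme={null}
// Local copy of the type so the sketch runs on its own.
type FilesystemConfig = {
  allowWrite?: string[];
  denyWrite?: string[];
  denyRead?: string[];
  allowRead?: string[];
};

// Hypothetical helper; assumes POSIX paths with no trailing slash.
function buildFilesystemConfig(projectDir: string): FilesystemConfig {
  if (!projectDir.startsWith("/")) throw new Error("projectDir must be absolute");
  return {
    denyWrite: [`${projectDir}/package-lock.json`], // Absolute path in the working directory
    denyRead: [`${projectDir}/secrets`],
    allowRead: [`${projectDir}/secrets/public`] // Re-opened inside the denyRead path
  };
}
```

Pass the result as the `filesystem` property of the `sandbox` option.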

### Permissions Fallback for Unsandboxed Commands

When the `allowUnsandboxedCommands` option is enabled, the model can request to run commands outside the sandbox by setting `dangerouslyDisableSandbox: true` in the tool input. Claude Code [evaluates permissions](/docs/en/agent-sdk/permissions#how-permissions-are-evaluated) for these requests, and some skip your `canUseTool` handler. For example, Claude Code skips the handler when an [allow rule like `Bash(curl *)`](/docs/en/sandbox-setup#the-unsandboxed-retry-escape-hatch) approves the command.

By contrast, your `excludedCommands` entries take a call out of the sandbox with no model involvement; [`sandbox.excludedCommands`](/docs/en/settings-reference#sandbox-excludedcommands) covers when an entry applies.

This example's handler denies the unsandboxed Bash requests it receives unless your `isCommandAuthorized` function approves them:

```typescript theme={null}
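import { query } from "@anthropic-ai/claude-agent-sdk";

// Hypothetical placeholder policy: an exact-match allowlist. Replace it with your own.
const AUTHORIZED_COMMANDS = new Set(["npm run deploy"]);

function isCommandAuthorized(command: unknown): boolean {
  return typeof command === "string" && AUTHORIZED_COMMANDS.has(command);
}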

for await (const message of query({
  prompt: "Deploy my application",
  options: {
    sandbox: {
      enabled: true,
      allowUnsandboxedCommands: true // Model can request unsandboxed execution
    },
    permissionMode: "default",
    canUseTool: async (tool, input) => {
      // Check if the model is requesting to bypass the sandbox
      if (tool === "Bash" && input.dangerouslyDisableSandbox) {
        // The model is requesting to run this command outside the sandbox
        console.log(`Unsandboxed command requested: ${input.command}`);

        if (isCommandAuthorized(input.command)) {
          return { behavior: "allow" as const, updatedInput: input };
        }
        return {
          behavior: "deny" as const,
          message: "Command not authorized for unsandboxed execution"
        };
      }
      // Allow every other request that reaches this handler
      return { behavior: "allow" as const, updatedInput: input };
    }
  }
})) {
  if ("result" in message) console.log(message.result);
}
```

> [!WARNING]
>
> Commands running with `dangerouslyDisableSandbox: true` have full system access. Ensure your `canUseTool` handler validates these requests carefully.
>
> If `permissionMode` is set to `bypassPermissions` and `allowUnsandboxedCommands` is enabled, the model can autonomously execute commands outside the sandbox without approval prompts, apart from the [actions no mode auto-approves](/docs/en/permission-modes#actions-no-mode-auto-approves). This combination effectively allows the model to escape sandbox isolation silently.

## See also

* [SDK overview](/docs/en/agent-sdk/overview) - General SDK concepts
* [Python SDK reference](/docs/en/agent-sdk/python) - Python SDK documentation
* [CLI reference](/docs/en/cli-reference) - Command-line interface
* [Common workflows](/docs/en/common-workflows) - Step-by-step guides