# TypeScript SDK V2 session API (removed)
Source: https://code.claude.com/docs/en/agent-sdk/typescript-v2-preview

Reference for the removed V2 TypeScript Agent SDK session API, with session-based send/stream patterns for multi-turn conversations.

> [!WARNING]
>
> The V2 session API is no longer supported. TypeScript Agent SDK 0.3.142 removes `unstable_v2_createSession`, `unstable_v2_resumeSession`, `unstable_v2_prompt`, and the `SDKSession` and `SDKSessionOptions` types.
>
> To migrate, use the [`query()` API](/docs/en/agent-sdk/typescript#query) and the [session options](/docs/en/agent-sdk/sessions) it accepts. Pass an `AsyncIterable<SDKUserMessage>` for multi-turn conversations, or `options.resume` to continue a saved session. This page is kept for reference if you maintain code on Agent SDK 0.2.x or earlier.

V2 was an experimental session API that removed the need to write input generators and coordinate when they `yield`. Instead of managing generator state across turns, you ran each turn as a separate `send()`/`stream()` cycle. On this page, V1 refers to the `query()` API. The V2 surface came down to creating a session, sending a message, and streaming the response:

* `unstable_v2_createSession()` / `unstable_v2_resumeSession()`: Start or continue a conversation
* `session.send()`: Send a message
* `session.stream()`: Get the response
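
The cycle above can be sketched without the SDK, which shows how ordinary control flow fits between turns. This is a minimal sketch: `TurnMessage`, `TurnSession`, `createScriptedSession`, `runTurn`, and `askForNumber` are hypothetical stand-ins with simplified shapes, not SDK exports.

```typescript
// Hypothetical, simplified stand-ins for the SDK's message and session types
type TurnMessage = { type: "assistant"; text: string } | { type: "result" };

interface TurnSession {
  send(message: string): Promise<void>;
  stream(): AsyncGenerator<TurnMessage, void>;
}

// Hypothetical fake session: records sent messages and replays scripted replies
function createScriptedSession(replies: string[], sentLog: string[]): TurnSession {
  let next = 0;
  return {
    async send(message: string): Promise<void> {
      sentLog.push(message);
    },
    async *stream(): AsyncGenerator<TurnMessage, void> {
      yield { type: "assistant", text: replies[next++] ?? "" };
      yield { type: "result" };
    }
  };
}

// One turn: send the message, then read the stream to the end
async function runTurn(session: TurnSession, message: string): Promise<string> {
  await session.send(message);
  let text = "";
  for await (const msg of session.stream()) {
    if (msg.type === "assistant") text += msg.text;
  }
  return text;
}

// Logic between turns: send a follow-up only if the first reply is not a bare number
async function askForNumber(session: TurnSession): Promise<number> {
  let reply = await runTurn(session, "What is 5 + 3?");
  if (!/^\d+$/.test(reply.trim())) {
    reply = await runTurn(session, "Reply with the number only.");
  }
  return Number(reply.trim());
}

const sentMessages: string[] = [];
askForNumber(createScriptedSession(["The sum is 8.", "8"], sentMessages)).then((n) =>
  console.log(n, sentMessages.length) // prints: 8 2
);
```

The follow-up is a plain `if` statement, with no generator state to suspend or resume.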

## Installation

Agent SDK 0.2.x is the last release line that includes the V2 interface. The package version jumped from 0.2.x directly to 0.3.142, so the removal version above and the install pin below describe the same boundary. To install the last V2-compatible release, pin the major and minor version:

```bash theme={null}
npm install @anthropic-ai/claude-agent-sdk@0.2
```
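
If you want a build or startup check that catches an accidental upgrade, you can compare the installed version against the removal boundary. This is a minimal sketch that assumes plain `major.minor.patch` version strings with no prerelease suffix. `isV2Removed` is a hypothetical helper, and the sample versions other than 0.3.142 are illustrative.

```typescript
// First SDK version without the V2 session API
const V2_REMOVED_IN = [0, 3, 142];

// Hypothetical helper. Assumes a plain "major.minor.patch" string.
function isV2Removed(version: string): boolean {
  const match = /^(\d+)\.(\d+)\.(\d+)$/.exec(version);
  if (!match) throw new Error(`Unsupported version format: ${version}`);
  const parts = match.slice(1).map(Number);

  // Compare numerically from major to patch; the first difference decides
  for (let i = 0; i < V2_REMOVED_IN.length; i++) {
    if (parts[i] !== V2_REMOVED_IN[i]) return parts[i] > V2_REMOVED_IN[i];
  }
  return true; // exactly 0.3.142
}

console.log(isV2Removed("0.2.9")); // false
console.log(isV2Removed("0.3.142")); // true
```

The comparison is numeric because a string comparison would sort `0.10.0` before `0.3.142`.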

> [!NOTE]
>
> The SDK bundles a native Claude Code binary for your platform as an optional dependency, so most setups don't need a separate Claude Code installation. See the [quickstart's install note](/docs/en/agent-sdk/quickstart) for the cases that do.

## Quick start

### One-shot prompt

For simple single-turn queries where you don't need to maintain a session, use `unstable_v2_prompt()`. This example sends a math question and logs the answer:

```typescript theme={null}
import { unstable_v2_prompt } from "@anthropic-ai/claude-agent-sdk";

const result = await unstable_v2_prompt("What is 2 + 2?", {
  model: "claude-opus-4-7"
});
if (result.subtype === "success") {
  console.log(result.result);
}
```

<details>
  <summary>See the same operation in V1</summary>

  ```typescript theme={null}
  import { query } from "@anthropic-ai/claude-agent-sdk";

  const q = query({
    prompt: "What is 2 + 2?",
    options: { model: "claude-opus-4-7" }
  });

  for await (const msg of q) {
    if (msg.type === "result" && msg.subtype === "success") {
      console.log(msg.result);
    }
  }
  ```
</details>
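
When migrating, you can recover the promise-returning shape of `unstable_v2_prompt()` by reading the V1 message stream to the end and keeping its result message. This is a minimal sketch: `collectResult` and `fakeQueryStream` are hypothetical, and the message types are simplified stand-ins for `SDKMessage` and `SDKResultMessage`.

```typescript
// Hypothetical, simplified stand-ins for SDKResultMessage and SDKMessage
type ResultMessage = { type: "result"; subtype: "success"; result: string };
type StreamMessage = { type: "assistant" } | ResultMessage;

// Hypothetical helper: consume the whole stream and return the last result message
async function collectResult(messages: AsyncIterable<StreamMessage>): Promise<ResultMessage> {
  let result: ResultMessage | undefined;
  for await (const msg of messages) {
    if (msg.type === "result") result = msg;
  }
  if (!result) throw new Error("Stream ended without a result message");
  return result;
}

// Hypothetical stand-in for the stream that query() returns
async function* fakeQueryStream(): AsyncGenerator<StreamMessage, void> {
  yield { type: "assistant" };
  yield { type: "result", subtype: "success", result: "4" };
}

collectResult(fakeQueryStream()).then((result) => {
  if (result.subtype === "success") console.log(result.result); // prints: 4
});
```

With the SDK's own types swapped in, you would pass the return value of `query({ prompt, options })` where the sketch passes `fakeQueryStream()`.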

### Basic session

For interactions beyond a single prompt, create a session. V2 separates sending and streaming into distinct steps:

* `send()` dispatches your message
* `stream()` yields the response messages as they arrive

This separation makes it easier to add logic between turns, such as processing a response before sending a follow-up.

The example below creates a session, sends "Hello!" to Claude, and prints the text response. It uses [`await using`](https://www.typescriptlang.org/docs/handbook/release-notes/typescript-5-2.html#using-declarations-and-explicit-resource-management) (TypeScript 5.2+) to close the session automatically when the enclosing scope exits. You can also call `session.close()` manually.

```typescript theme={null}
import { unstable_v2_createSession } from "@anthropic-ai/claude-agent-sdk";

await using session = unstable_v2_createSession({
  model: "claude-opus-4-7"
});

await session.send("Hello!");
for await (const msg of session.stream()) {
  // Filter for assistant messages to get human-readable output
  if (msg.type === "assistant") {
    const text = msg.message.content
      .filter((block) => block.type === "text")
      .map((block) => block.text)
      .join("");
    console.log(text);
  }
}
```

<details>
  <summary>See the same operation in V1</summary>

  In V1, a single `query()` call takes the input and returns an async generator of output messages. For a basic prompt this looks similar to V2, but adding multi-turn logic requires restructuring the code to supply input through an async iterable.

  ```typescript theme={null}
  import { query } from "@anthropic-ai/claude-agent-sdk";

  const q = query({
    prompt: "Hello!",
    options: { model: "claude-opus-4-7" }
  });

  for await (const msg of q) {
    if (msg.type === "assistant") {
      const text = msg.message.content
        .filter((block) => block.type === "text")
        .map((block) => block.text)
        .join("");
      console.log(text);
    }
  }
  ```
</details>
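
The `.filter(...).map(...)` chain in these examples relies on TypeScript narrowing the array after `filter`, which the compiler infers from an inline callback starting in TypeScript 5.5. On earlier versions, an explicit type guard does the same job. This is a minimal sketch: `TextBlock`, `ContentBlock`, `isTextBlock`, and `joinText` are hypothetical, and the block types are simplified stand-ins for the SDK's content blocks.

```typescript
// Hypothetical, simplified stand-ins for assistant content blocks
type TextBlock = { type: "text"; text: string };
type ContentBlock = TextBlock | { type: "tool_use"; name: string };

// Explicit type guard so filter() returns TextBlock[] on any TypeScript version
function isTextBlock(block: ContentBlock): block is TextBlock {
  return block.type === "text";
}

// Concatenate the text blocks in order and skip every other block type
function joinText(content: ContentBlock[]): string {
  return content
    .filter(isTextBlock)
    .map((block) => block.text)
    .join("");
}

console.log(
  joinText([
    { type: "text", text: "Hello" },
    { type: "tool_use", name: "example_tool" },
    { type: "text", text: " there!" }
  ])
); // prints: Hello there!
```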

### Multi-turn conversation

Sessions persist context across multiple exchanges. To continue a conversation, call `send()` again on the same session. Claude remembers the previous turns.

This example asks a math question, then asks a follow-up that references the previous answer:

```typescript theme={null}
import { unstable_v2_createSession } from "@anthropic-ai/claude-agent-sdk";

await using session = unstable_v2_createSession({
  model: "claude-opus-4-7"
});

// Turn 1
await session.send("What is 5 + 3?");
for await (const msg of session.stream()) {
  // Filter for assistant messages to get human-readable output
  if (msg.type === "assistant") {
    const text = msg.message.content
      .filter((block) => block.type === "text")
      .map((block) => block.text)
      .join("");
    console.log(text);
  }
}

// Turn 2
await session.send("Multiply that by 2");
for await (const msg of session.stream()) {
  if (msg.type === "assistant") {
    const text = msg.message.content
      .filter((block) => block.type === "text")
      .map((block) => block.text)
      .join("");
    console.log(text);
  }
}
```

<details>
  <summary>See the same operation in V1</summary>

  ```typescript theme={null}
  import { query } from "@anthropic-ai/claude-agent-sdk";

  // Must create an async iterable to feed messages
  async function* createInputStream() {
    yield {
      type: "user",
      session_id: "",
      message: { role: "user", content: [{ type: "text", text: "What is 5 + 3?" }] },
      parent_tool_use_id: null
    };
    // Must coordinate when to yield next message
    yield {
      type: "user",
      session_id: "",
      message: { role: "user", content: [{ type: "text", text: "Multiply by 2" }] },
      parent_tool_use_id: null
    };
  }

  const q = query({
    prompt: createInputStream(),
    options: { model: "claude-opus-4-7" }
  });

  for await (const msg of q) {
    if (msg.type === "assistant") {
      const text = msg.message.content
        .filter((block) => block.type === "text")
        .map((block) => block.text)
        .join("");
      console.log(text);
    }
  }
  ```
</details>
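
One way to coordinate turns in V1 is a push-based queue: the queue is the async iterable passed as the prompt, and you push the next message only after the current turn finishes. This is a minimal sketch that assumes one `result` message marks the end of each turn. `InputQueue`, `fakeQuery`, `converse`, and the `Reply` type are hypothetical, and plain strings stand in for `SDKUserMessage` objects.

```typescript
// Hypothetical single-consumer queue exposed as an async iterable
class InputQueue<T> implements AsyncIterable<T> {
  private items: T[] = [];
  private wake: (() => void) | undefined;
  private closed = false;

  push(item: T): void {
    if (this.closed) throw new Error("Queue is closed");
    this.items.push(item);
    this.wake?.(); // release the consumer if it is waiting
  }

  close(): void {
    this.closed = true;
    this.wake?.();
  }

  async *[Symbol.asyncIterator](): AsyncGenerator<T, void> {
    while (true) {
      while (this.items.length > 0) yield this.items.shift() as T;
      if (this.closed) return;
      // Nothing queued yet: wait for the next push() or close()
      await new Promise<void>((resolve) => {
        this.wake = resolve;
      });
      this.wake = undefined;
    }
  }
}

type Reply = { type: "assistant"; text: string } | { type: "result" };

// Hypothetical stand-in for query(): echoes each input, then ends the turn
async function* fakeQuery(input: AsyncIterable<string>): AsyncGenerator<Reply, void> {
  for await (const text of input) {
    yield { type: "assistant", text: `echo: ${text}` };
    yield { type: "result" };
  }
}

async function converse(prompts: string[]): Promise<string[]> {
  const input = new InputQueue<string>();
  const pending = [...prompts];
  const replies: string[] = [];

  // Queue the next prompt, or close the input when none remain
  const advance = (): void => {
    const next = pending.shift();
    if (next === undefined) input.close();
    else input.push(next);
  };

  advance();
  for await (const msg of fakeQuery(input)) {
    if (msg.type === "assistant") replies.push(msg.text);
    // Assumption: a result message ends the turn, so the follow-up is safe to send
    if (msg.type === "result") advance();
  }
  return replies;
}

converse(["What is 5 + 3?", "Multiply that by 2"]).then((replies) =>
  console.log(replies.join(" | ")) // prints: echo: What is 5 + 3? | echo: Multiply that by 2
);
```

Here `push()` plays the role that `send()` played in V2, and `advance()` is where you would inspect the previous response before choosing a follow-up.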

### Session resume

If you have the session ID from a previous interaction, you can resume that session later. This is useful for long-running workflows and for conversations that must survive application restarts.

This example creates a session, stores its ID, closes it, then resumes the conversation:

```typescript theme={null}
import {
  unstable_v2_createSession,
  unstable_v2_resumeSession,
  type SDKMessage
} from "@anthropic-ai/claude-agent-sdk";

// Helper to extract text from assistant messages
function getAssistantText(msg: SDKMessage): string | null {
  if (msg.type !== "assistant") return null;
  return msg.message.content
    .filter((block) => block.type === "text")
    .map((block) => block.text)
    .join("");
}

// Create initial session and have a conversation
const session = unstable_v2_createSession({
  model: "claude-opus-4-7"
});

await session.send("Remember this number: 42");

// Get the session ID from any received message
let sessionId: string | undefined;
for await (const msg of session.stream()) {
  sessionId = msg.session_id;
  const text = getAssistantText(msg);
  if (text) console.log("Initial response:", text);
}

console.log("Session ID:", sessionId);
session.close();

// Later: resume the session using the stored ID
await using resumedSession = unstable_v2_resumeSession(sessionId!, {
  model: "claude-opus-4-7"
});

await resumedSession.send("What number did I ask you to remember?");
for await (const msg of resumedSession.stream()) {
  const text = getAssistantText(msg);
  if (text) console.log("Resumed response:", text);
}
```

<details>
  <summary>See the same operation in V1</summary>

  ```typescript theme={null}
  import { query } from "@anthropic-ai/claude-agent-sdk";

  // Create initial session
  const initialQuery = query({
    prompt: "Remember this number: 42",
    options: { model: "claude-opus-4-7" }
  });

  // Get session ID from any message
  let sessionId: string | undefined;
  for await (const msg of initialQuery) {
    sessionId = msg.session_id;
    if (msg.type === "assistant") {
      const text = msg.message.content
        .filter((block) => block.type === "text")
        .map((block) => block.text)
        .join("");
      console.log("Initial response:", text);
    }
  }

  console.log("Session ID:", sessionId);

  // Later: resume the session
  const resumedQuery = query({
    prompt: "What number did I ask you to remember?",
    options: {
      model: "claude-opus-4-7",
      resume: sessionId
    }
  });

  for await (const msg of resumedQuery) {
    if (msg.type === "assistant") {
      const text = msg.message.content
        .filter((block) => block.type === "text")
        .map((block) => block.text)
        .join("");
      console.log("Resumed response:", text);
    }
  }
  ```
</details>
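
To resume after a restart, the session ID has to be saved outside the process and checked at startup. This is a minimal sketch of that create-or-resume decision. `SessionIdStore`, `MemoryStore`, `recordSessionId`, `openSession`, and the sample ID are hypothetical, and the in-memory store only stands in for a file or database.

```typescript
// Hypothetical storage interface; a real implementation would write to disk or a database
interface SessionIdStore {
  load(key: string): Promise<string | undefined>;
  save(key: string, sessionId: string): Promise<void>;
}

class MemoryStore implements SessionIdStore {
  private ids = new Map<string, string>();
  async load(key: string): Promise<string | undefined> {
    return this.ids.get(key);
  }
  async save(key: string, sessionId: string): Promise<void> {
    this.ids.set(key, sessionId);
  }
}

// Pass messages through unchanged, saving the session ID from the first one
async function* recordSessionId<M extends { session_id: string }>(
  messages: AsyncIterable<M>,
  store: SessionIdStore,
  key: string
): AsyncGenerator<M, void> {
  let saved = false;
  for await (const msg of messages) {
    if (!saved) {
      await store.save(key, msg.session_id);
      saved = true;
    }
    yield msg;
  }
}

// Resume when an ID was saved under this key, otherwise create a new session
async function openSession<S>(
  store: SessionIdStore,
  key: string,
  create: () => S,
  resume: (sessionId: string) => S
): Promise<S> {
  const savedId = await store.load(key);
  return savedId === undefined ? create() : resume(savedId);
}

async function demo(): Promise<string[]> {
  const store = new MemoryStore();
  // Strings stand in for session objects so the outcome is easy to print
  const open = () => openSession(store, "chat", () => "created", (id) => `resumed ${id}`);
  async function* fakeStream() {
    yield { session_id: "demo-session" };
  }

  const first = await open();
  for await (const msg of recordSessionId(fakeStream(), store, "chat")) {
    console.log("Received message for", msg.session_id);
  }
  return [first, await open()];
}

demo().then((steps) => console.log(steps.join(", "))); // prints last: created, resumed demo-session
```

Saving on the first message, rather than after the stream ends, keeps the ID available if the process exits mid-turn. On 0.2.x, `create` and `resume` would wrap `unstable_v2_createSession()` and `unstable_v2_resumeSession()`.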

### Cleanup

You can close sessions manually, or automatically with [`await using`](https://www.typescriptlang.org/docs/handbook/release-notes/typescript-5-2.html#using-declarations-and-explicit-resource-management), a TypeScript 5.2+ feature for resource cleanup. If you're on an older TypeScript version or run into compatibility issues, use manual cleanup instead.

The examples below show only the cleanup pattern and don't send any messages, so running them produces no output.

**Automatic cleanup (TypeScript 5.2+):**

```typescript theme={null}
import { unstable_v2_createSession } from "@anthropic-ai/claude-agent-sdk";

await using session = unstable_v2_createSession({
  model: "claude-opus-4-7"
});
// Session closes automatically when the enclosing scope exits
```

**Manual cleanup:**

```typescript theme={null}
import { unstable_v2_createSession } from "@anthropic-ai/claude-agent-sdk";

const session = unstable_v2_createSession({
  model: "claude-opus-4-7"
});
try {
  // ... use the session ...
} finally {
  // Runs even if the code above throws
  session.close();
}
```
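
If you open sessions in several places and can't use `await using`, you can factor manual cleanup into one wrapper. This is a minimal sketch: `withSession`, `failingTurn`, and the fake session object are hypothetical, and the only assumption about the session is that it has a `close()` method.

```typescript
// Hypothetical helper: open a session, run the callback, and always close
async function withSession<S extends { close(): void }, R>(
  open: () => S,
  use: (session: S) => Promise<R>
): Promise<R> {
  const session = open();
  try {
    // "return await" keeps the session open until the callback settles
    return await use(session);
  } finally {
    session.close();
  }
}

// Demonstrate that close() still runs when the callback throws
async function failingTurn(): Promise<boolean> {
  let closed = false;
  const openFake = () => ({
    close(): void {
      closed = true;
    }
  });

  try {
    await withSession(openFake, async () => {
      throw new Error("turn failed");
    });
  } catch {
    // The error still reaches the caller after cleanup
  }
  return closed;
}

failingTurn().then((closed) => console.log("closed:", closed)); // prints: closed: true
```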

## API reference

### `unstable_v2_createSession()`

Creates a new session for multi-turn conversations.

```typescript theme={null}
function unstable_v2_createSession(options: {
  model: string;
  // Additional options supported
}): SDKSession;
```

### `unstable_v2_resumeSession()`

Resumes an existing session by ID.

```typescript theme={null}
function unstable_v2_resumeSession(
  sessionId: string,
  options: {
    model: string;
    // Additional options supported
  }
): SDKSession;
```

### `unstable_v2_prompt()`

One-shot convenience function for single-turn queries.

```typescript theme={null}
function unstable_v2_prompt(
  prompt: string,
  options: {
    model: string;
    // Additional options supported
  }
): Promise<SDKResultMessage>;
```

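### `SDKSession` interface

The session object returned by `unstable_v2_createSession()` and `unstable_v2_resumeSession()`. The listing omits the disposal method that `await using` calls when the scope exits.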

```typescript theme={null}
interface SDKSession {
  readonly sessionId: string;
  send(message: string | SDKUserMessage): Promise<void>;
  stream(): AsyncGenerator<SDKMessage, void>;
  close(): void;
}
```
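
If existing code depends on this shape, one migration path is a thin adapter that runs each turn as a separate V1 query and links the turns with `options.resume`. This is a minimal sketch, not an SDK feature: `ResumeBackedSession`, `QueryFn`, `Msg`, and `fakeQueryFn` are hypothetical, and it handles string messages only.

```typescript
// Hypothetical, simplified stand-ins for SDKMessage and the query() signature
type Msg = { type: string; session_id: string };
type QueryArgs = { prompt: string; options: { model: string; resume?: string } };
type QueryFn = (args: QueryArgs) => AsyncIterable<Msg>;

class ResumeBackedSession {
  private queryFn: QueryFn;
  private model: string;
  private id: string | undefined;
  private pending: string | undefined;
  private closed = false;

  constructor(queryFn: QueryFn, model: string, resumeId?: string) {
    this.queryFn = queryFn;
    this.model = model;
    this.id = resumeId;
  }

  // Undefined until the first message of a new session arrives
  get sessionId(): string | undefined {
    return this.id;
  }

  // Buffers the message; the query starts when stream() is iterated
  async send(message: string): Promise<void> {
    if (this.closed) throw new Error("Session is closed");
    if (this.pending !== undefined) throw new Error("Call stream() before sending again");
    this.pending = message;
  }

  async *stream(): AsyncGenerator<Msg, void> {
    const prompt = this.pending;
    if (prompt === undefined) throw new Error("Call send() first");
    this.pending = undefined;

    // Pass resume only once a session ID is known
    const options: QueryArgs["options"] = { model: this.model };
    if (this.id !== undefined) options.resume = this.id;

    for await (const msg of this.queryFn({ prompt, options })) {
      this.id = msg.session_id;
      yield msg;
    }
  }

  // Rejects later send() calls; this sketch holds no other resources
  close(): void {
    this.closed = true;
  }
}

async function twoTurns(): Promise<(string | undefined)[]> {
  const resumeValues: (string | undefined)[] = [];
  // Hypothetical fake query that records which session each call resumes
  const fakeQueryFn: QueryFn = async function* (args) {
    resumeValues.push(args.options.resume);
    yield { type: "result", session_id: "demo-session" };
  };

  const session = new ResumeBackedSession(fakeQueryFn, "claude-opus-4-7");
  for (const text of ["What is 5 + 3?", "Multiply that by 2"]) {
    await session.send(text);
    for await (const msg of session.stream()) console.log(msg.type);
  }
  session.close();
  return resumeValues;
}

twoTurns().then((values) => console.log(values[0], values[1])); // prints last: undefined demo-session
```

The adapter keeps call sites mostly unchanged, at the cost of starting a new query for every turn.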

## Feature availability

The V2 session API does not support every V1 feature. The following require the [V1 SDK](/docs/en/agent-sdk/typescript):

* Session forking (`forkSession` option)
* Some advanced streaming input patterns
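
To show how forking differs from a plain resume in V1, the sketch below builds the argument you would pass to `query()`. It assumes that `forkSession: true` combined with `resume` branches from the saved session instead of continuing it; check the V1 reference for the exact behavior. `buildQueryArgs` and the sample ID are hypothetical.

```typescript
// Simplified subset of the V1 query() argument
type V1QueryArgs = {
  prompt: string;
  options: { model: string; resume: string; forkSession?: boolean };
};

// Hypothetical helper. Assumption: forkSession is set alongside resume to branch.
function buildQueryArgs(
  text: string,
  sessionId: string,
  mode: "continue" | "fork"
): V1QueryArgs {
  const options: V1QueryArgs["options"] = { model: "claude-opus-4-7", resume: sessionId };
  if (mode === "fork") options.forkSession = true;
  return { prompt: text, options };
}

console.log(JSON.stringify(buildQueryArgs("Try another approach", "demo-session", "fork").options));
// prints: {"model":"claude-opus-4-7","resume":"demo-session","forkSession":true}
```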

## See also

* [TypeScript SDK reference (V1)](/docs/en/agent-sdk/typescript) - Full V1 SDK documentation
* [SDK overview](/docs/en/agent-sdk/overview) - General SDK concepts
* [V2 examples on GitHub](https://github.com/anthropics/claude-agent-sdk-demos/tree/main/hello-world-v2) - Working code examples