# Handle approvals and user input
Source: https://code.claude.com/docs/en/agent-sdk/user-input

Surface Claude's approval requests and clarifying questions to users, then return their decisions to the SDK.

While working on a task, Claude sometimes needs to check in with users. It might need permission before deleting files, or need to ask which database to use for a new project. Your application needs to surface these requests to users so Claude can continue with their input.

## Detect when Claude needs input

To receive Claude's approval requests and questions, pass a `canUseTool` callback in your query options.

This example registers a callback whose arguments include the tool name and input:

```python Python theme={null}
from claude_agent_sdk import ClaudeAgentOptions


async def handle_tool_request(tool_name, input_data, context):
    # Prompt user and return allow or deny
    ...


options = ClaudeAgentOptions(can_use_tool=handle_tool_request)
```

```typescript TypeScript theme={null}
import type { CanUseTool } from "@anthropic-ai/claude-agent-sdk";

const handleToolRequest: CanUseTool = async (toolName, input, options) => {
  // options includes { signal: AbortSignal, suggestions?: PermissionUpdate[] }
  // Prompt the user here, then return allow or deny
  return { behavior: "deny", message: "User declined" };
};

const options = { canUseTool: handleToolRequest };
```

To tell requests apart, check the tool name that your callback receives, for example:

* **A tool such as `"Bash"` or `"Write"`**: Claude made a call that the [permission flow](/docs/en/agent-sdk/permissions#how-permissions-are-evaluated) hasn't already approved or denied. See [Handle tool approval requests](#handle-tool-approval-requests).
* **`"AskUserQuestion"`**: Claude is asking the user a question. See [Handle clarifying questions](#handle-clarifying-questions).
* **`"SandboxNetworkAccess"`**: a [sandboxed command](/docs/en/sandboxing) needs network access. To see which host it needs, read the `host` field from the input argument.
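
One way to tell these three cases apart is a small helper that picks a headline for your prompt UI. This is a minimal sketch: `request_headline` and its wording are hypothetical, while the tool names, the `questions` array, and the `host` field come from this page.

```python
def request_headline(tool_name: str, input_data: dict) -> str:
    """Hypothetical helper: choose a one-line headline for the prompt UI."""
    if tool_name == "AskUserQuestion":
        # Clarifying questions arrive in the "questions" array
        count = len(input_data.get("questions", []))
        return f"Claude has {count} question(s) for you"
    if tool_name == "SandboxNetworkAccess":
        # The sandboxed command's target is in the "host" field
        host = input_data.get("host", "an unknown host")
        return f"Allow network access to {host}?"
    # Any other name is treated as a regular tool approval request
    return f"Allow Claude to use {tool_name}?"


print(request_headline("SandboxNetworkAccess", {"host": "example.com"}))
# Allow network access to example.com?
```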

> [!WARNING]
>
> **An earlier step can allow or deny a call before `canUseTool` runs.** The [permission evaluation flow](/docs/en/agent-sdk/permissions#how-permissions-are-evaluated) checks deny rules, the permission mode, and allow rules before your callback.
>
> To check calls that run without your callback, such as file reads inside your [working directories](/docs/en/permissions#working-directories), use a [`PreToolUse` hook](/docs/en/agent-sdk/hooks), which can allow, deny, or modify them.
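
As a rough illustration, a `PreToolUse` hook could block reads of `.env` files that would otherwise never reach `canUseTool`. The `block_env_reads` name and the `.env` rule are hypothetical. The hook signature, the `tool_name` and `tool_input` keys, and the `hookSpecificOutput` shape are assumptions to verify against the hooks reference.

```python
import asyncio
from pathlib import PurePath


async def block_env_reads(input_data, tool_use_id, context):
    """Hypothetical PreToolUse hook that denies reads of files named .env."""
    # Assumption: hook input exposes "tool_name" and "tool_input"
    file_path = input_data.get("tool_input", {}).get("file_path", "")
    if input_data.get("tool_name") == "Read" and PurePath(file_path).name == ".env":
        # Assumption: this is the output shape for a deny decision
        return {
            "hookSpecificOutput": {
                "hookEventName": "PreToolUse",
                "permissionDecision": "deny",
                "permissionDecisionReason": "Reading .env files is not allowed",
            }
        }
    # Assumption: an empty result leaves the decision to the normal flow
    return {}


# Call the hook directly with sample input to inspect its result
sample = {"tool_name": "Read", "tool_input": {"file_path": "/app/.env"}}
print(asyncio.run(block_env_reads(sample, None, None)))
```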

A tool call that needs approval or an answer waits until your callback returns. If a user might take longer to respond than your process can reasonably stay running, register a [`PreToolUse` hook](/docs/en/agent-sdk/hooks) that returns the [`defer` decision](/docs/en/hooks#defer-a-tool-call-for-later) instead. Once the turn ends with the `tool_deferred` stop reason, the process can exit and resume later from the persisted session.
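
A minimal sketch of that pattern follows, assuming the hook runs again for the same call after you resume, that the call keeps the same `tool_use_id`, and that `defer` is returned through a `permissionDecision` field. The `make_defer_hook` factory and the JSON decision file are hypothetical.

```python
import json
from pathlib import Path


def make_defer_hook(store: Path):
    """Hypothetical factory for a hook that defers until a decision is saved."""

    async def defer_until_answered(input_data, tool_use_id, context):
        # Hypothetical store: a JSON file mapping tool_use_id to "allow" or "deny".
        # It lives on disk so it survives the process exiting.
        decisions = json.loads(store.read_text()) if store.exists() else {}
        # Assumption: the ID is stable across resume; with no saved answer, defer
        decision = decisions.get(tool_use_id, "defer")
        # Assumption: this is the PreToolUse output shape
        return {
            "hookSpecificOutput": {
                "hookEventName": "PreToolUse",
                "permissionDecision": decision,
            }
        }

    return defer_until_answered
```

Your approval UI would write the user's decision to the file before resuming the session. Because this hook defers every call it sees, you would likely register it only for the tools that need slow review.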

To send external notifications when a tool call is waiting for approval, use the [`PermissionRequest` hook](/docs/en/agent-sdk/hooks#available-hooks).

## Handle tool approval requests

The `canUseTool` callback fires when Claude wants to use a tool that nothing earlier in the permission flow has approved or denied. In some configurations, such as `dontAsk` mode, Claude Code doesn't call it. The last step of [How permissions are evaluated](/docs/en/agent-sdk/permissions#how-permissions-are-evaluated) lists those configurations and explains what happens to the call instead.

Your callback receives three arguments:

| Argument | Description |
| - | - |
| `toolName` | The name of the tool Claude wants to use (for example, `"Bash"`, `"Write"`, `"Edit"`) |
| `input` | The parameters Claude is passing to the tool. Contents vary by tool. |
| `options` (TS) / `context` (Python) | Additional context including optional `suggestions` (proposed `PermissionUpdate` entries to avoid re-prompting) and a cancellation signal. In TypeScript, `signal` is an `AbortSignal`; in Python, the signal field is reserved for future use. See [`ToolPermissionContext`](/docs/en/agent-sdk/python#toolpermissioncontext) for Python. |

The `input` object contains tool-specific parameters. Common examples:

| Tool | Input fields |
| - | - |
| `Bash` | `command`, `description`, `timeout` |
| `Write` | `file_path`, `content` |
| `Edit` | `file_path`, `old_string`, `new_string` |
| `Read` | `file_path`, `offset`, `limit` |

See the SDK reference for input schemas: [Python](/docs/en/agent-sdk/python#tool-input%2Foutput-types) | [TypeScript](/docs/en/agent-sdk/typescript#tool-input-types).

Display this information so the user can decide whether to allow or deny the action, then return the matching response.
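
Raw input is hard to review, so it can help to format it per tool. This sketch uses the field names from the table; the `describe_input` helper and its output format are hypothetical choices.

```python
import difflib


def describe_input(tool_name: str, input_data: dict) -> str:
    """Hypothetical helper: summarize a tool input for a human reviewer."""
    if tool_name == "Bash":
        return f"$ {input_data['command']}"
    if tool_name == "Write":
        size = len(input_data["content"])
        return f"Write {size} characters to {input_data['file_path']}"
    if tool_name == "Edit":
        # Diff the two snippets; hunk line numbers are relative to the
        # snippets, not to the file on disk
        diff = difflib.unified_diff(
            input_data["old_string"].splitlines(),
            input_data["new_string"].splitlines(),
            fromfile=input_data["file_path"],
            tofile=input_data["file_path"],
            lineterm="",
        )
        return "\n".join(diff)
    if tool_name == "Read":
        return f"Read {input_data['file_path']}"
    # Fall back to the raw input for tools without a custom format
    return repr(input_data)


print(describe_input("Write", {"file_path": "/tmp/a.txt", "content": "hello"}))
# Write 5 characters to /tmp/a.txt
```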

The following example asks Claude to create and delete a test file. When Claude attempts each operation, the callback prints the tool request to the terminal and prompts for y/n approval.

```python Python theme={null}
import asyncio

from claude_agent_sdk import ClaudeAgentOptions, ResultMessage, query
from claude_agent_sdk.types import (
    PermissionResultAllow,
    PermissionResultDeny,
    ToolPermissionContext,
)


async def can_use_tool(
    tool_name: str, input_data: dict, context: ToolPermissionContext
) -> PermissionResultAllow | PermissionResultDeny:
    # Display the tool request
    print(f"\nTool: {tool_name}")
    if tool_name == "Bash":
        print(f"Command: {input_data.get('command')}")
        if input_data.get("description"):
            print(f"Description: {input_data.get('description')}")
    else:
        print(f"Input: {input_data}")

    # Get user approval
    response = input("Allow this action? (y/n): ")

    # Return allow or deny based on user's response
    if response.lower() == "y":
        # Allow: tool executes with the original (or modified) input
        return PermissionResultAllow(updated_input=input_data)
    else:
        # Deny: tool doesn't execute, Claude sees the message
        return PermissionResultDeny(message="User denied this action")


async def prompt_stream():
    yield {
        "type": "user",
        "message": {
            "role": "user",
            "content": "Create a test file in /tmp and then delete it",
        },
    }


async def main():
    async for message in query(
        prompt=prompt_stream(),
        options=ClaudeAgentOptions(
            # Before SDK 0.2.140, also register a PreToolUse hook that returns
            # {"continue_": True} to keep the input stream open for can_use_tool
            can_use_tool=can_use_tool,
        ),
    ):
        if isinstance(message, ResultMessage) and message.subtype == "success":
            print(message.result)


asyncio.run(main())
```

```typescript TypeScript theme={null}
import { query } from "@anthropic-ai/claude-agent-sdk";
import * as readline from "readline";

// Helper to prompt user for input in the terminal
function prompt(question: string): Promise<string> {
  const rl = readline.createInterface({
    input: process.stdin,
    output: process.stdout
  });
  return new Promise((resolve) =>
    rl.question(question, (answer) => {
      rl.close();
      resolve(answer);
    })
  );
}

for await (const message of query({
  prompt: "Create a test file in /tmp and then delete it",
  options: {
    canUseTool: async (toolName, input) => {
      // Display the tool request
      console.log(`\nTool: ${toolName}`);
      if (toolName === "Bash") {
        console.log(`Command: ${input.command}`);
        if (input.description) console.log(`Description: ${input.description}`);
      } else {
        console.log(`Input: ${JSON.stringify(input, null, 2)}`);
      }

      // Get user approval
      const response = await prompt("Allow this action? (y/n): ");

      // Return allow or deny based on user's response
      if (response.toLowerCase() === "y") {
        // Allow: tool executes with the original (or modified) input
        return { behavior: "allow", updatedInput: input };
      } else {
        // Deny: tool doesn't execute, Claude sees the message
        return { behavior: "deny", message: "User denied this action" };
      }
    }
  }
})) {
  if ("result" in message) console.log(message.result);
}
```

This example uses a `y/n` flow that treats any input other than `y` or `Y` as a denial. In practice, you might build a richer UI that lets users modify the request, provide feedback, or redirect Claude entirely. See [Respond to tool requests](#respond-to-tool-requests) for all the ways you can respond.

### Respond to tool requests

Your callback returns one of two response types:

| Response | Python | TypeScript |
| - | - | - |
| **Allow** | `PermissionResultAllow(updated_input=...)` | `{ behavior: "allow", updatedInput }` |
| **Deny** | `PermissionResultDeny(message=...)` | `{ behavior: "deny", message }` |

When you allow a call, the tool runs with the input Claude requested unless you return a modified input (`updatedInput` in TypeScript, `updated_input` in Python). Before v2.1.207, Claude Code rejected an allow result that omitted `updatedInput` and denied the tool call with a validation error.

When you deny a call, provide a message explaining why. Claude sees this message and may adjust its approach.

These two response types, together with streaming input, support the following patterns:

* **Approve**: let the tool execute as Claude requested
* **Approve with changes**: modify the input before execution (for example, sanitize paths, add constraints)
* **Approve and remember**: echo a suggested permission rule back so matching calls skip the prompt next time
* **Reject**: block the tool and tell Claude why
* **Suggest alternative**: block but guide Claude toward what the user wants instead
* **Redirect entirely**: use [streaming input](/docs/en/agent-sdk/streaming-vs-single-mode) to send Claude a completely new instruction
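
For tools with a `file_path` field, the path sanitizing mentioned under **Approve with changes** could look like the following sketch. The `scope_to_sandbox` helper is hypothetical, and it assumes POSIX paths and a `/tmp/sandbox` target directory.

```python
import posixpath


def scope_to_sandbox(input_data: dict, sandbox: str = "/tmp/sandbox") -> dict:
    """Hypothetical helper: return a copy with file_path placed under sandbox."""
    # Anchor at "/" and collapse "." and ".." segments (assumes POSIX paths)
    joined = posixpath.join("/", input_data["file_path"])
    normalized = "/" + posixpath.normpath(joined).lstrip("/")

    if normalized == sandbox or normalized.startswith(sandbox + "/"):
        scoped = normalized  # Already inside the sandbox
    else:
        scoped = posixpath.join(sandbox, normalized.lstrip("/"))
    # Copy the input so the other fields pass through unchanged
    return {**input_data, "file_path": scoped}


print(scope_to_sandbox({"file_path": "/etc/hosts", "content": "x"})["file_path"])
# /tmp/sandbox/etc/hosts
```

Normalizing first stops `..` segments from escaping the directory. The check is purely textual, so it doesn't follow symlinks.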

The `ask_user` and `askUser` helpers in the following snippets stand in for your application's own prompt UI.

> [tab] Approve
>
> The user approves the action as-is. Pass through the `input` from your callback unchanged and the tool executes exactly as Claude requested.
>
> ```python Python theme={null}
> async def can_use_tool(tool_name, input_data, context):
>     print(f"Claude wants to use {tool_name}")
>     approved = await ask_user("Allow this action?")
>
>     if approved:
>         return PermissionResultAllow(updated_input=input_data)
>     return PermissionResultDeny(message="User declined")
> ```
>
> ```typescript TypeScript theme={null}
> canUseTool: async (toolName, input) => {
>   console.log(`Claude wants to use ${toolName}`);
>   const approved = await askUser("Allow this action?");
>
>   if (approved) {
>     return { behavior: "allow", updatedInput: input };
>   }
>   return { behavior: "deny", message: "User declined" };
> };
> ```

> [tab] Approve with changes
>
> The user approves but wants to modify the request first. Change the input before the tool executes, for example to sanitize parameters, add constraints, or scope access.
>
> ```python Python theme={null}
> async def can_use_tool(tool_name, input_data, context):
>     if not await ask_user(f"Allow {tool_name}?"):
>         return PermissionResultDeny(message="User declined")
>
>     if tool_name == "Bash":
>         # User approved, but change /tmp paths to /tmp/sandbox
>         sandboxed_input = {**input_data}
>         sandboxed_input["command"] = input_data["command"].replace(
>             "/tmp", "/tmp/sandbox"
>         )
>         return PermissionResultAllow(updated_input=sandboxed_input)
>     return PermissionResultAllow(updated_input=input_data)
> ```
>
> ```typescript TypeScript theme={null}
> canUseTool: async (toolName, input) => {
>   if (!(await askUser(`Allow ${toolName}?`))) {
>     return { behavior: "deny", message: "User declined" };
>   }
>
>   if (toolName === "Bash") {
>     // User approved, but change /tmp to /tmp/sandbox in the command
>     const sandboxedInput = {
>       ...input,
>       command: (input.command as string).replace(/\/tmp/g, "/tmp/sandbox")
>     };
>     return { behavior: "allow", updatedInput: sandboxedInput };
>   }
>   return { behavior: "allow", updatedInput: input };
> };
> ```

> [tab] Approve and remember
>
> The user approves and doesn't want to be asked again for this kind of call. The third callback argument carries `suggestions`, an array of ready-made [`PermissionUpdate`](/docs/en/agent-sdk/typescript#permissionupdate) entries. Echo one back in `updatedPermissions` to apply it. A suggestion with the `localSettings` destination writes the rule to `.claude/settings.local.json` so future sessions skip the prompt for matching calls.
>
> In TypeScript, skip the always-allow choice for a request whose options carry [`suppressAlwaysAllowRule: true`](/docs/en/agent-sdk/typescript#canusetool). The hint requires Agent SDK v0.3.268 or later, and the Python `context` doesn't carry it.
>
> The Python example requires `claude-agent-sdk` 0.1.80 or later.
>
> ```python Python theme={null}
> async def can_use_tool(tool_name, input_data, context):
>     choice = await ask_user(f"Allow {tool_name}?", ["once", "always", "no"])
>
>     if choice == "always":
>         persist = [
>             s for s in context.suggestions if s.destination == "localSettings"
>         ]
>         return PermissionResultAllow(
>             updated_input=input_data, updated_permissions=persist
>         )
>     if choice == "once":
>         return PermissionResultAllow(updated_input=input_data)
>     return PermissionResultDeny(message="User declined")
> ```
>
> ```typescript TypeScript theme={null}
> canUseTool: async (toolName, input, { suggestions = [] }) => {
>   const choice = await askUser(`Allow ${toolName}?`, ["once", "always", "no"]);
>
>   if (choice === "always") {
>     const persist = suggestions.filter(
>       (s) => s.destination === "localSettings"
>     );
>     return {
>       behavior: "allow",
>       updatedInput: input,
>       updatedPermissions: persist
>     };
>   }
>   if (choice === "once") {
>     return { behavior: "allow", updatedInput: input };
>   }
>   return { behavior: "deny", message: "User declined" };
> };
> ```

> [tab] Reject
>
> The user doesn't want this action to happen. Block the tool and provide a message explaining why. Claude sees this message and may try a different approach.
>
> ```python Python theme={null}
> async def can_use_tool(tool_name, input_data, context):
>     approved = await ask_user(f"Allow {tool_name}?")
>
>     if not approved:
>         return PermissionResultDeny(message="User rejected this action")
>     return PermissionResultAllow(updated_input=input_data)
> ```
>
> ```typescript TypeScript theme={null}
> canUseTool: async (toolName, input) => {
>   const approved = await askUser(`Allow ${toolName}?`);
>
>   if (!approved) {
>     return {
>       behavior: "deny",
>       message: "User rejected this action"
>     };
>   }
>   return { behavior: "allow", updatedInput: input };
> };
> ```

> [tab] Suggest alternative
>
> The user doesn't want this specific action but has a different idea. Block the tool and include guidance in your message. Claude reads the message and decides how to proceed.
>
> ```python Python theme={null}
> async def can_use_tool(tool_name, input_data, context):
>     if tool_name == "Bash" and input_data.get("command", "").startswith("rm "):
>         # User doesn't want to delete, suggest archiving instead
>         return PermissionResultDeny(
>             message="User doesn't want to delete files. They asked if you could compress them into an archive instead."
>         )
>     if not await ask_user(f"Allow {tool_name}?"):
>         return PermissionResultDeny(message="User declined")
>     return PermissionResultAllow(updated_input=input_data)
> ```
>
> ```typescript TypeScript theme={null}
> canUseTool: async (toolName, input) => {
>   if (toolName === "Bash" && (input.command as string).startsWith("rm ")) {
>     // User doesn't want to delete, suggest archiving instead
>     return {
>       behavior: "deny",
>       message:
>         "User doesn't want to delete files. They asked if you could compress them into an archive instead."
>     };
>   }
>   if (!(await askUser(`Allow ${toolName}?`))) {
>     return { behavior: "deny", message: "User declined" };
>   }
>   return { behavior: "allow", updatedInput: input };
> };
> ```

> [tab] Redirect entirely
>
> For a complete change of direction, use [streaming input](/docs/en/agent-sdk/streaming-vs-single-mode) to send Claude a new instruction directly. This bypasses the current tool request instead of steering Claude through a denial message.
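
One way to feed a redirect into streaming input is to back the prompt generator with a queue that your UI can write to. This sketch reuses the user message shape from the earlier `prompt_stream` example; the queue, the `None` sentinel, and the helper names are hypothetical.

```python
import asyncio
from collections.abc import AsyncIterator


async def queued_prompts(queue: asyncio.Queue) -> AsyncIterator[dict]:
    """Hypothetical generator: yield queued text as user messages."""
    while True:
        text = await queue.get()
        if text is None:  # Hypothetical sentinel that ends the stream
            return
        yield {"type": "user", "message": {"role": "user", "content": text}}


async def demo() -> list[str]:
    queue: asyncio.Queue = asyncio.Queue()
    queue.put_nowait("Clean up the build directory")
    # The UI can enqueue a new instruction at any time
    queue.put_nowait("Stop that and write a summary instead")
    queue.put_nowait(None)
    # Drain the stream locally to show what it yields
    return [m["message"]["content"] async for m in queued_prompts(queue)]


print(asyncio.run(demo()))
```

You would pass `queued_prompts(queue)` as the `prompt` argument. When Claude acts on a queued message relative to the current turn is not shown here, so check the streaming input guide for that behavior.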

## Handle clarifying questions

When Claude needs more direction on a task with multiple valid approaches, it calls the `AskUserQuestion` tool. This triggers your `canUseTool` callback with `toolName` set to `AskUserQuestion`. The input contains Claude's questions with multiple-choice options. Display them to the user, then return the user's selections.

The following steps show how to handle clarifying questions:

**1. Pass a canUseTool callback**

Pass a `canUseTool` callback in your query options. By default, `AskUserQuestion` is available. If you specify a `tools` array to restrict Claude's capabilities (for example, a read-only agent with only `Read`, `Glob`, and `Grep`), include `AskUserQuestion` in that array. Otherwise, Claude won't be able to ask clarifying questions:

```python Python theme={null}
async for message in query(
    prompt="Analyze this codebase",
    options=ClaudeAgentOptions(
        # Include AskUserQuestion in your tools list
        tools=["Read", "Glob", "Grep", "AskUserQuestion"],
        can_use_tool=can_use_tool,
    ),
):
    print(message)
```

```typescript TypeScript theme={null}
for await (const message of query({
  prompt: "Analyze this codebase",
  options: {
    // Include AskUserQuestion in your tools list
    tools: ["Read", "Glob", "Grep", "AskUserQuestion"],
    canUseTool: async (toolName, input) => {
      // Placeholder that approves every call. The Detect AskUserQuestion step replaces it.
      return { behavior: "allow", updatedInput: input };
    }
  }
})) {
  console.log(message);
}
```

**2. Detect AskUserQuestion**

In your callback, check if `toolName` equals `AskUserQuestion` to handle it differently from other tools:

```python Python theme={null}
async def can_use_tool(tool_name: str, input_data: dict, context):
    if tool_name == "AskUserQuestion":
        # Your implementation to collect answers from the user
        return await handle_clarifying_questions(input_data)
    # Handle other tools normally
    return await prompt_for_approval(tool_name, input_data)
```

```typescript TypeScript theme={null}
canUseTool: async (toolName, input) => {
  if (toolName === "AskUserQuestion") {
    // Your implementation to collect answers from the user
    return handleClarifyingQuestions(input);
  }
  // Handle other tools normally
  return promptForApproval(toolName, input);
};
```

**3. Parse the question input**

The input contains Claude's questions in a `questions` array. Each question has a `question` (the text to display), `options` (the choices), and `multiSelect` (whether multiple selections are allowed):

```json theme={null}
{
  "questions": [
    {
      "question": "How should I format the output?",
      "header": "Format",
      "options": [
        { "label": "Summary", "description": "Brief overview" },
        { "label": "Detailed", "description": "Full explanation" }
      ],
      "multiSelect": false
    },
    {
      "question": "Which sections should I include?",
      "header": "Sections",
      "options": [
        { "label": "Introduction", "description": "Opening context" },
        { "label": "Conclusion", "description": "Final summary" }
      ],
      "multiSelect": true
    }
  ]
}
```

See [Question format](#question-format) for full field descriptions.

**4. Collect answers from the user**

Present the questions to the user and collect their selections.
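
A minimal sketch of this step, assuming a UI that numbers options from 1: render each question, then convert the user's picks to labels while respecting `multiSelect`. The `render_question` and `select_labels` helpers are hypothetical.

```python
def render_question(question: dict) -> str:
    """Hypothetical helper: format one question with numbered options."""
    lines = [f"{question['header']}: {question['question']}"]
    for number, option in enumerate(question["options"], start=1):
        lines.append(f"  {number}. {option['label']} - {option['description']}")
    return "\n".join(lines)


def select_labels(question: dict, picks: list[int]) -> list[str]:
    """Hypothetical helper: map 1-based picks to option labels."""
    options = question["options"]
    if not picks:
        raise ValueError("Pick at least one option")
    if len(picks) > 1 and not question.get("multiSelect"):
        raise ValueError("This question accepts a single option")
    if any(pick < 1 or pick > len(options) for pick in picks):
        raise ValueError("Option number out of range")
    return [options[pick - 1]["label"] for pick in picks]


sections = {
    "question": "Which sections should I include?",
    "header": "Sections",
    "options": [
        {"label": "Introduction", "description": "Opening context"},
        {"label": "Conclusion", "description": "Final summary"},
    ],
    "multiSelect": True,
}
print(render_question(sections))
print(select_labels(sections, [1, 2]))  # ['Introduction', 'Conclusion']
```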

**5. Return answers to Claude**

Build the `answers` object as a record where each key is the `question` text and each value is the selected option's `label`:

| From the question object | Use as |
| - | - |
| `question` field (for example, `"How should I format the output?"`) | Key |
| Selected option's `label` field (for example, `"Summary"`) | Value |

For multi-select questions, pass an array of labels or join them with `", "`. If you [support free-text input](#support-free-text-input), use the user's custom text as the value.

```python Python theme={null}
return PermissionResultAllow(
    updated_input={
        "questions": input_data.get("questions", []),
        "answers": {
            "How should I format the output?": "Summary",
            "Which sections should I include?": ["Introduction", "Conclusion"],
        },
    }
)
```

```typescript TypeScript theme={null}
return {
  behavior: "allow",
  updatedInput: {
    questions: input.questions,
    answers: {
      "How should I format the output?": "Summary",
      "Which sections should I include?": "Introduction, Conclusion"
    }
  }
};
```
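
The snippets above hardcode the answers. In an application you would build the mapping from the user's selections, roughly as in this sketch. The `build_answers` helper is hypothetical and assumes one list of selected labels per question, in the same order as `questions`.

```python
def build_answers(questions: list[dict], selections: list[list[str]]) -> dict:
    """Hypothetical helper: map question text to the selected label(s)."""
    # Assumption: selections[i] holds the labels chosen for questions[i]
    if len(questions) != len(selections):
        raise ValueError("Expected one selection list per question")
    return {
        # A single label stays as-is; multiple labels are joined with ", "
        question["question"]: ", ".join(labels)
        for question, labels in zip(questions, selections)
    }


questions = [
    {"question": "How should I format the output?"},
    {"question": "Which sections should I include?"},
]
print(build_answers(questions, [["Summary"], ["Introduction", "Conclusion"]]))
```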

### Question format

The input contains Claude's generated questions in a `questions` array. Each question has these fields:

| Field | Description |
| - | - |
| `question` | The full question text to display |
| `header` | Short label for the question (max 12 characters) |
| `options` | Array of 2-4 choices, each with `label` and `description`. TypeScript: optionally `preview`. See [Option previews](#option-previews-typescript). |
| `multiSelect` | If `true`, users can select multiple options |

Your callback receives input with this structure:

```json theme={null}
{
  "questions": [
    {
      "question": "How should I format the output?",
      "header": "Format",
      "options": [
        { "label": "Summary", "description": "Brief overview of key points" },
        { "label": "Detailed", "description": "Full explanation with examples" }
      ],
      "multiSelect": false
    }
  ]
}
```

#### Option previews (TypeScript)

`toolConfig.askUserQuestion.previewFormat` adds a `preview` field to each option so your app can show a visual mockup alongside the label. Without this setting, Claude does not generate previews and the field is absent.

| `previewFormat` | `preview` contains |
| :- | :- |
| unset (default) | Field is absent. Claude does not generate previews. |
| `"markdown"` | ASCII art and fenced code blocks |
| `"html"` | A styled `<div>` fragment (the SDK rejects `<script>`, `<style>`, and `<!DOCTYPE>` before your callback runs) |

The format applies to all questions in the session. Claude includes `preview` on options where a visual comparison helps (layout choices, color schemes) and omits it where one wouldn't (yes/no confirmations, text-only choices). Check for `undefined` before rendering.

```typescript theme={null}
import { query } from "@anthropic-ai/claude-agent-sdk";

for await (const message of query({
  prompt: "Help me choose a card layout",
  options: {
    toolConfig: {
      askUserQuestion: { previewFormat: "html" }
    },
    canUseTool: async (toolName, input) => {
      // input.questions[].options[].preview is an HTML string or undefined
      // Placeholder that approves every call. Render previews and collect answers here.
      return { behavior: "allow", updatedInput: input };
    }
  }
})) {
  // ...
}
```

An option with an HTML preview looks like this:

```json theme={null}
{
  "label": "Compact",
  "description": "Title and metric value only",
  "preview": "<div style=\"padding:12px;border:1px solid #ddd;border-radius:8px\"><div style=\"font-size:12px;color:#666\">Active users</div><div style=\"font-size:28px;font-weight:600\">1,284</div></div>"
}
```

### Response format

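Return an allow result whose updated input (`updatedInput` in TypeScript, `updated_input` in Python) contains the following fields. The `answers` object maps each question's `question` field to the selected option's `label`: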

| Field | Description |
| - | - |
| `questions` | Pass through the original questions array (required for tool processing) |
| `answers` | Object where keys are question text and values are selected labels |
| `response` | Optional freeform reply the user typed instead of answering the structured questions |

For multi-select questions, pass an array of labels or join them with `", "`. For per-question free text such as an "Other" option, put the user's text in `answers[question]` as shown in [Support free-text input](#support-free-text-input). Set `response` only when your UI lets the user dismiss the question card and type a general reply that isn't an answer to any specific question. When `response` is set, Claude receives "The user responded: …" instead of the per-question answer list.

```jsonc theme={null}
{
  "questions": [
    // ...
  ],
  "answers": {
    "How should I format the output?": "Summary",
    "Which sections should I include?": ["Introduction", "Conclusion"]
  }
}
```

#### Support free-text input

Claude's predefined options won't always cover what users want. To let users type their own answer, add an "Other" choice that accepts text input and list it after Claude's options. Use the user's custom text as the answer value, not the word "Other".
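
A minimal sketch for a single-select question, assuming your UI reports a 0-based index into the displayed list. The `display_labels` and `resolve_answer` helpers are hypothetical.

```python
def display_labels(question: dict) -> list[str]:
    """Hypothetical helper: Claude's labels followed by an extra "Other" entry."""
    return [option["label"] for option in question["options"]] + ["Other"]


def resolve_answer(question: dict, index: int, custom_text: str = "") -> str:
    """Hypothetical helper: return the value to store in answers[question]."""
    options = question["options"]
    # The appended "Other" entry sits one past Claude's last option
    if index == len(options):
        text = custom_text.strip()
        if not text:
            raise ValueError("Enter your own answer")
        return text
    if not 0 <= index < len(options):
        raise ValueError("Option index out of range")
    return options[index]["label"]


fmt = {"options": [{"label": "Summary"}, {"label": "Detailed"}]}
print(display_labels(fmt))  # ['Summary', 'Detailed', 'Other']
print(resolve_answer(fmt, 2, "A table"))  # A table
```

Matching on the index rather than the label avoids a clash if one of Claude's own options is also labeled "Other".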

The [complete example](#complete-example) below shows a terminal variant that accepts free text directly at the prompt.

### Complete example

This example handles Claude's clarifying questions in a terminal application with the following steps:

1. **Route the request**: The `canUseTool` callback checks if the tool name is `"AskUserQuestion"` and routes to a dedicated handler
2. **Display questions**: The handler loops through the `questions` array and prints each question with numbered options
3. **Collect input**: The user can enter a number to select an option, or type free text directly (for example, "jquery", "i don't know")
4. **Map answers**: The code checks if input is numeric (uses the option's label) or free text (uses the text directly)
5. **Return to Claude**: The response includes both the original `questions` array and the `answers` mapping

Save the TypeScript version as `ask.ts` and run it with `npx tsx ask.ts`, or save the Python version as `ask.py` and run it with `python ask.py`.

```python Python theme={null}
import asyncio

from claude_agent_sdk import ClaudeAgentOptions, ResultMessage, query
from claude_agent_sdk.types import PermissionResultAllow


def parse_response(response: str, options: list) -> str:
    """Parse user input as option number(s) or free text."""
    try:
        indices = [int(s.strip()) - 1 for s in response.split(",")]
        labels = [options[i]["label"] for i in indices if 0 <= i < len(options)]
        return ", ".join(labels) if labels else response
    except ValueError:
        return response


async def handle_ask_user_question(input_data: dict) -> PermissionResultAllow:
    """Display Claude's questions and collect user answers."""
    answers = {}

    for q in input_data.get("questions", []):
        print(f"\n{q['header']}: {q['question']}")

        options = q["options"]
        for i, opt in enumerate(options):
            print(f"  {i + 1}. {opt['label']} - {opt['description']}")
        if q.get("multiSelect"):
            print("  (Enter numbers separated by commas, or type your own answer)")
        else:
            print("  (Enter a number, or type your own answer)")

        response = input("Your choice: ").strip()
        answers[q["question"]] = parse_response(response, options)

    return PermissionResultAllow(
        updated_input={
            "questions": input_data.get("questions", []),
            "answers": answers,
        }
    )


async def can_use_tool(
    tool_name: str, input_data: dict, context
) -> PermissionResultAllow:
    # Route AskUserQuestion to our question handler
    if tool_name == "AskUserQuestion":
        return await handle_ask_user_question(input_data)
    # Auto-approve other tools for this example
    return PermissionResultAllow(updated_input=input_data)


async def prompt_stream():
    yield {
        "type": "user",
        "message": {
            "role": "user",
            "content": "Help me decide on the tech stack for a new mobile app",
        },
    }


async def main():
    async for message in query(
        prompt=prompt_stream(),
        options=ClaudeAgentOptions(
            # Before SDK 0.2.140, also register a PreToolUse hook that returns
            # {"continue_": True} to keep the input stream open for can_use_tool
            can_use_tool=can_use_tool,
        ),
    ):
        if isinstance(message, ResultMessage) and message.subtype == "success":
            print(message.result)


asyncio.run(main())
```

```typescript TypeScript theme={null}
import { query } from "@anthropic-ai/claude-agent-sdk";
import type { PermissionResult } from "@anthropic-ai/claude-agent-sdk";
import * as readline from "readline/promises";

// Helper to prompt user for input in the terminal
async function prompt(question: string): Promise<string> {
  const rl = readline.createInterface({ input: process.stdin, output: process.stdout });
  const answer = await rl.question(question);
  rl.close();
  return answer;
}

// Parse user input as option number(s) or free text
function parseResponse(response: string, options: any[]): string {
  const indices = response.split(",").map((s) => parseInt(s.trim()) - 1);
  const labels = indices
    .filter((i) => !isNaN(i) && i >= 0 && i < options.length)
    .map((i) => options[i].label);
  return labels.length > 0 ? labels.join(", ") : response;
}

// Display Claude's questions and collect user answers
async function handleAskUserQuestion(input: any): Promise<PermissionResult> {
  const answers: Record<string, string> = {};

  for (const q of input.questions) {
    console.log(`\n${q.header}: ${q.question}`);

    const options = q.options;
    options.forEach((opt: any, i: number) => {
      console.log(`  ${i + 1}. ${opt.label} - ${opt.description}`);
    });
    if (q.multiSelect) {
      console.log("  (Enter numbers separated by commas, or type your own answer)");
    } else {
      console.log("  (Enter a number, or type your own answer)");
    }

    const response = (await prompt("Your choice: ")).trim();
    answers[q.question] = parseResponse(response, options);
  }

  // Return the answers to Claude (must include original questions)
  return {
    behavior: "allow",
    updatedInput: { questions: input.questions, answers }
  };
}

async function main() {
  for await (const message of query({
    prompt: "Help me decide on the tech stack for a new mobile app",
    options: {
      canUseTool: async (toolName, input) => {
        // Route AskUserQuestion to our question handler
        if (toolName === "AskUserQuestion") {
          return handleAskUserQuestion(input);
        }
        // Auto-approve other tools for this example
        return { behavior: "allow", updatedInput: input };
      }
    }
  })) {
    if ("result" in message) console.log(message.result);
  }
}

main();
```

## Limitations

* **Subagents**: `AskUserQuestion` is not currently available in subagents spawned via the Agent tool
* **Question limits**: each `AskUserQuestion` call supports 1-4 questions with 2-4 options each
* **Your own questions**: Claude generates the questions and options. To ask users something yourself, ask from your application logic
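
If you write sample inputs to test your question UI, a check like this sketch can keep them within the question limits above and the 12-character `header` limit from the question format. The `limit_violations` helper and its messages are hypothetical.

```python
def limit_violations(input_data: dict) -> list[str]:
    """Hypothetical helper: list ways a test fixture exceeds documented limits."""
    problems = []
    questions = input_data.get("questions", [])
    if not 1 <= len(questions) <= 4:
        problems.append(f"expected 1-4 questions, got {len(questions)}")
    for number, question in enumerate(questions, start=1):
        option_count = len(question.get("options", []))
        if not 2 <= option_count <= 4:
            problems.append(f"question {number}: expected 2-4 options")
        if len(question.get("header", "")) > 12:
            problems.append(f"question {number}: header over 12 characters")
    return problems


fixture = {"questions": [{"header": "Format", "options": [{"label": "Summary"}]}]}
print(limit_violations(fixture))  # ['question 1: expected 2-4 options']
```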

## Other ways to get user input

The `canUseTool` callback and `AskUserQuestion` tool cover most approval and clarification scenarios, but the SDK offers other ways to get input from users:

### Streaming input

Use [streaming input](/docs/en/agent-sdk/streaming-vs-single-mode) when you need to:

* **Interrupt the agent mid-task**: send a cancel signal or change direction while Claude is working
* **Provide additional context**: add information Claude needs without waiting for it to ask
* **Build chat interfaces**: let users send follow-up messages during long-running operations

### Custom tools

Use [custom tools](/docs/en/agent-sdk/custom-tools) when you need to:

* **Collect structured input**: build forms, wizards, or multi-step workflows that go beyond `AskUserQuestion`'s multiple-choice format
* **Integrate external approval systems**: connect to existing ticketing, workflow, or approval platforms
* **Implement domain-specific interactions**: create tools tailored to your application's needs, like code review interfaces or deployment checklists

## Related resources

* [Configure permissions](/docs/en/agent-sdk/permissions): set up permission modes and rules
* [Control execution with hooks](/docs/en/agent-sdk/hooks): run custom code at key points in the agent lifecycle
* [TypeScript SDK reference](/docs/en/agent-sdk/typescript#canusetool): full `canUseTool` API documentation